Account research

A one-page brief on what changed and where you fit.

10 min · Sales · Claude Cowork

Set up

Try a plugin

The Sales plugin ships with /account-research and other prospecting skills as a starting point, already structured to pull CRM history, public signals, and notes into a single page. If your admin manages plugins and the Sales plugin isn't available yet, skip this step. The prompt below works without it.

Sales: Prospect, craft outreach, and build deal strategy faster. Prep for calls, manage your pipeline, and write personalized messaging that moves deals forward.
/account-research: Research a company or person and get actionable sales intel.
/call-prep: Prepare for a sales call with account context, attendee research, and suggested agenda.

Connect your tools

Claude can do more when it works directly with your systems. You control permissions and access.

Add a connector for each tool you want Claude to use.

Salesforce
Google Drive
Apollo (optional): Pull firmographics, contacts, and recent signals so the brief opens with who is in the room.

Set your working folder

Drag the files you'll use (your last call notes, the saved 10-K, any internal account docs) into one folder on your machine, then point Claude at it. Claude reads from it and writes the finished brief back to it. If you research accounts regularly, create a project from that folder so your notes, instructions, and memory stay attached.

Accounts / Northwind

File                      Date           Size
last-call-notes.docx      Mar 12, 2026   14 KB
northwind-10K-FY25.pdf    Feb 18, 2026   3.1 MB
account-plan.docx         Jan 9, 2026    42 KB

In Cowork’s chat bar: Accounts / Northwind
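If you set up many account folders, you could script the copy step instead of dragging files by hand. This is a minimal sketch, assuming a layout of Accounts / account name. The helper stage_account_folder is hypothetical and not part of Claude or the Sales plugin, and the demo uses empty placeholder files in a temporary directory.

```python
import shutil
import tempfile
from pathlib import Path


def stage_account_folder(root, account, files):
    """Hypothetical helper: copy files into root/account and return that folder."""
    folder = Path(root) / account
    folder.mkdir(parents=True, exist_ok=True)  # safe to re-run for the same account
    for src in files:
        shutil.copy2(src, folder)  # copy2 also tries to preserve file timestamps
    return folder


# Demo in a throwaway directory, using empty stand-ins for the real documents.
with tempfile.TemporaryDirectory() as tmp:
    names = ["last-call-notes.docx", "northwind-10K-FY25.pdf", "account-plan.docx"]
    sources = [Path(tmp) / name for name in names]
    for path in sources:
        path.touch()
    folder = stage_account_folder(Path(tmp) / "Accounts", "Northwind", sources)
    staged = sorted(p.name for p in folder.iterdir())

print(staged)
# ['account-plan.docx', 'last-call-notes.docx', 'northwind-10K-FY25.pdf']
```

Copying rather than moving leaves your originals where they were, so the working folder holds only what you chose for this account.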

The prompt

Copy this into Claude

Build a one-page account brief on Northwind. Pull from Salesforce, recent news, the 10-K, their exec LinkedIn posts, and our last call notes. Cover what they do, what's changed in the last quarter, where we fit, and three openers for the first call. Save it to the account folder.

Working folder: Accounts / Northwind
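The prompt has three parts you might swap per account: the account name, the sources, and the sections. One way to reuse it is a small template, sketched here under the assumption that you paste the result into Claude yourself. The functions join_list and build_prompt are hypothetical names for illustration.

```python
def join_list(items):
    """Hypothetical helper: join items as 'a, b, and c'."""
    if len(items) <= 2:
        return " and ".join(items)
    return ", ".join(items[:-1]) + ", and " + items[-1]


def build_prompt(account, sources, sections):
    """Hypothetical helper: fill the account-brief prompt template."""
    return (
        f"Build a one-page account brief on {account}. "
        f"Pull from {join_list(sources)}. "
        f"Cover {join_list(sections)}. "
        "Save it to the account folder."
    )


SOURCES = [
    "Salesforce",
    "recent news",
    "the 10-K",
    "their exec LinkedIn posts",
    "our last call notes",
]
SECTIONS = [
    "what they do",
    "what's changed in the last quarter",
    "where we fit",
    "three openers for the first call",
]

prompt = build_prompt("Northwind", SOURCES, SECTIONS)
print(prompt)
```

For an account with no 10-K on file, drop that entry from SOURCES and the sentence still reads correctly.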

Why this works

Prompt

List the sections you want. "What they do, what's changed, where we fit, three openers" gives Claude the page structure up front, so the brief reads like yours instead of a generic company profile.

Prompt

Set a time window. "In the last quarter" forces the research toward recent filings, hires, and news, so the openers tie to a live trigger rather than evergreen facts.

Source

Combine internal and public sources. Naming Salesforce alongside the 10-K and LinkedIn means the brief opens with where you left off, then layers public signals on top, not the other way around.

Source

Put your files in the working folder. With your last call notes and the saved 10-K there, Claude reads them in place and writes the brief back next to them.
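Two of these ideas, the time window and internal sources first, amount to a filter and a sort. The sketch below illustrates that logic only; it is not how Claude processes the prompt. It assumes "last quarter" means the trailing 90 days, and the as-of date, the Signal type, order_signals, and the old press release are all hypothetical.

```python
from dataclasses import dataclass
from datetime import date, timedelta


@dataclass
class Signal:
    """Hypothetical record for one piece of research."""
    name: str
    when: date
    internal: bool  # True for your own notes or CRM data, False for public sources


def order_signals(signals, as_of, window_days=90):
    """Keep signals inside the window; list internal ones first, newest first."""
    cutoff = as_of - timedelta(days=window_days)  # assumption: trailing 90 days
    recent = [s for s in signals if cutoff <= s.when <= as_of]
    return sorted(recent, key=lambda s: (not s.internal, -s.when.toordinal()))


signals = [
    Signal("northwind-10K-FY25.pdf", date(2026, 2, 18), internal=False),
    Signal("account-plan.docx", date(2026, 1, 9), internal=True),
    Signal("last-call-notes.docx", date(2026, 3, 12), internal=True),
    Signal("old-press-release", date(2025, 6, 1), internal=False),  # hypothetical
]

ordered = [s.name for s in order_signals(signals, as_of=date(2026, 3, 31))]
print(ordered)
# ['last-call-notes.docx', 'account-plan.docx', 'northwind-10K-FY25.pdf']
```

"Last quarter" could also mean the previous calendar or fiscal quarter. If the difference matters to you, put explicit dates in the prompt.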

Get a better draft

Practice

Add an example to match. Drop a brief you like into the folder and Claude matches its structure and voice.

Practice

Ask it to flag uncertainty. Add "flag anything you're not confident about" so you know where to look first when you review the draft.

Make Claude work for you

A plugin skill is a starting point. Customize it with your own practices and expertise, or save what you've done as a skill of your own. It takes a few minutes of conversation, and from then on the skill runs to your standards.

Make what we've done in this task so far into a skill, or edit the /account-research skill with my feedback.

Working folder: Accounts

Make it repeatable

Run it before every prospecting block

The brief should be waiting before you open the account, not built while the prospect is on hold. Ask Claude to set up a scheduled task, or open Scheduled in the sidebar, and the customized skill works through your target list ahead of each prospecting block.

Set up a scheduled task for every Monday at 7am: run /account-research on the next five accounts in my target list and write each brief to the matching folder under Accounts.

Working folder: Accounts

Scheduled task (Active): Weekly account briefs

Runs /account-research on the next five accounts in the target list and writes each brief to its account folder.

Every Monday at 7:00 AM
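The task combines two rules: when to run and which accounts come next. This is a minimal sketch of those rules, not how Claude's scheduler works. It assumes "next five" means the first five accounts without a brief yet and uses local time with no time zone handling. The names next_run and next_batch, and every account other than Northwind, are hypothetical.

```python
from datetime import datetime, timedelta
from pathlib import Path


def next_run(now):
    """Hypothetical helper: the first Monday 7:00 AM strictly after `now`."""
    run = now.replace(hour=7, minute=0, second=0, microsecond=0)
    run += timedelta(days=-now.weekday() % 7)  # Monday is weekday 0
    if run <= now:  # it is Monday and 7:00 has already arrived
        run += timedelta(days=7)
    return run


def next_batch(targets, briefed, size=5):
    """Hypothetical helper: first `size` targets that have no brief yet."""
    return [account for account in targets if account not in briefed][:size]


# Placeholder target list; only Northwind comes from this guide.
targets = ["Northwind", "Account B", "Account C", "Account D",
           "Account E", "Account F", "Account G"]
batch = next_batch(targets, briefed={"Northwind"})
folders = [Path("Accounts") / account for account in batch]  # where briefs would go

print(next_run(datetime(2026, 3, 12, 9, 0)))  # 2026-03-16 07:00:00
print(batch)
```

If "next five" means something else on your team, such as the five with the soonest calls, say so in the task prompt.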

Share with your teammates

Your customized /account-research now carries your ideal customer profile (ICP), your section order, and your opener style. Share it so every rep on the team researches accounts the same way and managers see a consistent brief no matter who built it.

Going forward