Account tracking

Account health in green/yellow/red with this week's two moves.

10 min · Sales · Claude Cowork

1. Set up

Try a plugin

The Sales plugin ships with /pipeline-review and other customer success skills as a starting point, already structured to weigh usage, tickets, and sentiment into one health rating. If your admin manages plugins and this one isn't available yet, skip this step. The prompt below works without it.

Sales: Skills for account research, call prep, pipeline review, and account health
/pipeline-review: Score account health from usage, tickets, NPS, and the success plan
/call-summary: Cluster a folder of call transcripts into themes with counts and quotes

Connect your tools

Claude Cowork is more powerful when it works directly with your systems. You control permissions and access.

Navigate to Customize → Connectors in Cowork to set up.

Salesforce
Zendesk (custom connector): Read open and recently solved tickets so the health call reflects what support is actually seeing.
Google Drive

Set your working folder

Drag the files you'll use (the usage export, the success plan, the latest NPS responses) into one folder on your machine, then point Cowork at it. Cowork reads from that folder and writes the health summary back to it. If you track this account on an ongoing basis, create a Cowork project from the folder so your health criteria, instructions, and memory stay attached.

Accounts / Northwind / health
usage-export-apr.csv    Apr 25, 2026    64 KB
success-plan.docx       Feb 3, 2026     38 KB
nps-responses-q1.csv    Apr 2, 2026     12 KB

In Cowork’s chat bar: Accounts / Northwind / health
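
If you keep one of these folders per account, a quick check that each has all three inputs can save you a thin summary. Here is a minimal sketch, assuming your files follow the naming pattern of the Northwind example. The glob patterns and the `missing_inputs` helper are hypothetical and are not part of Cowork.

```python
from pathlib import Path

# Assumption: patterns generalized from the three example file names.
EXPECTED = {
    "usage export": "usage-export-*.csv",
    "success plan": "success-plan.docx",
    "NPS responses": "nps-responses-*.csv",
}


def missing_inputs(folder):
    """Hypothetical helper: list the inputs with no matching file in folder."""
    folder = Path(folder)
    return [
        label
        for label, pattern in EXPECTED.items()
        if not any(folder.glob(pattern))  # no file matched this pattern
    ]
```

For example, `missing_inputs("Accounts/Northwind/health")` returns an empty list once all three files are in place. Tickets are left out of the check because they come from the Zendesk connector, not the folder.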

2. The prompt

Copy this into Claude Cowork

From the usage data, open Zendesk tickets, NPS responses, and success plan for Northwind, write the account health summary to the account folder: call it red, yellow, or green with the reason in one or two sentences, then the two actions to take this week.

Working folder: Accounts / Northwind / health

Why this works

Prompt

Give a fixed set of answers. "Red, yellow, or green" makes Cowork commit to one status instead of hedging, and "with the reason" means the call is defensible when leadership asks.

Prompt

Say how many items you want. "Two actions I should take this week" keeps the output to what you'll actually do before Friday, not a backlog of everything that could help.

Source

Name the sources to weigh together. Naming usage, tickets, NPS, and the success plan together means health is weighed across product, support, sentiment, and goals, not just whichever dashboard you checked last.

Source

Include the goals to measure against. The success plan and usage export sit in the working folder, so the health call is measured against the goals you actually agreed with the customer.
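
The four points above can be sketched as a simple rule: rate each source, let the worst rating set the status, and keep only two actions. This is an illustration of the output's shape, not how Cowork or /pipeline-review scores health. The field names, thresholds, action text, and "worst signal wins" rule are all assumptions, and the sample numbers are made up.

```python
from dataclasses import dataclass

SEVERITY = {"green": 0, "yellow": 1, "red": 2}  # the fixed set of answers


@dataclass
class Signals:  # hypothetical fields, grouped by source
    active_seats: int     # usage export
    seat_goal: int        # success plan
    urgent_tickets: int   # open Zendesk tickets
    nps_scores: list      # 0-10 survey responses, assumed non-empty
    milestones_done: int  # success plan
    milestones_due: int   # success plan


def nps(scores):
    """Percent promoters (9-10) minus percent detractors (0-6)."""
    promoters = sum(s >= 9 for s in scores)
    detractors = sum(s <= 6 for s in scores)
    return 100 * (promoters - detractors) / len(scores)


def band(value, green_at, yellow_at):
    """Map a higher-is-better value to one status."""
    if value >= green_at:
        return "green"
    return "yellow" if value >= yellow_at else "red"


def health_call(s):
    """Return (status, reason, two actions). All thresholds are assumptions."""
    adoption = s.active_seats / s.seat_goal  # measured against the agreed goal
    progress = s.milestones_done / s.milestones_due
    score = nps(s.nps_scores)
    checks = [  # (status, detail, action)
        (band(adoption, 0.9, 0.7), f"usage at {adoption:.0%} of seat goal",
         "Review adoption with the customer"),
        # Negated so that fewer tickets counts as a higher value.
        (band(-s.urgent_tickets, 0, -2), f"{s.urgent_tickets} urgent ticket(s) open",
         "Follow up with support on open tickets"),
        (band(score, 30, 0), f"NPS at {score:.0f}",
         "Reach out to detractors"),
        (band(progress, 0.9, 0.6), f"{progress:.0%} of due milestones done",
         "Revisit success plan milestones"),
    ]
    # Worst first; the sort is stable, so ties keep the order above.
    checks.sort(key=lambda c: SEVERITY[c[0]], reverse=True)
    top_two = checks[:2]
    return top_two[0][0], "; ".join(c[1] for c in top_two), [c[2] for c in top_two]


# Made-up sample values.
status, reason, actions = health_call(Signals(60, 100, 1, [9, 10, 8, 6], 3, 3))
print(status, "|", reason)  # red | usage at 60% of seat goal; 1 urgent ticket(s) open
```

Letting the worst signal decide is a cautious choice: finished milestones can't hide weak usage. A weighted average is a reasonable alternative if your team prefers it.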

Get a better draft

Practice: Add an example to match. Drop an example you like into the folder and Cowork matches your structure and voice.

Practice: Ask it to flag uncertainty. Add "flag anything you're not confident about" so you know where to look first when you review the draft.

3. Make Cowork work for you

A plugin skill is a starting point. Customize it with your own practices and expertise, or save what you've done as a skill of your own. After a few minutes of conversation, it runs with your standards from then on. Ask Cowork:

Make what we've done in this task so far into a skill, or edit the /pipeline-review skill with my feedback.

Working folder: Accounts

4. Make it repeatable

Run it across your book every week

Health should be tracked continuously, not checked only when something breaks. Type /schedule in the prompt, or open Scheduled in the Cowork sidebar, and the customized skill writes a fresh summary for every account in your book each week.

/schedule Every Monday at 7am, run /pipeline-review for each account in my book and write the summary to the matching health folder under Accounts. Roll up anything red into one digest at the top.

Working folder: Accounts

Scheduled task (Active): Weekly account health

Runs /pipeline-review for every account in your book and writes the summary to its health folder, with red accounts rolled up into one digest.

Every Monday at 7:00 AM
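
To picture what the weekly run leaves behind, here is a minimal sketch of the write-and-roll-up step, assuming each account already has a status and a reason. It is not Cowork's implementation. The `write_weekly` helper and both file names are hypothetical, and reading "at the top" as the top level of the Accounts folder is an assumption.

```python
from pathlib import Path


def write_weekly(root, results):
    """Hypothetical helper. results maps account name -> (status, reason)."""
    root = Path(root)
    root.mkdir(parents=True, exist_ok=True)

    # One summary per account, in its matching health folder.
    for account, (status, reason) in results.items():
        folder = root / account / "health"
        folder.mkdir(parents=True, exist_ok=True)
        # Assumed file name; each run overwrites last week's summary.
        (folder / "health-summary.txt").write_text(
            f"{status.upper()}: {reason}\n", encoding="utf-8"
        )

    # Collect only the red accounts, alphabetically, into one digest.
    red = sorted(a for a, (status, _) in results.items() if status == "red")
    lines = [f"Red accounts: {len(red)}"]
    lines += [f"{account}: {results[account][1]}" for account in red]
    digest = "\n".join(lines)

    # Assumed file name and location for the digest.
    (root / "red-digest.txt").write_text(digest + "\n", encoding="utf-8")
    return digest
```

Called as `write_weekly("Accounts", results)`, it gives you one file to open on Monday morning, with the per-account detail waiting in each health folder. If you want a history, add the date to the file names instead of overwriting.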

5. Share with your teammates

Your customized /pipeline-review now carries your usage thresholds, your risk rules, and your summary format. Share it so every CSM scores health the same way and red, yellow, and green mean the same thing across the whole book.

Going forward