Recap your ad performance

A performance summary, recommendation on what to improve, and a deck shared in Slack.

10 min · Marketing · Claude Cowork

Set up

Try a plugin

The Marketing plugin ships with /performance-report and other performance-reporting skills as a starting point, already structured to compare spend, reach, and conversion across platforms and write the readout. If your admin manages plugins and this one isn't available yet, skip this step. The prompt below works without it.

Marketing: Create content, plan campaigns, and analyze performance across marketing channels. Maintain brand voice consistency, track competitors, and report on what’s working.
/performance-report: Build a marketing performance report with key metrics, trend analysis, wins and misses, and prioritized recommendations.
/campaign-plan: Generate a full campaign brief with objectives, audience, messaging, channel strategy, content calendar, and success metrics.

Connect your tools

When Claude Cowork connects directly to your systems, it can pull current data itself instead of relying on manual exports. You control permissions and access.

Navigate to Customize → Connectors in Cowork to set them up.

HubSpot: Pull campaign performance and attribution so the recap ties spend to pipeline.
BigQuery (optional): Query ad-platform and GA4 data from your warehouse instead of pulling exports.
Google Drive

Set your working folder

Drag the files you'll use (the platform exports, the campaign brief, last period's recap deck) into one folder on your machine, then point Cowork at it. Cowork reads from it and writes the analysis, recap deck, and artifact link back to it. If you'll report on this campaign every week, create a Cowork project from that folder so the data sources, instructions, and scheduled runs stay attached.

Campaigns / Spring-Launch / performance

File                     Date           Size
google-ads-export.csv    Apr 26, 2026   412 KB
meta-ads-export.csv      Apr 26, 2026   288 KB
ga4-conversions.csv      Apr 26, 2026   96 KB
recap-deck-wk16.pptx     Apr 19, 2026   1.4 MB

In Cowork’s chat bar: Campaigns / Spring-Launch / performance
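
If you refill this folder by hand each week, a quick check can catch a missing export before you run the prompt. This is a minimal sketch, not a Cowork feature: the file names come from the listing above, while the missing_inputs helper and the deck name pattern are assumptions.

```python
import tempfile
from pathlib import Path

# Export names taken from the example folder listing.
EXPORTS = ("google-ads-export.csv", "meta-ads-export.csv", "ga4-conversions.csv")
# Assumption: prior decks follow the recap-deck-wkNN.pptx naming pattern.
DECK_PATTERN = "recap-deck-*.pptx"


def missing_inputs(folder: Path) -> list:
    """Hypothetical helper: list the expected inputs not found in the folder."""
    missing = [name for name in EXPORTS if not (folder / name).is_file()]
    if not any(folder.glob(DECK_PATTERN)):
        missing.append(DECK_PATTERN)
    return missing


# Demo in a throwaway folder that deliberately lacks the Meta export.
with tempfile.TemporaryDirectory() as tmp:
    demo = Path(tmp)
    for name in ("google-ads-export.csv", "ga4-conversions.csv", "recap-deck-wk16.pptx"):
        (demo / name).touch()
    missing = missing_inputs(demo)

print(missing)  # ['meta-ads-export.csv']
```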

The prompt

Copy this into Claude Cowork

Analyze this campaign's ad performance and build the recap deck: what worked, what didn't, and what we change next time. Post a digest to the team Slack with the top three movers, and create a shared artifact I can refresh from the underlying data.

Why this works

Prompt

Ask for what to do next, with the data behind it. "What worked, what didn't, and what we change" means the analysis ends in a recommendation, not a table.
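
One way to picture the difference: each row of the table ends in an action, with the number that justifies it. This is a rough sketch, not how Cowork decides. The cost-per-acquisition (CPA) target, the 20% bands, the recommend helper, and all figures are made-up assumptions.

```python
TARGET_CPA = 30.0  # Assumption: placeholder target cost per acquisition.


def recommend(spend: float, conversions: int, target: float = TARGET_CPA) -> str:
    """Hypothetical rule: turn spend and conversions into an action plus evidence."""
    if conversions == 0:
        return "pause (spend with no conversions)"
    cpa = spend / conversions
    # Assumption: 20% bands around the target separate scale, hold, and cut.
    if cpa <= 0.8 * target:
        action = "scale"
    elif cpa >= 1.2 * target:
        action = "cut"
    else:
        action = "hold"
    return f"{action} (CPA ${cpa:.2f} vs ${target:.2f} target)"


# Illustrative (spend, conversions) pairs, not real results.
campaigns = {
    "Brand search": (1200.0, 60),
    "Retargeting": (900.0, 30),
    "Prospecting": (1500.0, 30),
}
for name, (spend, conversions) in campaigns.items():
    print(f"{name}: {recommend(spend, conversions)}")
# Brand search: scale (CPA $20.00 vs $30.00 target)
# Retargeting: hold (CPA $30.00 vs $30.00 target)
# Prospecting: cut (CPA $50.00 vs $30.00 target)
```

If your team already has thresholds like these, stating them in the prompt should keep the recommendations tied to your targets.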

Prompt

Set a length limit. "Top three movers" keeps the Slack post short enough that the team actually reads it.
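
The prompt leaves "mover" undefined, so here is one possible reading: rank campaigns by the size of their week-over-week change, in either direction, and keep three. This is a minimal sketch that assumes cost per acquisition (CPA) is the metric. The top_movers helper and all numbers are hypothetical.

```python
def top_movers(previous: dict, current: dict, n: int = 3) -> list:
    """Hypothetical helper: the n largest relative changes, up or down."""
    changes = [
        (name, (current[name] - old) / old)
        for name, old in previous.items()
        if name in current and old  # Skip dropped campaigns and zero baselines.
    ]
    # Rank by magnitude so big improvements and big regressions both surface.
    changes.sort(key=lambda item: abs(item[1]), reverse=True)
    return changes[:n]


# Assumption: made-up CPA values for two consecutive weeks.
last_week = {"Brand search": 20.0, "Retargeting": 30.0, "Prospecting": 40.0, "Video": 25.0}
this_week = {"Brand search": 19.0, "Retargeting": 21.0, "Prospecting": 50.0, "Video": 30.0}

digest = [f"{name}: CPA {change:+.0%}" for name, change in top_movers(last_week, this_week)]
print("\n".join(digest))
# Retargeting: CPA -30%
# Prospecting: CPA +25%
# Video: CPA +20%
```

Relative change can overweight small campaigns, so name the metric and any minimum spend in the prompt if that matters to your team.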

Prompt

Ask for an output you can refresh. A shared artifact gives stakeholders one link, so you don't re-send the deck every time the data updates.
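
The general idea behind a refreshable output is that its location stays fixed while its contents are rebuilt from the source. This sketch shows that idea with local files and is not how Cowork artifacts are implemented. The file names, the spend column, the refresh helper, and the figures are all assumptions.

```python
import csv
import tempfile
from pathlib import Path


def refresh(source: Path, output: Path) -> None:
    """Hypothetical helper: recompute from the source and overwrite the same output."""
    with source.open(newline="") as handle:
        # Assumption: the export has a numeric column named "spend".
        total = sum(float(row["spend"]) for row in csv.DictReader(handle))
    output.write_text(f"Total spend: ${total:,.2f}")


with tempfile.TemporaryDirectory() as tmp:
    source, output = Path(tmp) / "export.csv", Path(tmp) / "recap.txt"

    source.write_text("campaign,spend\nA,100\nB,250\n")  # Made-up figures.
    refresh(source, output)
    first = output.read_text()

    source.write_text("campaign,spend\nA,100\nB,400\n")  # The data updates.
    refresh(source, output)  # Same output path, new contents.
    second = output.read_text()

print(first)   # Total spend: $350.00
print(second)  # Total spend: $500.00
```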

Source

Put the sources in one place. Google, Meta, and GA4 exports sit in one working folder, so the analysis joins spend to conversion across platforms without you stitching CSVs.
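
For a sense of the stitching you skip, here is a minimal sketch of that join: normalize each platform's spend columns, then left-join GA4 conversions on platform and campaign. The column names, the join key, the helpers, and every figure are assumptions. Real exports will differ, and Cowork may join them another way.

```python
import csv
import io

# Assumption: made-up rows and column names standing in for the three exports.
GOOGLE = "Campaign,Cost\nBrand search,1200\nProspecting,800\n"
META = "Campaign name,Amount spent\nProspecting,1500\nVideo,500\n"
GA4 = (
    "source,campaign,conversions\n"
    "google,Brand search,60\ngoogle,Prospecting,20\nmeta,Prospecting,30\n"
)


def rows(text: str) -> list:
    """Hypothetical helper: parse CSV text into a list of dicts."""
    return list(csv.DictReader(io.StringIO(text)))


# Key on (platform, campaign) because the same name can run on both platforms.
spend = {("google", r["Campaign"]): float(r["Cost"]) for r in rows(GOOGLE)}
spend.update({("meta", r["Campaign name"]): float(r["Amount spent"]) for r in rows(META)})
conversions = {(r["source"], r["campaign"]): int(r["conversions"]) for r in rows(GA4)}

# Left join: keep every spend row, with None where there are no GA4 conversions.
cpa = {}
for key, cost in spend.items():
    count = conversions.get(key, 0)
    cpa[key] = cost / count if count else None

for key, value in cpa.items():
    print(key, value)
# ('google', 'Brand search') 20.0
# ('google', 'Prospecting') 40.0
# ('meta', 'Prospecting') 50.0
# ('meta', 'Video') None
```

The left join keeps spend that has no matching conversions visible, which may mean either a weak campaign or a naming mismatch between exports.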

Get a better draft

Practice

Add an example to match. Drop a recap you like into the folder and Cowork matches its structure and voice.

Practice

Ask for options. Add "draft three versions with different angles" and pick the one that works best.

Make Cowork work for you

A plugin skill is a starting point. Customize it with your own practices and expertise, or save what you've done as a skill of your own. It takes a few minutes of conversation, and the skill runs to your standards from then on.

Make what we've done in this task so far into a skill, or edit the /performance-report skill with my feedback.

Make it repeatable

Run it on a schedule

The performance recap is due the same morning every week. Type /schedule in the prompt, or open Scheduled in the Cowork sidebar, and the customized skill pulls fresh data, refreshes the artifact, rebuilds the deck, and posts the digest automatically.

/schedule Every Monday at 8am, run /performance-report against the connected ad platforms for this campaign, refresh the artifact, write the recap deck to the performance folder, and post the top-three digest to #paid-media.

Scheduled task (active)
Weekly ad performance recap

Runs /performance-report against the connected ad platforms, refreshes the artifact, writes the recap deck to the performance folder, and posts the top-three digest to #paid-media.

Every Monday at 8am, weekly
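
It helps to know which dates a Monday 8am run should cover. This sketch works that out under two assumptions that the schedule does not state: each run reports on the previous Monday through Sunday, and the "wk" number in the deck name is the ISO week. The next_run helper is hypothetical, time zones are ignored, and Cowork handles the actual scheduling.

```python
from datetime import datetime, timedelta


def next_run(now: datetime) -> datetime:
    """Hypothetical helper: the first Monday 8:00 strictly after now."""
    days_ahead = -now.weekday() % 7  # Monday is 0, so this is 0 on a Monday.
    run = (now + timedelta(days=days_ahead)).replace(
        hour=8, minute=0, second=0, microsecond=0
    )
    # On a Monday at or after 8:00, move to the following week.
    return run if run > now else run + timedelta(days=7)


run = next_run(datetime(2026, 4, 26, 18, 0))  # Export date in the example folder.
# Assumption: the run covers the seven days ending the day before it.
start = run.date() - timedelta(days=7)
end = run.date() - timedelta(days=1)
# Assumption: "wk" in the deck name is the ISO week number.
deck = f"recap-deck-wk{start.isocalendar()[1]}.pptx"

print(run)         # 2026-04-27 08:00:00
print(start, end)  # 2026-04-20 2026-04-26
print(deck)        # recap-deck-wk17.pptx
```

If your reporting week starts on a different day, say so in the /schedule prompt.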

Share with your teammates

Your customized /performance-report now carries your KPI definitions, your deck template, and your artifact layout. Share it so every campaign owner reports the same way, and leadership reads one consistent recap no matter which program it came from.
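
Consistent recaps depend on everyone dividing the same numbers. As a small sketch of what written-down KPI definitions can look like, the example below fixes a numerator and denominator for four common ratios. The KPI choice, field names, compute_kpis helper, and figures are assumptions, and this is not the format a skill uses.

```python
# Assumption: each KPI is defined once as (numerator field, denominator field).
KPIS = {
    "CTR": ("clicks", "impressions"),   # Click-through rate.
    "CPC": ("spend", "clicks"),         # Cost per click.
    "CVR": ("conversions", "clicks"),   # Conversion rate, per click.
    "CPA": ("spend", "conversions"),    # Cost per acquisition.
}


def compute_kpis(totals: dict) -> dict:
    """Hypothetical helper: apply the shared definitions, None on a zero denominator."""
    return {
        name: totals[num] / totals[den] if totals[den] else None
        for name, (num, den) in KPIS.items()
    }


# Made-up totals for one campaign.
report = compute_kpis(
    {"spend": 1200.0, "impressions": 40000, "clicks": 800, "conversions": 60}
)
print(report)  # {'CTR': 0.02, 'CPC': 1.5, 'CVR': 0.075, 'CPA': 20.0}
```

The denominator is the part worth spelling out: a conversion rate per click and one per session give different numbers from the same campaign.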

Going forward