Adapt a standard textbook page to every reading level

Claude Opus 5.5 reads a single source page in detail and returns a finished file for each audience that needs it. Here, one textbook spread becomes a slide deck and reading handouts at three levels.

15 min · Education · Claude Cowork

1. Describe the task

Claude Opus 5.5 reads a photographed or scanned page closely enough to pick up small text, diagram labels, and captions, then produces each version of the materials to your description. The same approach works for a lesson at three reading levels, a training doc for different experience levels, onboarding guides for different roles, or customer docs for different audiences. Opus 5.5 is also stronger at producing and reviewing its own document and slide output, so the files come back more complete and correct on the first pass.

Here, a single textbook spread on plate tectonics becomes a slide deck, three reading handouts, and an exit ticket for one class period.

I've attached:

  • tectonics-textbook-p214-215.jpg (the source spread, including the diagram and sidebar)
  • state-standards-ess2.txt (the standards these need to map to)
  • my-class-roster-levels.csv (which students are at which reading level: A below grade, B at grade, C above)

From the textbook spread, build me:

  1. One slide deck (8–10 slides) covering the core ideas, with the diagram redrawn simply on its own slide
  2. Three versions of a one-page reading handout — Level A, B, C — same concepts, different vocabulary and sentence length
  3. A short exit-ticket worksheet (3 questions) that checks the standard, same questions for everyone

Keep every version on the same concepts and the same standard. List the vocabulary you simplified for Level A.
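If you want to check the roster before attaching it, or work out how many copies of each handout to print, a short script can group students by level. This is a minimal sketch, assuming the CSV has columns named "name" and "level"; those column names, the helper students_by_level, and the sample rows are hypothetical, so adjust them to match your file.

```python
import csv
import io
from collections import defaultdict


def students_by_level(csv_text):
    """Hypothetical helper: group student names by reading level (A, B, or C)."""
    groups = defaultdict(list)
    # Assumption: the roster has "name" and "level" columns.
    for row in csv.DictReader(io.StringIO(csv_text)):
        level = row["level"].strip().upper()
        # Stop on any level other than the three the prompt defines.
        if level not in {"A", "B", "C"}:
            raise ValueError(f"unknown level {level!r} for {row['name']}")
        groups[level].append(row["name"].strip())
    return dict(groups)


# Hypothetical placeholder rows, not real roster data.
sample = "name,level\nStudent 1,A\nStudent 2,B\nStudent 3,b\nStudent 4,C\n"
groups = students_by_level(sample)
for level in sorted(groups):
    print(f"Level {level}: {len(groups[level])} handout(s)")
```

Rejecting unknown levels catches roster typos before a student ends up without a matching handout.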

2. Give Claude context

Attach the page as a photo or scan, the standards or learning objectives it needs to map to, and your rules for each version. Opus 5.5 reads the small text and diagram labels reliably at this resolution, so the full spread works without cropping to the section you want.

Make sure the model picker is set to Opus 5.5. With file creation, the deck and handouts come back as real .pptx and .docx files.

Required context

  • The page as a photo, scan, or PDF
  • The standards or learning objectives the materials should map to
  • In the prompt, your rules for each version: how many, what changes, what stays the same

3. What Claude creates

Claude reads the page, including the diagram and any sidebar text, and builds the materials the way you described. You get a slide deck, the three reading handouts as separate .docx files, and the exit ticket — each mapped to the standard you named. A short note lists what vocabulary was simplified at each level and anything from the page that didn't fit.

Built from tectonics-textbook-p214-215.jpg, mapped to ESS2-1 and ESS2-2.

Attached: tectonics-slides.pptx (9 slides) · tectonics-reading-A.docx · tectonics-reading-B.docx · tectonics-reading-C.docx · tectonics-exit-ticket.docx

All three handouts cover: plate boundaries (convergent, divergent, transform), what drives plate motion, two surface results (mountains, trenches). Level C adds the mantle-convection sidebar; A and B leave it out.

Vocabulary simplified for Level A: lithosphere → "Earth's outer shell" · asthenosphere → "the softer layer below" · subduction → "one plate slides under another." Sentence length kept under 15 words.

Left out of all versions: the textbook's "Careers in Geology" box (not part of the standard you named).

The diagram on slide 4 is a simplified redraw: three boundary types, labeled, no extra annotation. The original's small inset map didn't reproduce clearly enough to include.
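The note says Level A sentences stay under 15 words, which you can spot-check yourself. This is a rough sketch, assuming you paste the handout's text into a string; the helper long_sentences and the sample text are hypothetical, and the sentence splitting is a simple punctuation rule that abbreviations such as "e.g." can trip up.

```python
import re


def long_sentences(text, limit=15):
    """Hypothetical helper: return (word_count, sentence) pairs at or over the limit."""
    # Assumption: sentences end in ., !, or ? followed by whitespace.
    sentences = re.split(r"(?<=[.!?])\s+", text.strip())
    # "Under 15 words" means 14 or fewer, so 15 or more is flagged.
    return [(len(s.split()), s) for s in sentences if len(s.split()) >= limit]


# Hypothetical handout text: one short sentence and one that runs long.
handout_a = (
    "Earth's outer shell is broken into plates. "
    "When two plates push together, one plate slides under another "
    "and a deep trench can form on the ocean floor."
)
for count, sentence in long_sentences(handout_a):
    print(f"{count} words: {sentence}")
```

Any sentence it prints can go back to Claude with a request to split it.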

4. Follow-up prompts

Continue the conversation with Claude to refine, expand, or explore further.

Add versions for more learners

The rules for each version are already stated, so adding a fourth takes one line. Opus 5.5 keeps to your earlier rules while adding the new version.

Add a Level A-EL version: same as Level A, with a glossary box of the five key terms in both English and Spanish, and one labeled-diagram question instead of question 3.

Rebuild the deck with a different emphasis

When the slides need to lead with a different idea, ask Claude to reorder them. The rebuilt deck comes back as a complete file.

Rebuild the slide deck so it opens with the surface results (mountains, trenches, earthquakes) and gets to boundary types second. Keep it to 9 slides.

Set it up to repeat

Without a project, you upload the page and restate your rules in each new conversation. In a project, the rules sit in project instructions and the unit's files stay with the project. You can drag the files in or, in the desktop app, point the project at the unit's folder so Claude reads them from your computer. Write the standards and version rules into project instructions once, and each page in that unit needs only a short prompt to produce the full set of files.

Build the deck, three reading handouts, and exit ticket for tectonics-textbook-p218-219.jpg. Use the standards and version rules in project instructions.
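Because only the filename changes from one page to the next, the prompts for a whole unit can be generated from a list of files. This is a small sketch, assuming the source pages are .jpg files named like the two in this walkthrough; the helper page_prompts is hypothetical.

```python
# The prompt wording above, with the filename as a placeholder.
TEMPLATE = (
    "Build the deck, three reading handouts, and exit ticket for {page}. "
    "Use the standards and version rules in project instructions."
)


def page_prompts(filenames):
    """Hypothetical helper: return one prompt per page image, in name order."""
    # Assumption: source pages are .jpg files; other files are skipped.
    pages = sorted(name for name in filenames if name.lower().endswith(".jpg"))
    return [TEMPLATE.format(page=page) for page in pages]


files = [
    "tectonics-textbook-p218-219.jpg",
    "state-standards-ess2.txt",
    "tectonics-textbook-p214-215.jpg",
]
prompts = page_prompts(files)
for prompt in prompts:
    print(prompt)
```

Sorting by name keeps the pages in order as long as the page numbers have the same number of digits.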

5. Tricks, tips, and troubleshooting

Match the model to the work

Opus models are built for tasks that need close reading and a finished file at the end, like this one. Sonnet models are the everyday choice for drafting, planning, and back-and-forth on a lesson idea. Haiku models are the quick option for a fast answer or a simple rewrite. Here, the input is a dense page image and the output is a set of documents, so Opus 5.5 is the fit.

For more than one lesson, point a project at the folder

Without a project, you repeat your instructions and attach your files in every new conversation. In a project, your standards and version rules go in the project instructions, and the unit's source pages go in the project's files. Drag the pages in, or use the desktop app to point the project at their folder. The same prompt, with a new filename, then produces the full set of materials for each page.

Ask Claude to list its changes alongside the output

Whenever Claude rewrites, simplifies, or adapts something you gave it, add a line to the prompt asking for a list of what it changed and what it left out. Review that list: checking Claude's decisions replaces comparing every output to the original yourself.
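A list of changes can also be checked against the output itself. The sketch below takes the three Level A substitutions from the sample note and looks for original terms that slipped through or replacements that never appear. It assumes you paste the handout's text into a string; the helper check_substitutions and the sample text are hypothetical.

```python
# Substitutions as reported in the sample note for Level A.
SUBSTITUTIONS = {
    "lithosphere": "Earth's outer shell",
    "asthenosphere": "the softer layer below",
    "subduction": "one plate slides under another",
}


def check_substitutions(text, substitutions):
    """Hypothetical helper: list mismatches between the change list and the text."""
    # Ignore case and treat curly apostrophes as straight ones.
    normalized = text.lower().replace("\u2019", "'")
    problems = []
    for term, replacement in substitutions.items():
        if term.lower() in normalized:
            problems.append(f"still uses: {term}")
        if replacement.lower() not in normalized:
            problems.append(f"missing: {replacement}")
    return problems


# Hypothetical handout text with one term left unsimplified.
handout_a = (
    "Earth's outer shell moves over the softer layer below. "
    "Subduction forms trenches."
)
problems = check_substitutions(handout_a, SUBSTITUTIONS)
for problem in problems:
    print(problem)
```

Exact matching will also flag harmless rewordings, so treat each result as a place to look rather than a confirmed error.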

6. Ready to try for yourself?