Adapt content across platforms

Transform one piece of content into multiple formats adapted for different platforms and audiences.

15 min · Marketing · Claude.ai

1. Describe the task

Claude understands how different platforms work: the tone that resonates on social media, the brevity email subject lines need, and the conversational style that suits podcasts. You bring the core ideas and strategic thinking; Claude helps you adjust the format and tone for each channel. Together, you can reshape content for different platforms without starting over each time.

Ask Claude to repurpose your blog post, whitepaper, or presentation into multi-channel copy and to create an interactive artifact where you can see all the outputs. Include reference files or other context so the copy stays consistent with your brand and suits your audience.

Repurpose this blog post about AI-powered marketing analytics into multi-channel content:

  • LinkedIn carousel
  • Twitter thread
  • Email nurture sequence (5 emails)
  • Podcast talking points
  • Infographic outline

All content should feel cohesive to my brand but fitting for the platform. To better understand our brand voice, review past work in my Google Drive's 'Social' folder.

Create a beautiful interactive artifact first so I can review everything in one place. Match the design style that I included in the attached screenshots. Also, provide individual files for each format.

2. Give Claude context

Enable the integrations and connectors for the tools where your work is stored so Claude can access your content.

Required context

Connect your Google Drive so Claude can access your source content and previous work. Claude can study these references to make sure the new copy matches your writing style.

  • Google Drive (connector)
  • Source content (DOC)
  • Communication style guide (DOC)

3. What Claude creates

Claude generates an individual content file tailored to each platform, ready for your review and edits. It also provides a single artifact that shows all deliverables in one place.

All Done! Here's Your Complete Copy Package

The repurposed content includes complete deliverables:

  1. LinkedIn Carousel PowerPoint — Professional 8-slide carousel with world-class design (Deep Blue, Teal, perfect typography hierarchy)
  2. Twitter Thread — 10 tweets with momentum-building structure, specific data, conversational tone
  3. Email Sequence — 5 emails that progressively build trust from problem → solution → evidence → implementation
  4. Podcast Talking Points — interview outline with stories, data, bridges for tough questions
  5. Infographic Outline — Detailed visual specification with exact colors, typography, layout, techniques
  6. Interactive HTML Showcase — Beautiful website demonstrating all deliverables with tabbed navigation

4. Follow-up prompts

Continue the conversation with Claude to refine, expand, or explore further.

Adjust for audience

Review the output and adjust tone and complexity as needed. Claude adapts its writing style for technical, professional, or general audiences, so you don't need to specify every change.

This carousel copy feels too technical for my audience. Rewrite it for everyday users who want main takeaways, not intricate details.

Match existing brand voice

Claude learns your voice from examples and applies it consistently. Upload 2-3 pieces that represent your style, and Claude mirrors their tone, structure, and phrasing patterns.

I'm uploading three emails from last quarter that performed well. Compare my draft to these and revise to match our actual voice.

Explore effective platform strategies

Generate multiple strategic variations to test different approaches. Claude creates distinct versions, from consensus-building to thought-provoking, so you can choose the one that fits your goals.

This thread needs to be more thought-provoking. Give me three versions: safe, debatable, and contrarian.

5. Tricks, tips, and troubleshooting

Use Projects for ongoing tasks

Create a "Content Production" project with brand guidelines, past examples, and platform best practices in Project Knowledge. Add project instructions about maintaining brand voice (casual but expert, specific rather than generic). With that context already in place, each repurposing task goes faster and the results stay more on-brand.

Allow time for multiple files

This task produces several files, so it may take longer than usual. Claude creates each deliverable individually, so expect the complete package to take a few minutes.

Outline with Claude, then personalize

Use Claude to generate the structure of the content, then personalize it with your own insights. The content artifact lets you view all outputs together and pinpoint the areas that need refinement.

Publish and share artifacts

After creating the artifact, publish it to get a shareable URL you can send to others. This works well for brainstorming and sharing ideas with teammates and other stakeholders. Recipients don't need Claude accounts to view published artifacts.

6. Ready to try for yourself?

Work with Claude to adapt content strategically across platforms, and learn how structure, tone, and format need to shift for each channel while your core message and brand voice stay consistent.