Analyze campaign performance

Analyze campaign performance data to identify your best- and worst-performing channels, then get specific budget reallocation recommendations for next quarter.

10 min · Marketing · Claude

1. Describe the task

Compiling campaign data across multiple channels into a unified view takes hours of work. Claude handles the consolidation and analysis together, processing multiple data sources to spot channel patterns, identify reallocation opportunities, and deliver actionable recommendations.

Tell Claude to analyze your data and create an Excel dashboard and a Word report. Be explicit that you need actionable recommendations for next quarter, not just historical summaries. Ask Claude to identify patterns and opportunities in the data: what's working, what's not, and where to reallocate resources.

I'm running three campaigns targeting different customer segments. I have Q3 data showing impressions, clicks, conversions, and spend across social, search, and email.

Analyze performance and tell me:

  • Which campaigns and channels are working
  • Where to reallocate budget for Q4
  • What patterns I'm missing across segments

Create a dashboard and analysis report. I need to know what to do differently next quarter.

Context: Our target ROI is 300%+. Enterprise customers have 3x higher LTV than SMB. Industry benchmark is 200-250% ROI. I can shift up to 30% of budget based on performance.
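
The targets in this prompt only mean something once the metrics are defined. Here is a minimal sketch of one common set of definitions, useful for spot-checking a row of the dashboard. It assumes ROI means (revenue - spend) / spend and that your data includes a revenue figure, which the prompt does not list. The function names and sample numbers are hypothetical.

```python
TARGET_ROI = 3.00                           # 300%, from the prompt
BENCHMARK_LOW, BENCHMARK_HIGH = 2.00, 2.50  # 200-250%, from the prompt


def campaign_metrics(impressions, clicks, conversions, spend, revenue):
    """Hypothetical helper: ratio metrics, or None where the denominator is 0."""
    return {
        "ctr": clicks / impressions if impressions else None,
        "conversion_rate": conversions / clicks if clicks else None,
        "cpa": spend / conversions if conversions else None,
        # Assumption: ROI is net return divided by spend.
        "roi": (revenue - spend) / spend if spend else None,
    }


def rate_roi(roi):
    """Hypothetical helper: place an ROI against the target and benchmark."""
    if roi is None:
        return "no spend"
    if roi >= TARGET_ROI:
        return "meets target"
    if roi > BENCHMARK_HIGH:
        return "above benchmark, below target"
    if roi >= BENCHMARK_LOW:
        return "within benchmark"
    return "below benchmark"


# Made-up numbers for a single channel.
email = campaign_metrics(200_000, 5_000, 250, spend=10_000, revenue=45_000)
print(email["cpa"], email["roi"], rate_roi(email["roi"]))  # 40.0 3.5 meets target
```

If your team divides revenue by spend instead, the same row reads as 450% rather than 350%, so it is worth stating your definition in the prompt.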

2. Give Claude context

To get useful recommendations, give Claude your business context, such as your current metrics, target metrics, and industry benchmarks.
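
A small sketch shows why this context matters: the same data can produce a different winner once customer lifetime value (LTV) is included. It reads the prompt's "3x higher LTV" as three times the SMB value; the $400 SMB LTV, the segment numbers, and the helper names are hypothetical.

```python
SMB_LTV = 400.0  # Assumption: illustrative value only.
LTV = {"smb": SMB_LTV, "enterprise": 3 * SMB_LTV}  # 3x ratio from the prompt

# Made-up results: equal spend, half as many enterprise conversions.
segments = {
    "smb": {"spend": 12_000, "conversions": 100},
    "enterprise": {"spend": 12_000, "conversions": 50},
}


def cpa(name):
    """Hypothetical helper: cost per acquisition (lower is better)."""
    return segments[name]["spend"] / segments[name]["conversions"]


def ltv_per_dollar(name):
    """Hypothetical helper: lifetime value acquired per dollar spent."""
    return LTV[name] / cpa(name)


best_by_cpa = min(segments, key=cpa)
best_by_ltv = max(segments, key=ltv_per_dollar)
print(best_by_cpa, best_by_ltv)  # smb enterprise
```

On cost alone SMB looks twice as efficient ($120 versus $240 per conversion), but under these assumptions enterprise returns more lifetime value per dollar.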

Required context

Upload any data related to your campaign performance. Click the (+) button in the chat bar to browse your files, or drag and drop files into the chat box.

Campaign data (XLSX)

3. What Claude creates

Claude analyzes your marketing data and turns it into a strategic review that tells you where and how you can improve.

I've analyzed the Q3 campaign data across three campaigns, three channels, and three customer segments to identify performance patterns and budget optimization opportunities.

I created an Excel dashboard with executive metrics, campaign rankings using performance-based color coding, and channel breakdowns, plus a detailed analysis document detailing what's working, what's not, hidden opportunities like the enterprise-email synergy, and specific Q4 budget reallocation recommendations projected to increase net profit by $185K.

Excel Performance Dashboard:

  • Campaign Overview - ROI, CPA, conversion rate by campaign with conditional formatting highlighting top/bottom performers
  • Channel Analysis - Performance breakdown by channel with cross-channel attribution insights
  • Budget Optimization Model - Reallocation recommendations with projected impact

Word Detailed Analysis (10-15 pages):

  • Executive Summary
  • What Is Working: Top Performers & Success Patterns
  • What Is Not Working: Underperformers & Root Causes
  • Strategic Recommendations: Q4 Action Plan
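
To give a feel for what a Budget Optimization Model computes, here is one simple heuristic: move budget from channels below the ROI target to channels at or above it, up to the 30% limit from the prompt. This is an illustrative sketch, not the method behind the $185K projection. The proportional split, the constant-ROI projection, the function names, and the channel numbers are all assumptions.

```python
def reallocate(channels, target_roi=3.0, max_shift=0.30):
    """Hypothetical heuristic: return a new budget with the same total spend."""
    budget = {name: c["spend"] for name, c in channels.items()}
    donors = {n: c for n, c in channels.items() if c["roi"] < target_roi}
    winners = {n: c for n, c in channels.items() if c["roi"] >= target_roi}
    donor_spend = sum(c["spend"] for c in donors.values())
    if not winners or donor_spend == 0:
        return budget  # Nothing to move, or nowhere to move it.

    # Cap the move at max_shift of total budget and at what donors hold.
    shift = min(max_shift * sum(budget.values()), donor_spend)
    winner_roi = sum(c["roi"] for c in winners.values())
    for name, c in donors.items():   # Assumption: cut in proportion to spend.
        budget[name] -= shift * c["spend"] / donor_spend
    for name, c in winners.items():  # Assumption: add in proportion to ROI.
        budget[name] += shift * c["roi"] / winner_roi
    return budget


def projected_profit(channels, budget):
    """Assumption: each channel keeps its Q3 ROI at the new spend level."""
    return sum(budget[name] * c["roi"] for name, c in channels.items())


# Made-up Q3 results; ROI is a ratio, so 1.5 means 150%.
q3 = {
    "social": {"spend": 50_000, "roi": 1.5},
    "search": {"spend": 30_000, "roi": 2.5},
    "email": {"spend": 20_000, "roi": 4.0},
}
q3_budget = {name: c["spend"] for name, c in q3.items()}
q4_budget = reallocate(q3)
gain = projected_profit(q3, q4_budget) - projected_profit(q3, q3_budget)
print(round(q4_budget["email"]), round(gain))  # 50000 63750
```

The constant-ROI assumption is likely optimistic, since a channel may not hold its return at 2.5 times the spend. Ask Claude which assumptions sit behind its own projection.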

4. Follow-up prompts

Continue the conversation with Claude to refine, expand, or explore further.

Update past work

Ask Claude to reformat previous analyses so all your dashboards are consistent. Claude preserves your data and insights while restructuring each report to match the current format.

I'm attaching performance reviews from prior years. Reformat these older reports to match the new structure. Keep all the original data and insights; just reorganize them into the current template.

Add visual polish

Request visual touches that make your outputs easier to read and explore.

Enhance the spreadsheet by adding data visualizations (heat maps to show patterns, charts for larger trends) and dropdown menus for easy filtering.
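
A heat map like the one requested here is a grid of one metric with a color per cell. This sketch builds such a grid for ROI by segment and channel, assuming ROI is (revenue - spend) / spend. The color cutoffs borrow the 300% target and the 200% low end of the benchmark; the colors, helper names, and rows are hypothetical.

```python
from collections import defaultdict

# Made-up rows: (segment, channel, spend, revenue).
rows = [
    ("enterprise", "email", 4_000, 22_000),
    ("enterprise", "email", 1_000, 3_000),
    ("enterprise", "social", 5_000, 12_500),
    ("smb", "email", 2_000, 7_000),
    ("smb", "social", 8_000, 16_000),
]


def roi_grid(data):
    """Hypothetical helper: ROI per (segment, channel) from summed totals."""
    totals = defaultdict(lambda: [0, 0])  # key -> [spend, revenue]
    for segment, channel, spend, revenue in data:
        totals[segment, channel][0] += spend
        totals[segment, channel][1] += revenue
    return {key: (rev - spend) / spend
            for key, (spend, rev) in totals.items() if spend}


def color(roi):
    """Assumption: green meets target, yellow reaches benchmark, else red."""
    return "green" if roi >= 3.0 else "yellow" if roi >= 2.0 else "red"


grid = roi_grid(rows)
for (segment, channel), roi in sorted(grid.items()):
    print(segment, channel, f"{roi:.0%}", color(roi))
```

Summing spend and revenue before dividing weights each row by its spend. Averaging the two enterprise email ROIs directly would give 325% instead of 400%.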

5. Tricks, tips, and troubleshooting

Perform competitive benchmarking

Use Research to find industry benchmarks and compare your performance against them. Unlike a simple search, Research has Claude dig deeply across your connected tools and online sources. It takes a few minutes but delivers a thorough report with citations you can verify. Connecting multiple integrations gives Research more context, letting Claude cross-reference internal knowledge with external market data.

Open the actual Excel file, not just the preview

The chat preview shows only the basic table structure. The actual spreadsheet contains working formulas, color-coded cells, typography, and other formatting that may not appear in chat. Download and open the file to see the full sheet before requesting changes.
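
An XLSX file is a ZIP archive of XML parts, so you can also get a rough count of the features a preview may hide. This sketch assumes the usual layout with sheets under xl/worksheets/ and ignores extension elements, so treat the counts as approximate. The helper name is hypothetical, and the in-memory archive is a bare stand-in for a real workbook.

```python
import io
import xml.etree.ElementTree as ET
import zipfile

NS = "http://schemas.openxmlformats.org/spreadsheetml/2006/main"
TAGS = ("f", "conditionalFormatting", "dataValidation")  # "f" is a cell formula


def count_features(workbook):
    """Hypothetical helper: count TAGS elements across all worksheet parts."""
    counts = dict.fromkeys(TAGS, 0)
    with zipfile.ZipFile(workbook) as archive:  # Accepts a path or file object.
        for name in archive.namelist():
            # Assumption: sheets are stored under xl/worksheets/.
            if name.startswith("xl/worksheets/") and name.endswith(".xml"):
                root = ET.fromstring(archive.read(name))
                for tag in TAGS:
                    counts[tag] += sum(1 for _ in root.iter(f"{{{NS}}}{tag}"))
    return counts


# Stand-in archive holding one sheet with a single formula cell.
sheet = (f'<worksheet xmlns="{NS}"><sheetData><row r="1">'
         '<c r="C1"><f>(B1-A1)/A1</f><v>3.5</v></c>'
         '</row></sheetData></worksheet>')
demo = io.BytesIO()
with zipfile.ZipFile(demo, "w") as archive:
    archive.writestr("xl/worksheets/sheet1.xml", sheet)

print(count_features(demo)["f"])  # 1
```

Pass the path of your downloaded file in place of the stand-in. A formula count of zero suggests the cells hold static values.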

Work with messy data

Claude handles messy data, so upload your files as-is, even with mixed formats, inconsistent naming, or incomplete fields. Focus on collecting comprehensive information from several channels rather than formatting everything perfectly.
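
You don't need to do this cleanup yourself, but a sketch of what it can involve makes the results easier to check. The alias table, the US-style number format, the helper names, and the sample rows are assumptions for illustration, not a description of how Claude processes your file.

```python
# Assumption: these variants all name one of the three channels.
ALIASES = {
    "paid social": "social",
    "social media": "social",
    "paid search": "search",
    "e-mail": "email",
}


def normalize_channel(raw):
    """Hypothetical helper: lowercase, collapse spaces, then map aliases."""
    name = " ".join(raw.lower().split())
    return ALIASES.get(name, name)


def parse_amount(raw):
    """Hypothetical helper: parse '$1,200.50' or '3.5k'; None if unreadable."""
    text = raw.strip().lower().replace("$", "").replace(",", "")
    multiplier = 1
    if text.endswith("k"):  # Assumption: a trailing k means thousands.
        text, multiplier = text[:-1], 1000
    try:
        return float(text) * multiplier
    except ValueError:
        return None  # Keep the gap visible instead of recording zero spend.


messy = [("Paid  Social", "$1,200.50"), ("E-mail", "3.5k"), ("search", "n/a")]
clean = [(normalize_channel(c), parse_amount(s)) for c, s in messy]
print(clean)  # [('social', 1200.5), ('email', 3500.0), ('search', None)]
```

Treating missing spend as zero would inflate a channel's ROI, so ask Claude how it handled incomplete fields.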

6. Ready to try for yourself?

Work with Claude to transform campaign data into strategic recommendations that help you decide where to invest next quarter.