Analyze patterns in user feedback

Find recurring themes and pain points across user feedback to separate meaningful patterns from noise.

15 min · Product · Claude

1. Describe the task

Claude can read through all your customer feedback, then aggregate and analyze it in one place. Let Claude do the exhaustive reading and sorting so you can focus on improving the user experience.

Tell Claude which feedback sources to analyze and which questions you're trying to answer. Claude reads all your data at once, identifies themes across hundreds of comments, and synthesizes everything into workbooks that make qualitative feedback actionable.

Pull all Intercom conversations from the past 90 days. I'm also uploading our Q2 NPS survey responses (CSV) and notes from six user interviews we did last month (PDFs).

Read everything and tell me what patterns you're seeing:

  • What issues keep showing up across different feedback sources?
  • When people ask for different things, are they actually pointing to the same underlying need?
  • Which complaints seem most urgent based on how users describe them?
  • What's worth prioritizing vs what's noise?

Create a data workbook (Excel) organizing all the feedback by theme with filters so I can dig into specific issues. Include the source for each piece of feedback (Intercom, NPS, or interview) and use professional formatting with frozen headers
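The prompt's first question (which issues keep showing up across sources) can be made concrete with a minimal sketch. It assumes each comment has already been tagged with one theme, and the theme names, counts, and the `rank_themes` helper are all hypothetical. It illustrates one way to separate pattern from noise, not how Claude performs the analysis.

```python
from collections import Counter, defaultdict

# Hypothetical (source, theme) pairs, invented for illustration.
feedback = (
    [("Intercom", "slow export")] * 2
    + [("NPS", "slow export"), ("Interview", "slow export")]
    + [("Intercom", "dark mode")] * 5
    + [("NPS", "billing confusion"), ("Interview", "billing confusion")]
)


def rank_themes(rows):
    """Hypothetical helper: return (theme, distinct sources, mentions) rows."""
    mentions = Counter()
    sources = defaultdict(set)
    for source, theme in rows:
        mentions[theme] += 1
        sources[theme].add(source)
    table = [(theme, len(sources[theme]), mentions[theme]) for theme in mentions]
    # Assumption: breadth across sources outranks raw volume; volume breaks ties.
    return sorted(table, key=lambda row: (-row[1], -row[2], row[0]))


ranking = rank_themes(feedback)
for theme, n_sources, n_mentions in ranking:
    print(f"{theme}: {n_mentions} mentions across {n_sources} source(s)")
```

In this made-up sample, "dark mode" has the most mentions but ranks last because they all come from a single channel.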

2. Give Claude context

Use connectors to link the tools where your support conversations and feedback live, so Claude can access and analyze that data.

Required context

In Settings > Connectors, find and enable your Intercom connector.

Upload supplementary feedback that lives outside your connected tools: NPS responses, interview transcripts, feedback forms, and user research notes.

Click the (+) button in the chat bar to browse your files, or drag and drop them into the chat box.

Customer feedback data (CSV)
User transcripts (PDF)

3. What Claude creates

Claude links related feedback across your sources and organizes it into a data workbook you can filter, audit, and act on.

I've analyzed 347 feedback points across your support tickets, NPS responses, and interview transcripts.

Spreadsheet Data Breakdown:

  • The theme classification tab lets you audit Claude's work—see which feedback got tagged with which themes, check if anything was miscategorized, identify edge cases. This is your validation layer before presenting findings to stakeholders.
  • Trend analysis reveals velocity and direction. A complaint that appeared 5 times three months ago but 40 times last month tells a different story than one that's been steady. Claude tracks both the absolute numbers and the rate of change.
  • The quote repository is for persuasion—when you're pitching a roadmap item to leadership or writing a PRD, you need user voice, not summary statistics. This tab gives you the most representative, compelling quotes for each theme.
  • Feature request tracker helps you group related asks, estimate impact, and build a case for why something deserves prioritization (or doesn't).
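The trend analysis idea (absolute numbers plus rate of change) can be sketched as follows. The 5 and 40 come from the example above; the middle month, the steady series, and the `trend` helper are hypothetical, and compound monthly growth is an assumed choice of rate, not necessarily the one Claude uses.

```python
def trend(monthly_counts):
    """Hypothetical helper: return (absolute change, compound monthly growth).

    Counts are ordered oldest to newest. Growth is None when it is undefined
    (fewer than two months, or a starting count of zero).
    """
    first, last = monthly_counts[0], monthly_counts[-1]
    change = last - first
    intervals = len(monthly_counts) - 1
    if intervals < 1 or first == 0:
        return change, None
    # Assumption: compound growth per month is used as the "rate of change".
    return change, (last / first) ** (1 / intervals) - 1


# 5 and 40 are from the text; 14 and the steady series are invented.
rising = trend([5, 14, 40])
steady = trend([20, 21, 20])

for label, (change, growth) in (("rising", rising), ("steady", steady)):
    print(f"{label}: change {change:+d}, growth {growth:+.0%} per month")
```

The two series have similar three-month totals (59 and 61), so a single total would hide that only one of them is accelerating.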

4. Follow-up prompts

Continue the conversation with Claude to refine, expand, or explore further.

Improve the file output

Claude responds to design language and quality cues by adjusting formatting, typography, and visual elements. Review the first output, then ask for a more polished version with specific design direction.

Add visual polish to these files. For the document, refine with premium typography, sophisticated color schemes, and tighter formatting. For the spreadsheet, add charts to visualize trends, comparison tables, and callout boxes for key insights.

Compare segments

Break the analysis down by meaningful groups to see how patterns differ. Claude identifies which issues matter most to each segment, helping you prioritize high-value users or segment-specific needs.

Take the top three pain points and show me how they differ between enterprise and SMB customers. Are we solving the right problems for our highest-value segment?
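A segment comparison like this usually needs rates rather than raw counts, since the segments differ in size. A minimal sketch, assuming you know how many feedback items each segment contributed; every number, pain point name, and the `compare_segments` helper is hypothetical.

```python
from collections import Counter

# Hypothetical mention counts per segment, invented for illustration.
mentions = {
    "enterprise": {"slow export": 30, "SSO setup": 24, "billing confusion": 6, "dark mode": 2},
    "SMB": {"slow export": 45, "SSO setup": 9, "billing confusion": 60, "dark mode": 20},
}
# Hypothetical total feedback items received from each segment.
totals = {"enterprise": 80, "SMB": 200}


def compare_segments(mentions, totals, top_n=3):
    """Hypothetical helper: map each top pain point to its rate per segment."""
    overall = Counter()
    for counts in mentions.values():
        overall.update(counts)  # adds counts across segments
    top = [theme for theme, _ in overall.most_common(top_n)]
    # Divide by segment size so the larger segment does not dominate.
    return {
        theme: {seg: mentions[seg].get(theme, 0) / totals[seg] for seg in mentions}
        for theme in top
    }


comparison = compare_segments(mentions, totals)
for theme, rates in comparison.items():
    print(theme, {seg: f"{rate:.1%}" for seg, rate in rates.items()})
```

With these invented figures, "SSO setup" ranks third overall yet appears in 30% of enterprise feedback and under 5% of SMB feedback.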

Create a repeatable workflow

Turn workflows you’ve refined into reusable skills that bundle your instructions, templates, and preferences. Skills eliminate repetitive explanations and ensure consistent outputs for tasks you do regularly.

Help me create a skill for analyzing user feedback. I want to capture where I pull data from, my analysis methodology, and the output structure I prefer, so I can reuse this process without re-explaining it every time.
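To show what such a skill might capture, here is a rough sketch that drafts its instructions from the three pieces the prompt names: data sources, methodology, and output structure. The Markdown layout with `name` and `description` front matter is an assumption to check against the current skills documentation, and the skill name and `render_skill` helper are hypothetical.

```python
import json


def render_skill(name, description, sections):
    """Hypothetical helper: build skill instructions as Markdown text."""
    # Assumed layout: YAML front matter, then one heading per section.
    # json.dumps quotes the description so punctuation stays valid YAML.
    lines = ["---", f"name: {name}", f"description: {json.dumps(description)}", "---"]
    for heading, items in sections.items():
        lines += ["", f"## {heading}"]
        lines += [f"- {item}" for item in items]
    return "\n".join(lines) + "\n"


skill_text = render_skill(
    "user-feedback-analysis",  # hypothetical skill name
    "Find recurring themes and pain points across user feedback.",
    {
        "Data sources": [
            "Intercom conversations from the past 90 days",
            "NPS survey responses (CSV)",
            "User interview notes (PDF)",
        ],
        "Methodology": [
            "Tag each item with a theme and keep its source",
            "Track absolute counts and rate of change",
        ],
        "Output": ["Excel workbook organized by theme, with filters and frozen headers"],
    },
)
print(skill_text)
```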

5. Tricks, tips, and troubleshooting

Work with messy data

Don't spend time formatting feedback into perfect columns before uploading. Claude handles messy data such as mixed formats, incomplete fields, typos, and even handwritten notes you've transcribed. Focus your energy on collecting comprehensive feedback, not cleaning it.

Watch for echo chamber effects

Claude will tell you what's in the data, but you need to judge whether the sample represents your actual user base. Power users may leave more feedback than typical users. Enterprise customers often have dedicated account managers who channel their complaints. Promoters may write thoughtful NPS comments while detractors just pick a number. Ask Claude: "What's the breakdown of feedback by user segment? Are we over-indexed on hearing from any particular group?"
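One simple way to define "over-indexed" is to divide a segment's share of feedback by its share of the user base. A minimal sketch, assuming you have both counts; the segment sizes, the 1.5 cutoff, and the `representation_index` helper are hypothetical.

```python
# Hypothetical counts, invented for illustration.
users = {"power users": 100, "typical users": 900}
feedback_items = {"power users": 60, "typical users": 90}


def representation_index(feedback_items, users):
    """Hypothetical helper: feedback share divided by user share, per segment.

    1.0 means proportional, above 1.0 over-represented, below 1.0 under-represented.
    """
    total_feedback = sum(feedback_items.values())
    total_users = sum(users.values())
    return {
        seg: (feedback_items.get(seg, 0) / total_feedback) / (count / total_users)
        for seg, count in users.items()
    }


index = representation_index(feedback_items, users)
# Assumption: 1.5 is an arbitrary cutoff for flagging a segment.
over_indexed = [seg for seg, value in index.items() if value > 1.5]
print(over_indexed)
```

Here power users are 10% of the user base but 40% of the feedback, an index of 4, so themes they favor would look more widespread than they are.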

Combine with quantitative data for the full picture

Feedback tells you what users say; usage data tells you what they do. The most powerful insights come from connecting both. Upload your feedback analysis to a Claude Project along with usage analytics, then ask: "Users complain about Feature X being slow, but our logs show it averages a fast response time. What's actually happening?"
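One possible explanation for that mismatch is that an average hides a slow tail. The sketch below uses invented latencies and a hypothetical `percentile` helper (nearest-rank method) to show how the mean can look fast while some requests are very slow; your own logs may point to a different cause.

```python
import math
from statistics import mean

# Hypothetical response times in milliseconds: mostly fast, a few very slow.
latencies_ms = [150] * 94 + [5000] * 6


def percentile(values, pct):
    """Hypothetical helper: nearest-rank percentile for 0 < pct <= 100."""
    ordered = sorted(values)
    rank = math.ceil(pct * len(ordered) / 100)  # 1-based rank
    return ordered[rank - 1]


average = mean(latencies_ms)
median = percentile(latencies_ms, 50)
p95 = percentile(latencies_ms, 95)
print(f"mean={average} ms, p50={median} ms, p95={p95} ms")
```

In this sample the mean is 441 ms while the 95th percentile is 5000 ms, so the logs and the complaints could both be accurate.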

6. Ready to try for yourself?

Collaborate with Claude to source and analyze user feedback so you can move from insight to action faster.