Most requests in an internal help channel first need either an answer from the team's policies or a question back to the requester about a detail they left out. With Claude Tag in an IT help channel, Claude can give every request that first response from the knowledge base. When a request needs the owner's decision, Claude files one complete ticket for them.
Connect the IT knowledge base and the ticket queue to the channel, then give Claude Tag the job as a standing responsibility. With proactive replies on, Claude replies to each new request in its thread without being tagged. When a request needs the owner, Claude files a ticket with the context and assigns it to them. The owner still makes the decision.
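The first response has three possible outcomes: answer, ask for a missing detail, or file a ticket for the owner. Here is a minimal sketch of that choice. It models the behavior and is not how Claude Tag is built. The topics, required details, article names and the first_response function are all hypothetical.

```python
# Hypothetical policy table: topics, fields and articles are made up.
POLICIES = {
    "vpn": {"needs": ["device"], "article": "VPN setup", "owner_decides": False},
    "software": {"needs": ["app", "reason"], "article": "Software requests", "owner_decides": True},
}


def first_response(topic, details):
    """Return (action, payload) for a new request. Hypothetical helper."""
    policy = POLICIES.get(topic)
    if policy is None:
        # No policy covers the topic, so it goes to the owner.
        return ("file_ticket", details)

    missing = [name for name in policy["needs"] if not details.get(name)]
    if missing:
        # Ask before filing, so any ticket the owner gets is complete.
        return ("ask", missing)

    if policy["owner_decides"]:
        return ("file_ticket", details)
    return ("answer", policy["article"])


print(first_response("vpn", {"device": "laptop"}))  # ('answer', 'VPN setup')
print(first_response("software", {"app": "editor"}))  # ('ask', ['reason'])
```

In this sketch the check for missing details comes before the ticket step, which keeps the owner from getting a ticket they have to send back with questions.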
Set up
What to ask Claude, and what it does
Send Claude one message in your IT help channel that gives it this job. From then on, Claude answers each new request in its thread, asks for anything missing and passes what it cannot resolve to the owner. If the channel's history does not show who the owner is or where the policies are kept, add both to your message.
A week later, Ravi posted a question without tagging Claude. Claude answered from the policy and filed nothing until Ravi replied.
For the first weeks, the owner reads some of Claude's answers and opens the linked article to check each one against the policy. Where an answer does not match, the owner corrects Claude in the thread.
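One way to choose which answers to read is a random sample. This is a minimal sketch, assuming the owner keeps a simple list of answered threads. Random sampling, the record fields and both function names are assumptions, and the comparison with the policy is still the owner's own reading.

```python
import random


def pick_for_review(answers, count, seed=None):
    """Pick up to `count` distinct answers at random. Hypothetical helper."""
    rng = random.Random(seed)
    return rng.sample(answers, min(count, len(answers)))


def threads_to_correct(reviewed):
    """List threads the owner marked as not matching the policy."""
    return [item["thread"] for item in reviewed if not item["matches_policy"]]


# Hypothetical records: thread id plus the article the answer linked to.
answers = [{"thread": n, "article": f"article-{n}"} for n in range(1, 11)]
sample = pick_for_review(answers, 3, seed=1)

# The owner reads each linked article and records a verdict (made up here).
verdicts = [True, False, True]
reviewed = [dict(item, matches_policy=ok) for item, ok in zip(sample, verdicts)]
print(threads_to_correct(reviewed))
```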
Follow-ups
File the request for the owner to approve
Anyone in the thread can answer Claude without tagging it again. If the ticketing tool is connected to this channel with write access, Claude files the request under its own name and assigns it to the owner (turn threads into tickets).
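A minimal sketch of what such a ticket could contain, assuming the thread is a list of (author, text) pairs. The field names, the sample messages and the build_ticket function are hypothetical and do not belong to any ticketing tool's API.

```python
def build_ticket(thread, owner, has_write_access):
    """Turn a thread into a ticket record. Hypothetical helper and fields."""
    if not has_write_access:
        # Assumption: without write access, no ticket is created.
        return None
    return {
        "filed_by": "Claude",   # filed under Claude's own name
        "assignee": owner,      # the owner makes the decision
        "title": thread[0][1],  # assumption: the first message is the title
        "context": "\n".join(f"{author}: {text}" for author, text in thread),
    }


# Made-up thread: the last reply answers Claude without tagging it.
thread = [
    ("Requester", "Can I get a second monitor?"),
    ("Claude", "That needs approval. Which office are you in?"),
    ("Requester", "The main office."),
]
ticket = build_ticket(thread, owner="IT owner", has_write_access=True)
print(ticket["title"])  # Can I get a second monitor?
```

Carrying the whole thread into the ticket lets the owner decide without going back to the channel for context.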
Tell Claude who handles which kind of request
Claude keeps instructions for the channel in channel memory, which anyone in the channel can read and correct. When the same kind of request keeps coming in, the owner can add who handles it and how to treat duplicates. Claude then applies those instructions to every later request in the channel.
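To see how a handler rule and a duplicate rule combine, here is a minimal sketch that stands in for channel memory with a dictionary. The handler names, ticket ID, the route function and the rule "link a duplicate to the open ticket" are assumptions. You give Claude these instructions in plain language, not in code.

```python
# Hypothetical stand-in for the instructions the owner added.
HANDLERS = {"hardware": "hardware desk", "access": "security team"}
DEFAULT_HANDLER = "IT owner"


def route(kind, subject, open_tickets):
    """Return (action, target) for a request. Hypothetical helper."""
    # Assumption: same kind plus same subject (ignoring case and
    # surrounding spaces) counts as a duplicate.
    key = (kind, subject.strip().lower())
    if key in open_tickets:
        return ("link_to_existing", open_tickets[key])
    # Kinds with no instruction fall back to the owner.
    return ("assign", HANDLERS.get(kind, DEFAULT_HANDLER))


open_tickets = {("hardware", "printer offline"): "T-1"}  # made-up ticket
print(route("hardware", "Printer offline", open_tickets))  # ('link_to_existing', 'T-1')
print(route("access", "Shared drive", open_tickets))  # ('assign', 'security team')
```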
Get a weekly summary of requests
As a routine, Claude can post a summary of the week's requests, including posts that did not tag it. When you give the time it should post, include your time zone.
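The time zone matters because the same clock time is a different moment in different zones. This minimal sketch assumes the summary covers the seven days before it runs. The requests, the Friday 09:00 schedule and the weekly_summary function are hypothetical.

```python
from collections import Counter
from datetime import datetime, timedelta, timezone


def weekly_summary(requests, run_at):
    """Count outcomes in the seven days before run_at. Hypothetical helper."""
    start = run_at - timedelta(days=7)  # assumption: a seven-day window
    # The "tagged" field is ignored, so untagged posts are counted too.
    return Counter(r["outcome"] for r in requests if start <= r["posted"] < run_at)


utc = timezone.utc
# Made-up requests, timestamped in UTC.
requests = [
    {"posted": datetime(2024, 2, 26, 10, tzinfo=utc), "tagged": False, "outcome": "answered"},
    {"posted": datetime(2024, 2, 28, 15, tzinfo=utc), "tagged": True, "outcome": "ticket"},
    {"posted": datetime(2024, 3, 1, 12, tzinfo=utc), "tagged": False, "outcome": "answered"},
]

# Friday 09:00 read as UTC, then as UTC-5 (which is 14:00 UTC).
as_utc = weekly_summary(requests, datetime(2024, 3, 1, 9, tzinfo=utc))
as_local = weekly_summary(requests, datetime(2024, 3, 1, 9, tzinfo=timezone(timedelta(hours=-5))))
print(sum(as_utc.values()), sum(as_local.values()))  # 2 3
```

The request posted at 12:00 UTC on Friday falls after a 09:00 UTC run but before a 09:00 UTC-5 run, so the two totals differ. The fixed offset here ignores daylight saving time.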
Make Claude mention-only in a channel
The channel's Respond automatically setting decides whether Claude answers messages that do not tag it. Anyone in the channel can turn it off by asking (quiet the whole channel). With it off, requesters include @Claude in their posts to get a reply.
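A minimal sketch of the setting's effect, for new top-level posts only. The may_reply function and its parameters are hypothetical, and replies inside an existing thread are not modeled.

```python
def may_reply(tagged, respond_automatically):
    """Decide whether Claude may reply to a new post. Hypothetical helper."""
    # A tagged post can get a reply under either setting; an untagged post needs it on.
    return tagged or respond_automatically


print(may_reply(tagged=False, respond_automatically=True))  # True
print(may_reply(tagged=False, respond_automatically=False))  # False
print(may_reply(tagged=True, respond_automatically=False))  # True
```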
Tips
Correct Claude in the thread and ask it to remember
When Claude answers a request that should have gone to the owner, or sends the owner one it could have answered, the owner says so in that thread and asks Claude to update its memory for the channel. Claude applies the correction to later requests.
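Corrections run in both directions: from answering to passing on, and from passing on to answering. Here is a minimal sketch of that effect, assuming each remembered correction overrides the initial choice for one kind of request. The ChannelNotes class, the request kinds and the action names are hypothetical.

```python
class ChannelNotes:
    """Hypothetical stand-in for the channel's remembered corrections."""

    ACTIONS = ("answer", "send_to_owner")  # assumed action names

    def __init__(self):
        self._corrections = {}

    def remember(self, kind, action):
        """Store the owner's correction; a newer one replaces an older one."""
        if action not in self.ACTIONS:
            raise ValueError(f"unknown action: {action}")
        self._corrections[kind] = action

    def action_for(self, kind, initial_choice):
        """Use the correction if there is one, otherwise the initial choice."""
        return self._corrections.get(kind, initial_choice)


notes = ChannelNotes()
notes.remember("admin rights", "send_to_owner")  # was answered by mistake
notes.remember("wifi setup", "answer")           # was passed on needlessly

print(notes.action_for("admin rights", "answer"))  # send_to_owner
print(notes.action_for("wifi setup", "send_to_owner"))  # answer
```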
Related resources
- Learn more in the Introduction to Claude Tag course.
- Get started with Claude Tag: add @Claude to a channel and see what it can read there.
- Triage requests: the Claude Tag docs on triaging a request channel.