Answer the ad-hoc data question

The query, the chart, and the plain-English answer.

10 min · Data · Claude Cowork

Set up

Try a plugin

The Data plugin ships with /write-query and other warehouse-and-BI skills as a starting point, already structured to read a data model and write queries against it. If your admin manages plugins and it's not available yet, skip this step. The prompt below works without it.

Data: Skills for SQL generation, table profiling, dashboard specs, and metric narratives
/write-query: Read the warehouse model, write the SQL, and answer the business question
/explore-data: Profile a table and summarize what's in it

Connect your tools

Claude Cowork can do more when it works directly with your systems: it can read the question where it was asked and run the query where the data lives. You control permissions and access.

Navigate to Customize → Connectors in Cowork to set up.

Databricks: Read the semantic layer and run SQL against the lakehouse so the answer comes with the query.
Microsoft 365: Pull the stakeholder's question from Teams or email and write the answer back as a reply.
Snowflake (optional): Query the warehouse directly when the answer isn't in the semantic model yet.

Set your working folder

Drag the files you'll use (your schema export or dbt models, your metrics library, your data dictionary) into one folder and point Cowork at it. Cowork reads the model from there and writes the SQL, the result table, and the answer memo back to it. If you field ad-hoc questions regularly, create a Cowork project from that folder so your naming conventions and certified-metric list stay attached.

Analytics / EMEA-margin-question

File                   Date           Size
finance-schema.sql     Apr 22, 2026   312 KB
metrics-library.md     Mar 30, 2026   18 KB
data-dictionary.xlsx   Feb 14, 2026   62 KB

In Cowork’s chat bar: Analytics / EMEA-margin-question
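
A schema export in the folder also gives you something to check a draft query against. Here's a minimal sketch of that check, assuming the export is plain CREATE TABLE statements that SQLite can parse (warehouse-specific DDL may need trimming first). The sales table, its columns, and the check_against_schema helper are hypothetical.

```python
import sqlite3
from typing import Optional


def check_against_schema(schema_sql: str, query: str) -> Optional[str]:
    """Hypothetical helper: return an error message if the query doesn't compile."""
    conn = sqlite3.connect(":memory:")
    try:
        # Assumes the schema export is valid SQLite DDL.
        conn.executescript(schema_sql)
        try:
            # EXPLAIN compiles the query without running it, so unknown names fail here.
            conn.execute("EXPLAIN " + query)
        except sqlite3.OperationalError as err:
            return str(err)
        return None
    finally:
        conn.close()


# Hypothetical stand-in for the contents of finance-schema.sql.
SCHEMA = "CREATE TABLE sales (region TEXT, revenue REAL, cogs REAL);"

good = check_against_schema(SCHEMA, "SELECT SUM(revenue - cogs) FROM sales")
bad = check_against_schema(SCHEMA, "SELECT SUM(gross_profit) FROM sales")
print(good, bad)
```

This only catches names that don't exist. A query can compile cleanly and still use the wrong metric definition, which is what the metrics library is for.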

The prompt

Copy this into Claude Cowork

Here's the question from the business: "Why is gross margin down in EMEA this quarter?" Write the SQL to answer it, run it against the warehouse, and tell me what's driving the move. Then give me the chart spec to add to the dashboard so nobody has to ask again.

Working folder: Analytics / EMEA-margin-question
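
To give a feel for the shape of what comes back, here's a rough sketch of a query and chart spec for this question. It uses SQLite in place of your warehouse and Vega-Lite as one possible spec format. The sales table, its columns, the segments, and every number are made up; Cowork's actual output will follow your own schema, metric definitions, and BI tool.

```python
import json
import sqlite3

# Hypothetical table with made-up rows; real names come from your schema export.
conn = sqlite3.connect(":memory:")
conn.row_factory = sqlite3.Row
conn.execute(
    "CREATE TABLE sales (quarter TEXT, region TEXT, segment TEXT, revenue REAL, cogs REAL)"
)
conn.executemany(
    "INSERT INTO sales VALUES (?, ?, ?, ?, ?)",
    [
        ("Q1", "EMEA", "Software", 600.0, 120.0),
        ("Q1", "EMEA", "Hardware", 400.0, 280.0),
        ("Q2", "EMEA", "Software", 500.0, 100.0),
        ("Q2", "EMEA", "Hardware", 500.0, 375.0),
        ("Q2", "AMER", "Software", 900.0, 180.0),
    ],
)

# Assumed definition: gross margin = 1 - COGS / revenue. NULLIF avoids dividing by zero.
QUERY = """
SELECT quarter,
       segment,
       SUM(revenue) AS total_revenue,
       1.0 - SUM(cogs) / NULLIF(SUM(revenue), 0) AS gross_margin
FROM sales
WHERE region = ?
GROUP BY quarter, segment
ORDER BY quarter, segment
"""
rows = [dict(row) for row in conn.execute(QUERY, ("EMEA",))]

# Vega-Lite line chart: one line per segment, margin by quarter.
chart_spec = {
    "$schema": "https://vega.github.io/schema/vega-lite/v5.json",
    "title": "EMEA gross margin by segment",
    "data": {"name": "emea_margin"},  # hypothetical named source, bound at render time
    "mark": {"type": "line", "point": True},
    "encoding": {
        "x": {"field": "quarter", "type": "ordinal"},
        "y": {"field": "gross_margin", "type": "quantitative", "axis": {"format": ".0%"}},
        "color": {"field": "segment", "type": "nominal"},
    },
}

print(json.dumps(rows, indent=2))
print(json.dumps(chart_spec, indent=2))
```

The spec names its data source instead of embedding rows, so the dashboard can feed it fresh query results each quarter without anyone editing the chart.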

Why this works

Prompt: Paste the question verbatim. Using the stakeholder's exact words keeps the answer aimed at what they asked, in the terms they used.

Prompt: Ask for what's driving the number. "What's driving the move" asks for the breakdown behind the number: which segment, which change, which date.

Prompt: Ask for a reusable output. "Chart spec to add to the dashboard" asks for something the stakeholder can refresh themselves next time.

Source: Let the working folder supply context. The SQL is written against your tables and your metric names, not invented ones.
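
One common way to answer "what's driving the move" is a mix/rate decomposition: did margin fall because revenue shifted toward lower-margin segments (mix), or because a segment itself got less profitable (rate)? Here's a minimal sketch using midpoint weights, assuming the same segments appear in both quarters. The segments, figures, and decompose helper are hypothetical, and Cowork may pick a different breakdown for your data.

```python
def decompose(prior, current):
    """Hypothetical helper: split the change in blended gross margin by segment.

    prior and current map segment -> (revenue, cogs).
    Assumes both periods contain the same segments with nonzero revenue.
    """
    def summarize(period):
        total_revenue = sum(rev for rev, _ in period.values())
        share = {seg: rev / total_revenue for seg, (rev, _) in period.items()}
        margin = {seg: 1 - cogs / rev for seg, (rev, cogs) in period.items()}
        blended = sum(share[seg] * margin[seg] for seg in period)
        return share, margin, blended

    share0, margin0, blended0 = summarize(prior)
    share1, margin1, blended1 = summarize(current)
    avg_blended = (blended0 + blended1) / 2

    effects = {}
    for seg in prior:
        avg_margin = (margin0[seg] + margin1[seg]) / 2
        avg_share = (share0[seg] + share1[seg]) / 2
        effects[seg] = {
            # Mix: share gained or lost, weighted by how the segment compares to the blend.
            "mix": (share1[seg] - share0[seg]) * (avg_margin - avg_blended),
            # Rate: change in the segment's own margin, weighted by its average share.
            "rate": (margin1[seg] - margin0[seg]) * avg_share,
        }
    return blended1 - blended0, effects


# Made-up figures: (revenue, cogs) per segment.
prior = {"Software": (600.0, 120.0), "Hardware": (400.0, 280.0)}
current = {"Software": (500.0, 100.0), "Hardware": (500.0, 375.0)}
change, effects = decompose(prior, current)
print(change, effects)
```

With midpoint weights the effects add up exactly to the total change. In these made-up numbers, blended margin drops 7.5 points: 5.25 from the shift toward hardware and 2.25 from hardware's own margin slipping.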

Get a better draft

Practice: Add an example to match. Drop an example you like into the folder and Cowork matches your structure and voice.

Practice: Ask it to flag uncertainty. Add "flag anything you're not confident about" so you know where to look first when you review the draft.

Make Cowork work for you

A plugin skill is a starting point. Customize it with your own practices and expertise, or save what you've done as a skill of your own. After a few minutes of conversation, it runs with your standards from then on.

Make what we've done in this task so far into a skill, or edit the /write-query skill with my feedback.

Working folder: Analytics

Make it repeatable

Run it on every inbound question

The ad-hoc queue never stops. Type /schedule in the prompt, or open Scheduled in the Cowork sidebar, to run your customized skill on a schedule. It checks your #analytics-requests channel and drafts the query and answer before you've even read the message.

/schedule Every hour, check #analytics-requests for new questions, run /write-query on each one, and write the draft answer to Analytics/Inbox/<thread-id>.md for me to review before it goes back.

Working folder: Analytics

Scheduled task (active): Ad-hoc analytics inbox

Hourly, reads new questions in #analytics-requests, runs /write-query against the warehouse, and writes a draft answer for review.

Schedule: every hour on weekdays

Share with your teammates

Your customized /write-query now carries your warehouse model, your certified metrics, and your answer format. Share it so every analyst writes SQL against the same definitions, and the business gets the same number no matter who they ask.
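
Shared definitions matter because two reasonable-looking queries can disagree on the same rows. A small sketch with made-up order lines and hypothetical function names; which version is "gross margin" for your team is whatever your metrics library certifies.

```python
from statistics import mean

# Made-up order lines: (revenue, cogs).
orders = [(900.0, 180.0), (100.0, 90.0)]


def margin_of_totals(rows):
    # Sum first, then divide: larger orders carry more weight.
    return 1 - sum(cogs for _, cogs in rows) / sum(rev for rev, _ in rows)


def mean_of_margins(rows):
    # Divide first, then average: every order counts equally regardless of size.
    return mean(1 - cogs / rev for rev, cogs in rows)


print(f"{margin_of_totals(orders):.0%}")  # 73%
print(f"{mean_of_margins(orders):.0%}")  # 45%
```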

What changes for the analytics queue