Apply a formula as you learn it

Claude builds a blank scatter plot right in the conversation. You place the points, drag them, and watch what happens to the fitted line. It's for when you can do the calculation but don't yet have a feel for it.

15 min · Education · Claude.ai

1. Describe the task

There's a gap between doing a formula and having a feel for it. You can compute correctly and still not know what one weird value will do to the answer. That sense comes from handling the data: moving a point and watching what changes. Claude can build a blank canvas right in the conversation, where you place the points, drag any one of them, and watch the fit respond. It's quick enough to do mid-study, and when it clicks you move on.

Here, a stats student can do the calculation but has no sense of why a single bad point moves the whole fit. Claude hands them a scatter plot to build from scratch, with toggles for residuals (how far a point misses the line) and influence (how much the fit depends on a point), so the difference between the two shows up as they drag.

I'm learning linear regression and I can do the formula but I don't get it. Can you give me something where I can mess with the data points myself and watch what happens to the line? I want to actually feel why one weird point can throw the whole thing off. Can you help me visualize?
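For reference, here is a sketch of the formula the student probably means, assuming ordinary least squares with one predictor. The symbols are the usual textbook ones rather than anything from the prompt: n points $(x_i, y_i)$, means $\bar{x}$ and $\bar{y}$, slope $\hat{\beta}_1$, and intercept $\hat{\beta}_0$.

$$
\hat{\beta}_1 = \frac{\sum_{i=1}^{n} (x_i - \bar{x})(y_i - \bar{y})}{S_{xx}}, \qquad
\hat{\beta}_0 = \bar{y} - \hat{\beta}_1 \bar{x}, \qquad
S_{xx} = \sum_{i=1}^{n} (x_i - \bar{x})^2
$$

Because the terms $(x_i - \bar{x})$ sum to zero, the numerator equals $\sum_i (x_i - \bar{x})\, y_i$. Dragging a single point $k$ straight up by $\delta$ therefore changes the slope by

$$
\Delta \hat{\beta}_1 = \frac{(x_k - \bar{x})\, \delta}{S_{xx}}
$$

With made-up points at $x = 1, 2, 3, 4, 5$, $S_{xx} = 10$. Raising the point at $x = 5$ by 5 adds $2 \cdot 5 / 10 = 1$ to the slope, while raising the point at $x = 3$ by the same amount leaves the slope alone and only lifts the line.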

2. Give Claude context

No files needed. The prompt's verbs do the work: "mess with," "watch what happens," "feel why." That language is what gets you a blank canvas to fill rather than a pre-loaded demonstration to watch.

Required context

Nothing to upload.

3. What Claude creates

Claude hands you an empty canvas. You click to place points, drag to break things, and watch the line respond. Placing the outlier yourself and watching the line pull toward it is what makes the squared-distance weighting click: you've read that big misses count more, and now you can see the counting happen. The influence toggle draws a halo around whichever point the fit depends on most, which is a different question from how far the point is from the line. Drag a point out to the left or right edge and the halo grows even when the point sits right on the line, because that dependence (its leverage) comes from horizontal position, not from the size of the miss.
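The same two effects can be checked with a few lines of arithmetic. This is a minimal sketch, not the canvas's own code: it assumes ordinary least squares and assumes the halo tracks leverage. The function names and the points are made up for illustration.

```python
def fit_line(xs, ys):
    """Ordinary least squares fit; returns (slope, intercept)."""
    n = len(xs)
    mean_x, mean_y = sum(xs) / n, sum(ys) / n
    sxx = sum((x - mean_x) ** 2 for x in xs)
    sxy = sum((x - mean_x) * (y - mean_y) for x, y in zip(xs, ys))
    slope = sxy / sxx
    return slope, mean_y - slope * mean_x


def residuals(xs, ys):
    """Vertical miss of each point from the fitted line."""
    slope, intercept = fit_line(xs, ys)
    return [y - (slope * x + intercept) for x, y in zip(xs, ys)]


def leverages(xs):
    """Leverage of each point. Assumption: this is what the halo shows."""
    n = len(xs)
    mean_x = sum(xs) / n
    sxx = sum((x - mean_x) ** 2 for x in xs)
    return [1 / n + (x - mean_x) ** 2 / sxx for x in xs]


# Hypothetical data: five points on the line y = x, plus one extra point.
base = [1, 2, 3, 4, 5]

# Extra point in the middle but far above the line: big miss, low leverage.
mid_res = residuals(base + [3], base + [9])
mid_lev = leverages(base + [3])
print(f"residual={mid_res[-1]:.2f} leverage={mid_lev[-1]:.2f}")
# residual=5.00 leverage=0.17

# Its share of the total squared error, the quantity least squares minimizes.
share = mid_res[-1] ** 2 / sum(r ** 2 for r in mid_res)
print(f"share of squared error={share:.0%}")
# share of squared error=83%

# Extra point far to the right but on the line: no miss, high leverage.
edge_res = residuals(base + [15], base + [15])
edge_lev = leverages(base + [15])
print(f"residual={edge_res[-1]:.2f} leverage={edge_lev[-1]:.2f}")
# residual=0.00 leverage=0.94
```

The middle point accounts for half of the total absolute miss (5 out of 10) but 25 out of 30 of the squared error, which is the weighting you see on the canvas.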

4. Follow-up prompts

Continue the conversation with Claude to refine, expand, or explore further.

Ask Claude to show the math behind what you noticed

When something you noticed while dragging raises a question, ask for the math behind it. Claude builds a second visual below the first, showing the formula in action.

The influence halo grew when I moved the point sideways but barely changed when I moved it up. Show me the leverage formula and where horizontal distance shows up in it.
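The answer will likely center on something like the following, assuming simple linear regression with an intercept and standard textbook notation (n points, $\bar{x}$ the mean of the x values, $h_{ii}$ the leverage of point $i$, $\hat{y}_i$ its fitted value).

$$
h_{ii} = \frac{1}{n} + \frac{(x_i - \bar{x})^2}{\sum_{j=1}^{n} (x_j - \bar{x})^2}, \qquad
\frac{\partial \hat{y}_i}{\partial y_i} = h_{ii}
$$

Horizontal distance is the $(x_i - \bar{x})^2$ term, and no y value appears in the formula, so a purely vertical drag leaves leverage unchanged. The second equation says what the number means: the fraction of a vertical drag that the line follows at that point. With made-up points at $x = 1, 2, 3, 4, 5$, the middle point has $h = 1/5 = 0.2$ and an end point has $h = 1/5 + 4/10 = 0.6$.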

Ask Claude to overlay a second thing on the same canvas

Ask Claude to add a second fit to the canvas you built. Both stay visible, and dragging a point shows how differently they respond.

Overlay a robust regression on the same points I made. I want to drag the outlier and watch both lines move.
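The prompt doesn't name a robust method, so this sketch assumes Theil-Sen (the median of all pairwise slopes) as one common choice; Claude may pick another. The function names and points are hypothetical. It mimics dragging the last point upward and compares the two slopes.

```python
from itertools import combinations
from statistics import median


def ols_slope(points):
    """Ordinary least squares slope."""
    mean_x = sum(x for x, _ in points) / len(points)
    mean_y = sum(y for _, y in points) / len(points)
    sxy = sum((x - mean_x) * (y - mean_y) for x, y in points)
    sxx = sum((x - mean_x) ** 2 for x, _ in points)
    return sxy / sxx


def theil_sen_slope(points):
    """Assumed robust method: median slope over all pairs with distinct x."""
    return median(
        (y2 - y1) / (x2 - x1)
        for (x1, y1), (x2, y2) in combinations(points, 2)
        if x1 != x2
    )


# Hypothetical data: six points on y = x, plus a seventh we "drag" upward.
fixed = [(x, x) for x in range(1, 7)]
results = {}
for dragged_y in (7, 21, 35):
    points = fixed + [(7, dragged_y)]
    results[dragged_y] = (ols_slope(points), theil_sen_slope(points))
    print(f"y={dragged_y}: ols={results[dragged_y][0]:.2f} "
          f"robust={results[dragged_y][1]:.2f}")
# y=7: ols=1.00 robust=1.00
# y=21: ols=2.50 robust=1.00
# y=35: ols=4.00 robust=1.00
```

The dragged point touches only 6 of the 21 pairs, so the median holds still while the least squares slope keeps chasing it.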

Ask Claude to turn the canvas into a prediction test

Claude generates test scatter plots, you predict what will happen before you drag, and it tells you whether your instinct was right.

Give me a few test patterns — show me a scatter and ask me to predict what one outlier will do before I drag it.
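One way such a check could work, sketched under the assumption that the prediction is about the direction the least squares slope moves. The function names, the "up"/"down"/"same" labels, and the test pattern are all hypothetical.

```python
def slope(points):
    """Ordinary least squares slope."""
    mean_x = sum(x for x, _ in points) / len(points)
    mean_y = sum(y for _, y in points) / len(points)
    sxy = sum((x - mean_x) * (y - mean_y) for x, y in points)
    sxx = sum((x - mean_x) ** 2 for x, _ in points)
    return sxy / sxx


def slope_change(points, index, new_point, tol=1e-9):
    """Move one point and report which way the slope goes (hypothetical labels)."""
    moved = list(points)
    moved[index] = new_point
    diff = slope(moved) - slope(points)
    if abs(diff) < tol:  # tolerance absorbs floating-point rounding
        return "same"
    return "up" if diff > 0 else "down"


# Hypothetical pattern: five points on y = x. Each trial drags one point to y = 10.
pattern = [(x, x) for x in range(1, 6)]
trials = [(0, "up"), (2, "up"), (4, "up")]  # (index to drag, your guess)
answers = []
for index, guess in trials:
    x = pattern[index][0]
    actual = slope_change(pattern, index, (x, 10))
    answers.append(actual)
    print(f"x={x}: guessed {guess}, slope went {actual}")
# x=1: guessed up, slope went down
# x=3: guessed up, slope went same
# x=5: guessed up, slope went up
```

The same upward drag gives three different answers depending on which side of the mean of x the point sits, which is the kind of instinct the test is meant to probe.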

5. Tricks, tips, and troubleshooting

How you word your prompt shapes what you get

Phrases like "mess with," "watch what happens," and "feel why" are what get you a blank canvas. Claude reads verbs of interaction as a signal to build something you manipulate; a plain "explain" tends to produce a pre-loaded demo you only watch.

Tell Claude what to adjust and it redraws

If the first version is close but missing something (a second variable, a simpler layout, a toggle for a concept it skipped), say so and Claude redraws. The back-and-forth is how you get to the version that fits what you're trying to get a feel for.

What to do with the visual next

Hover over the visual for options: copy as image lets you drop it into your notes, and Save as Artifact keeps the canvas interactive for later. Or ask Claude to write up what you now understand. The visual surfaced one gap, and putting it in words often surfaces the next.

6. Ready to try for yourself?

Try it on any formula you can do but don't yet have a feel for: regression, probability, anything where you can compute the answer but can't predict how it will move when an input changes. Describe the gap and let Claude build something to manipulate.