Build an 'Ask the Company' agent

Plain-English answers over your wiki, code, and warehouse.

10 min · Engineering · Claude Cowork

Set up

Connect your tools

Claude can do more when it works directly with your systems. You control its permissions and access.

Add a connector for each tool you want Claude to use.

Confluence
Search the wiki and runbooks for the documented answer first. Confluence access comes through the Atlassian connector (Jira and Confluence).

GitHub
Read code, READMEs, and CODEOWNERS to answer "how does X work" and "who owns X."

Snowflake (optional)
Query the warehouse for "how many" and "why did the metric move" questions.
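
The split between the three connectors amounts to a search order: wiki first, then code or the warehouse depending on the question. Here is a rough sketch of that logic. It is only a way to picture the routing, not how Claude decides internally; the search_order function, the keyword patterns, and the lowercase connector labels are all hypothetical.

```python
import re

# Hypothetical patterns: adjust them to how your engineers phrase questions.
ROUTES = [
    (re.compile(r"\bwho owns\b|\bhow does\b.*\bwork\b", re.IGNORECASE), "github"),
    (re.compile(r"\bhow many\b|\bwhy did\b", re.IGNORECASE), "snowflake"),
]


def search_order(question, snowflake_connected=True):
    """Hypothetical helper: list the connectors to search, in order."""
    order = ["confluence"]  # The documented answer is always checked first.
    for pattern, connector in ROUTES:
        if not pattern.search(question):
            continue
        # Snowflake is optional, so skip it when it isn't connected.
        if connector == "snowflake" and not snowflake_connected:
            continue
        order.append(connector)
    return order


print(search_order("Who owns the orders table?"))  # ['confluence', 'github']
```

A question that matches no pattern still gets the wiki search, so every question has somewhere to start.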

Set your working folder

Drag the files that anchor the agent (your service catalog export, the team directory, the glossary, the "where to find things" onboarding doc) into one folder and give Claude access to it in the Claude desktop app. These become the routing table the agent consults before searching anywhere else. Create a project from that folder so the catalog and ground rules stay attached as the agent evolves.

Platform / ask-company
service-catalog.yaml · Apr 18, 2026 · 94 KB
glossary.md · Mar 2, 2026 · 11 KB
team-directory.md · Apr 1, 2026 · 6 KB
In Cowork’s chat bar: Platform / ask-company
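
To see why these three files work as a routing table, follow one ownership question through them: the glossary turns a term into a service, the catalog turns the service into a team, and the directory turns the team into a place to ask. This minimal sketch assumes the files have already been loaded into dictionaries. Every entry, field name, and the find_owner helper are made up for illustration; your files will look different.

```python
# Hypothetical stand-ins for the contents of the three files.
GLOSSARY = {"orders table": "order-service"}       # glossary.md
CATALOG = {"order-service": {"team": "checkout"}}  # service-catalog.yaml
DIRECTORY = {"checkout": "#checkout-help"}         # team-directory.md


def find_owner(term):
    """Hypothetical helper: resolve a term to its service, team, and channel."""
    key = term.strip().lower()
    # If the glossary has no entry, treat the term itself as a service name.
    service = GLOSSARY.get(key, key)
    entry = CATALOG.get(service)
    if entry is None:
        return None  # Not in the folder, so the wider search takes over.
    team = entry["team"]
    return {"service": service, "team": team, "channel": DIRECTORY.get(team)}


print(find_owner("Orders table"))
```

Each hop depends on the files using the same names, so check that team names in the catalog match the ones in the directory.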

The prompt

Copy this into Claude

Build an internal "ask anything" agent for engineers. When someone asks "how do I get a staging API key," "what owns the orders table," or "why did deploys slow down last month," find the answer across our systems, cite the source, and tell them who to ask if you're not sure. Get one good answer first, then turn it into a shared skill.

Why this works

Prompt

Give an example for each question type. A how-to, an ownership lookup, a metric why: covers the question types engineers actually ask.

Prompt

Cite the source, every time. Engineers trust the link, not the prose; citations make the answer verifiable.

Prompt

Name an owner when unsure. Asking for "the owning team or channel" gives Claude something to fall back on when it's not confident. You get a pointer to follow up on instead of a guess to verify.

Source

Put reference docs in the working folder. Service catalog and team directory tell Claude where to look and who to point to.
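
The citation tip and the owner tip combine into one rule: answer only with a source attached, and otherwise hand over an owner. A small sketch of that rule follows, assuming each draft answer carries a numeric confidence score. The score, the 0.7 cutoff, the Draft fields, the render function, and the sample values are illustrative assumptions, not something Claude exposes.

```python
from dataclasses import dataclass, field


@dataclass
class Draft:
    """Hypothetical shape of a candidate answer."""
    text: str
    confidence: float  # Assumed score between 0 and 1.
    owner: str         # Team or channel to fall back on.
    sources: list[str] = field(default_factory=list)


def render(draft, threshold=0.7):
    """Hypothetical helper: cite the answer or point to its owner."""
    # Both conditions must hold: at least one source and enough confidence.
    if draft.sources and draft.confidence >= threshold:
        return f"{draft.text}\nSources: {', '.join(draft.sources)}"
    return f"I'm not sure. Ask {draft.owner}."


# Made-up sample: confident but uncited, so it falls back to the owner.
uncited = Draft("Request one from the platform team.", 0.9, "#platform-help")
print(render(uncited))  # I'm not sure. Ask #platform-help.
```

Treating a missing citation the same as low confidence keeps unverifiable answers from reaching the person who asked.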

Get a better draft

Practice: Add an example to match. Drop an example you like into the folder and Claude matches your structure and voice.

Practice: Ask it to flag uncertainty. Add "flag anything you're not confident about" so you know where to look first when you review the draft.
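
If you also ask for a consistent marker on uncertain lines, the review order can be worked out mechanically. This sketch assumes a hypothetical "[unsure]" tag that you would have to request in your prompt; the review_order function and the sample draft are made up too.

```python
FLAG = "[unsure]"  # Hypothetical marker you would ask Claude to use.


def review_order(draft):
    """Hypothetical helper: return non-empty lines, flagged ones first."""
    lines = [line.strip() for line in draft.splitlines() if line.strip()]
    # False sorts before True, so flagged lines move to the front.
    # sorted() is stable, so each group keeps its original order.
    return sorted(lines, key=lambda line: FLAG not in line)


# Made-up draft for illustration.
sample = "The runbook covers staging keys.\nKeys may expire monthly. [unsure]"
for line in review_order(sample):
    print(line)
```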

Make Claude work for you

Once Claude answers your three example questions well, tell it what to call the skill. Then add which spaces and repos to search first, the "I'm not sure" threshold, the tone, and the systems that are off-limits. After a few minutes of conversation, the skill speaks your stack from then on.

Make what we've done in this task so far into a skill called /ask-the-company.

Review the skill, and save it if Claude hasn't already.
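
When you review, check that all four ground rules made it in: search order, threshold, tone, and off-limits systems. The sketch below models them as data to show how search order and off-limits interact. It is not the skill's file format; SkillRules, its fields, and every source name and value here are hypothetical.

```python
from dataclasses import dataclass


@dataclass(frozen=True)
class SkillRules:
    """Hypothetical model of the ground rules the skill should capture."""
    search_first: tuple[str, ...]  # Spaces and repos, highest priority first.
    off_limits: frozenset[str]     # Systems the agent must not search.
    unsure_below: float            # Assumed "I'm not sure" cutoff, 0 to 1.
    tone: str

    def plan(self, candidates):
        """Drop off-limits sources, then order the rest by priority."""
        allowed = [c for c in candidates if c not in self.off_limits]
        rank = {name: i for i, name in enumerate(self.search_first)}
        # Sources with no listed priority sort after the listed ones.
        return sorted(allowed, key=lambda c: rank.get(c, len(rank)))


# Made-up values for illustration.
rules = SkillRules(
    search_first=("wiki:runbooks", "repo:platform"),
    off_limits=frozenset({"wiki:hr"}),
    unsure_below=0.7,
    tone="brief and direct",
)
print(rules.plan(["repo:web", "wiki:hr", "repo:platform", "wiki:runbooks"]))
# ['wiki:runbooks', 'repo:platform', 'repo:web']
```

An off-limits rule in the skill is an instruction, so back it up by limiting access through your connector permissions as well.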

Make it repeatable

Share it as an artifact

Once the agent answers your test questions well, publish it as an artifact so anyone in the org has one link to ask.

Log every question it couldn't answer

The agent gets better when you know where it falls short. Ask Claude to set up a scheduled task, or open Scheduled in the sidebar to create one. Each weekly run writes the unanswered questions to your folder so the platform team can fill the gaps.

Set up a scheduled task for every Friday at 4pm: list the questions /ask-the-company couldn't confidently answer this week, group them by topic, and write them to Platform/ask-company/gaps-<week>.md with a suggested owner for each.

Scheduled task (active): Ask-company gap report

Weekly: lists the questions /ask-the-company couldn't answer, groups them by topic, and writes a gap report with suggested owners.

Every Friday at 4:00pm

If a scheduled task uses a folder on your computer, keep the computer on and awake with the Claude desktop app open so Claude can reach that folder.
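
For a sense of what the Friday run produces, here is a minimal sketch of the grouping step. It assumes the unanswered questions already carry a topic, that owners are suggested per topic, and that <week> is written as an ISO week label such as 2026-W17. Those choices, the gap_report function, the owner map, and the sample questions are all assumptions; the real task may format things differently.

```python
from collections import defaultdict
from datetime import date

# Hypothetical topic-to-owner map.
OWNERS = {"access": "platform team", "data": "analytics team"}


def gap_report(questions, day):
    """Hypothetical helper: return (filename, markdown) for one week."""
    year, week, _ = day.isocalendar()
    label = f"{year}-W{week:02d}"  # Assumed format for the week placeholder.

    # Group the (topic, question) pairs by topic.
    by_topic = defaultdict(list)
    for topic, question in questions:
        by_topic[topic].append(question)

    lines = [f"# Gaps for {label}"]
    for topic in sorted(by_topic):
        owner = OWNERS.get(topic, "unassigned")
        lines += ["", f"## {topic} (suggested owner: {owner})"]
        lines += [f"- {q}" for q in by_topic[topic]]
    return f"gaps-{label}.md", "\n".join(lines) + "\n"


# Made-up questions for illustration.
unanswered = [
    ("data", "Who owns the refunds table?"),
    ("access", "How do I rotate a staging API key?"),
    ("data", "Why did signups dip on Tuesday?"),
]
name, body = gap_report(unanswered, date(2026, 4, 24))
print(name)  # gaps-2026-W17.md
print(body)
```

A zero-padded year-and-week label keeps the reports in date order when the folder is sorted by name, and an "unassigned" topic is itself a gap worth fixing in the team directory.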

Share with your teammates

Your /ask-the-company skill now carries your sources, your routing table, and your confidence rules. Share it workspace-wide so every engineer asks the company the same way, and the answer to "how do I…" stops depending on who's in the channel.

What changes for the org