Audit a folder of visual assets against your guidelines

In Claude Cowork, Claude Opus 5.5 can read a large folder of image exports at high resolution to spot off-brand colors, outdated logos, and missing legal copy. Point Claude at your assets folder and your brand guidelines, and get back a categorized list of violations with a confidence rating on each one.

15 min · Marketing · Claude Cowork

1. Describe the task

With Claude Opus 5.5, you can check any folder of images against a written set of rules: brand guidelines for marketing assets, accessibility rules for UI screenshots, or a style guide for a batch of design exports.

Opus 5.5 reads images at high resolution (up to 2,576 pixels on the long edge), so the small details that decide a match come through clearly: a hex value, a logo version, a line of legal text. It can hold the rules document and the images in context together and check one against the other across the whole folder.
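
If some of your exports are larger than that limit, it can help to estimate how small the fine print gets. Here is a minimal sketch: an oversized image is scaled down proportionally to fit both 2,576 pixels on the long edge and 4,784 visual tokens (one token for each 28x28 pixel patch). The function names and the sample sizes are for illustration.

```python
import math

MAX_LONG_EDGE = 2576  # long-edge limit stated above, in pixels
MAX_IMAGE_TOKENS = 4784  # visual-token limit for high-resolution-tier models


def count_image_tokens(width, height):
    """One visual token for each 28x28 pixel patch."""
    return math.ceil(width / 28) * math.ceil(height / 28)


def fit_to_long_edge(width, height, limit=MAX_LONG_EDGE, max_tokens=MAX_IMAGE_TOKENS):
    """Hypothetical helper: return (new_width, new_height, scale).

    Oversized images shrink proportionally until they fit both limits,
    and images that already fit are left as they are (scale is 1.0).
    """
    long_edge = max(width, height)
    for target in range(min(long_edge, limit), 0, -1):
        scale = target / long_edge
        new_width = max(1, round(width * scale))
        new_height = max(1, round(height * scale))
        if count_image_tokens(new_width, new_height) <= max_tokens:
            return new_width, new_height, scale


def scaled_detail_px(width, height, detail_px):
    """Hypothetical helper: size of a small detail after scaling."""
    return detail_px * fit_to_long_edge(width, height)[2]


# Illustrative sizes, not taken from a real asset folder.
print(fit_to_long_edge(1200, 628))       # (1200, 628, 1.0)
print(fit_to_long_edge(5152, 2000))      # (2576, 1000, 0.5)
print(scaled_detail_px(5152, 2000, 16))  # 8.0
```

With that scaling, 16-pixel footer text on a 5,152-pixel banner ends up 8 pixels tall, so very large exports may be worth cropping around the legal copy.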

Here, a folder of live marketing assets gets checked against a brand-guidelines PDF and a legal-compliance sheet.

Audit every PNG and JPG in this folder against brand-meridian-2025-q2.pdf and legal-required-copy.txt.

Flag:

  • the old 2024 logo
  • off-brand hex codes (#0052B3 instead of #004B9F, #D4AF37 instead of #C9A961)
  • missing or undersized legal copy

Group by violation type. For each one give me filename, issue, guideline value, asset value, and confidence. End with how many assets passed all checks.
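
To see why these colors are easy to miss by eye, you can compare each off-brand hex with its approved value channel by channel. This is a rough sketch using plain RGB distance, not how Claude evaluates color. The function names and the sampled value #CFAC4C are hypothetical.

```python
# Off-brand hex -> approved hex, taken from the prompt above.
OFF_BRAND_TO_APPROVED = {"#0052B3": "#004B9F", "#D4AF37": "#C9A961"}


def hex_to_rgb(code):
    """Convert '#RRGGBB' to an (r, g, b) tuple of ints."""
    code = code.lstrip("#")
    return tuple(int(code[i:i + 2], 16) for i in (0, 2, 4))


def channel_gaps(a, b):
    """Absolute difference per red, green, and blue channel."""
    return tuple(abs(x - y) for x, y in zip(hex_to_rgb(a), hex_to_rgb(b)))


def squared_distance(a, b):
    """Squared Euclidean distance in RGB (assumption: a crude metric)."""
    return sum(gap * gap for gap in channel_gaps(a, b))


for off_brand, approved in OFF_BRAND_TO_APPROVED.items():
    print(off_brand, approved, channel_gaps(off_brand, approved))
# #0052B3 #004B9F (0, 7, 20)
# #D4AF37 #C9A961 (11, 6, 42)

# A hypothetical sampled gold that sits between the two values.
sample = "#CFAC4C"
print(squared_distance(sample, "#D4AF37"))  # 475
print(squared_distance(sample, "#C9A961"))  # 486
```

Most of the difference in both pairs is in the blue channel. A sample that lands almost equally far from both values is the kind of case where a confidence rating earns its place.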

2. Give Claude context

In Claude Cowork, point your project at the folder that holds the brand-guidelines PDF, the legal sheet, and the asset exports.

Opus 5.5's high-resolution vision lets it read small text in the guide and match it against the same detail across hundreds of images.

Required context

  • A Claude Cowork project pointed at the folder holding the brand-guidelines PDF, legal sheet, and asset exports (PNG/JPEG)
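
Before starting the audit, you may want to confirm the folder holds everything on that list. A minimal sketch, assuming the two reference files sit at the top level of the folder and the exports may be in subfolders. The check_folder name is hypothetical.

```python
from pathlib import Path

# Reference file names from the example prompt.
REQUIRED_FILES = ("brand-meridian-2025-q2.pdf", "legal-required-copy.txt")
IMAGE_SUFFIXES = {".png", ".jpg", ".jpeg"}


def check_folder(folder):
    """Hypothetical helper: return (missing reference files, image paths)."""
    folder = Path(folder)
    # Assumption: reference files live at the top level of the folder.
    missing = [name for name in REQUIRED_FILES if not (folder / name).is_file()]
    # Search subfolders too, ignoring the case of the file extension.
    images = sorted(
        path
        for path in folder.rglob("*")
        if path.is_file() and path.suffix.lower() in IMAGE_SUFFIXES
    )
    return missing, images
```

Call check_folder with your folder's path. The number of images it returns gives you a figure to compare with the total Claude reports as audited.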

3. What Claude creates

Claude reads the guide and the legal sheet, then checks every asset in the folder against them. You get a grouped violation list (filename, issue, guideline vs asset value, confidence per item), a compliant count, and a short "less certain" block for the items worth opening yourself.

Audited 200 PNG/JPG files against brand-meridian-2025-q2.pdf and legal-required-copy.txt.

Logo & lockup — 3 violations

  • q1-social-tile-14.png · 2024 logo still in use · high
  • partner-onepager-emea.pdf · clear space 8px (min is 20px) · high
  • product-hero.png · tagline reads "Better Decisions" (approved: "Always On") · high

Color — 2 violations

  • email-header-march.png · banner is #0052B3 (guide: #004B9F) · high
  • social-tile-feb.png · gold reads close to #D4AF37 (guide: #C9A961) · medium — estimated from tone, not a printed hex

Typography — 2 violations

  • case-study-onepager.pdf · body is Helvetica (guide: Manrope) · high
  • q2-email-template.html · H1 at 16pt (guide: 18pt+) · high

Required legal copy — 3 violations

  • partner-onepager-emea.pdf · footer at 7pt (min 8pt) · high
  • event-banner-sf.png · "© 2024" (should be 2025) · high
  • webinar-promo-9.png · footer missing · high

Unapproved claims — 1 violation

  • product-comparison.png · "3× faster" not in approved-claims list · high

Compliant: 189 assets pass all checks.

Less certain: the gold on social-tile-feb.png may be a JPG compression shift rather than the old hex; partner-deck-asia.pptx uses a green not in the guide, possibly an approved regional variant.

Want me to file the 10 high-confidence items as Asana tasks, or save the full report to the folder?
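
It's worth checking that a report's totals add up, since violations and files are counted differently. This sketch counts the violations, flagged files, and high-confidence items in the sample report.

```python
# (filename, confidence) for each violation in the sample report.
violations = [
    ("q1-social-tile-14.png", "high"),
    ("partner-onepager-emea.pdf", "high"),  # clear space
    ("product-hero.png", "high"),
    ("email-header-march.png", "high"),
    ("social-tile-feb.png", "medium"),
    ("case-study-onepager.pdf", "high"),
    ("q2-email-template.html", "high"),
    ("partner-onepager-emea.pdf", "high"),  # footer size, same file again
    ("event-banner-sf.png", "high"),
    ("webinar-promo-9.png", "high"),
    ("product-comparison.png", "high"),
]

flagged_files = {name for name, _ in violations}
high_count = sum(1 for _, confidence in violations if confidence == "high")

print(len(violations), len(flagged_files), high_count)  # 11 10 10
```

Eleven violations span ten files because partner-onepager-emea.pdf fails two checks.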

4. Follow-up prompts

Continue the conversation with Claude to refine, expand, or explore further.

Check the live pages where these assets appear

The exports are one step removed from what customers see. With Claude in Chrome, Claude can open the live pages and run the same checks against what renders there, catching cases where the file was fixed but the page still shows the old version.

For each high-confidence violation, open the live page listed in asset-urls.csv in Chrome and tell me whether the published version has the same issue or has already been corrected.
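
That prompt depends on asset-urls.csv mapping each file to a page. The sketch below shows one possible layout and how it lines up with the findings. The filename and url column names, the example.com addresses, and the function names are all assumptions.

```python
import csv
import io

# Assumption: asset-urls.csv has "filename" and "url" columns.
SAMPLE_CSV = """filename,url
product-hero.png,https://example.com/product
social-tile-feb.png,https://example.com/social/feb
"""


def load_urls(csv_text):
    """Hypothetical helper: map each filename to its live page URL."""
    rows = csv.DictReader(io.StringIO(csv_text))
    return {row["filename"]: row["url"] for row in rows}


def pages_to_check(findings, urls):
    """Split high-confidence files into (filename, url) pairs and unlisted files."""
    # dict.fromkeys drops repeated filenames while keeping their order.
    names = dict.fromkeys(name for name, conf in findings if conf == "high")
    matched = [(name, urls[name]) for name in names if name in urls]
    unlisted = [name for name in names if name not in urls]
    return matched, unlisted


findings = [
    ("product-hero.png", "high"),
    ("social-tile-feb.png", "medium"),
    ("webinar-promo-9.png", "high"),
]
matched, unlisted = pages_to_check(findings, load_urls(SAMPLE_CSV))
print(matched)   # [('product-hero.png', 'https://example.com/product')]
print(unlisted)  # ['webinar-promo-9.png']
```

Anything in the unlisted group needs a URL added to the sheet before its live page can be checked.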

File each high-confidence violation as a task

With Asana or Linear connected, Claude turns each finding into a task with the filename, the rule, and the fix, so the audit ends in your tracker instead of a chat.

Create an Asana task in the Brand Compliance project for every high-confidence violation, assigned to the asset owner, with the filename, the guideline, and the corrected value in the description.
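
As a rough picture of what each task would carry, here is a sketch that turns one finding into the fields the prompt asks for. The dictionary keys, the owner lookup, and the email address are hypothetical; this is not the Asana or Linear API.

```python
def build_task(finding, owners):
    """Hypothetical helper: shape one finding into generic task fields."""
    description = "\n".join([
        f"File: {finding['filename']}",
        f"Guideline: {finding['guideline']}",
        f"Corrected value: {finding['corrected_value']}",
    ])
    return {
        # Assumption: these keys are illustrative, not a tracker's schema.
        "project": "Brand Compliance",
        "title": f"Fix {finding['filename']}: {finding['issue']}",
        "assignee": owners.get(finding["filename"]),  # None if no known owner
        "description": description,
    }


finding = {
    "filename": "email-header-march.png",
    "issue": "banner is #0052B3",
    "guideline": "banner color #004B9F",
    "corrected_value": "#004B9F",
}
owners = {"email-header-march.png": "owner@example.com"}  # hypothetical lookup

task = build_task(finding, owners)
print(task["title"])  # Fix email-header-march.png: banner is #0052B3
```

Claude needs some way to know who owns each asset, so a filename-to-owner list in the folder is likely worth adding.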

Save the audit as a skill and put it on a schedule

When the rules and grouping are right, save them as a skill so the check becomes a one-line request. Then set that skill as a scheduled task in Claude Cowork. Every Friday, Claude runs the same audit on whatever is new in the folder and posts the result to Slack, using the rules you already wrote down.

Save this as a skill called brand-compliance-audit, then schedule it to run every Friday at 2pm and post the summary to #brand-ops.
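
It helps to say in the skill what counts as "new." One possible definition, sketched here, is any image modified since the previous Friday at 2pm local time. That definition and the function names are assumptions, not how Claude Cowork tracks changes.

```python
from datetime import datetime, timedelta
from pathlib import Path

FRIDAY = 4  # datetime.weekday() counts Monday as 0
IMAGE_SUFFIXES = {".png", ".jpg", ".jpeg"}


def window_start(now):
    """Hypothetical helper: one week before the latest Friday 2pm slot."""
    days_back = (now.weekday() - FRIDAY) % 7
    slot = (now - timedelta(days=days_back)).replace(
        hour=14, minute=0, second=0, microsecond=0
    )
    if slot > now:  # Friday morning: today's slot hasn't happened yet
        slot -= timedelta(days=7)
    return slot - timedelta(days=7)


def new_assets(folder, since):
    """Images modified at or after `since` (assumption: mtime means new)."""
    return sorted(
        path
        for path in Path(folder).rglob("*")
        if path.is_file()
        and path.suffix.lower() in IMAGE_SUFFIXES
        and path.stat().st_mtime >= since.timestamp()
    )


# A run just after 2pm on Friday, June 6, 2025 looks back to May 30.
print(window_start(datetime(2025, 6, 6, 14, 0, 30)))  # 2025-05-30 14:00:00
```

Files copied in with their original timestamps would slip past a modified-time check, so a saved list of already-audited filenames may be the safer rule.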

5. Tricks, tips, and troubleshooting

Name the deliverable and the grouping in your prompt

Tell Claude how to group the findings (Logo, Color, Legal, Claims) and what to return per item (filename, issue, guideline value, asset value, confidence). Opus 5.5 follows a format instruction like that closely, so you get a structured list you can act on rather than prose.
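
In data terms, you're asking for one record per finding plus a fixed group order. A minimal sketch of that shape, using two findings from the sample report. The Finding class, the render function, and the line layout are hypothetical.

```python
from collections import defaultdict
from dataclasses import dataclass

GROUP_ORDER = ("Logo", "Color", "Legal", "Claims")  # groups named above


@dataclass(frozen=True)
class Finding:
    """Hypothetical record: a group plus the five per-item fields."""
    group: str
    filename: str
    issue: str
    guideline_value: str
    asset_value: str
    confidence: str


def render(findings):
    """Print-ready report, one block per non-empty group."""
    groups = defaultdict(list)
    for finding in findings:
        if finding.group not in GROUP_ORDER:
            raise ValueError(f"unexpected group: {finding.group}")
        groups[finding.group].append(finding)

    lines = []
    for group in GROUP_ORDER:
        items = groups[group]
        if not items:
            continue
        noun = "violation" if len(items) == 1 else "violations"
        lines.append(f"{group}: {len(items)} {noun}")
        for f in items:
            fields = (f.filename, f.issue, f.guideline_value, f.asset_value, f.confidence)
            lines.append("  " + " | ".join(fields))
    return "\n".join(lines)


report = render([
    Finding("Legal", "event-banner-sf.png", "copyright year", "2025", "2024", "high"),
    Finding("Color", "email-header-march.png", "banner color", "#004B9F", "#0052B3", "high"),
])
print(report)
# Color: 1 violation
#   email-header-march.png | banner color | #004B9F | #0052B3 | high
# Legal: 1 violation
#   event-banner-sf.png | copyright year | 2025 | 2024 | high
```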

Opus 5.5 reads images at high resolution; Claude Cowork is what lets it work through the whole folder

High-resolution reading is a property of the model. Claude Cowork gives the model the entire folder, assets and reference documents together, plus the working context to process all 200 files in one task. You'd get the same reading quality on a handful of uploads in a claude.ai chat with Opus 5.5 selected; Claude Cowork makes the audit practical at folder scale and lets you schedule it.

Tell Claude which rules are mandatory and which allow some tolerance

If legal copy is non-negotiable but a hex value within a few points is acceptable, say so in the prompt or the project instructions. Opus 5.5 will treat legal violations as high priority and near-miss colors as lower priority, so the output arrives sorted the way you'd triage it.
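
Putting a number on "a few points" makes the rule unambiguous. This sketch shows one way the resulting sort could work, assuming a tolerance of 5 points per RGB channel and three priority tiers. The tolerance, the tiers, the function names, and example-tile.png are all hypothetical.

```python
HEX_TOLERANCE = 5  # assumption: allowed difference per RGB channel


def max_channel_gap(a, b):
    """Largest per-channel difference between two '#RRGGBB' codes."""
    return max(
        abs(int(a[i:i + 2], 16) - int(b[i:i + 2], 16)) for i in (1, 3, 5)
    )


def priority(finding):
    """Hypothetical tiers: 0 = legal, 1 = other violations, 2 = near-miss color."""
    if finding["group"] == "Legal":
        return 0
    if finding["group"] == "Color":
        if max_channel_gap(finding["asset"], finding["guide"]) <= HEX_TOLERANCE:
            return 2
    return 1


findings = [
    # Hypothetical near miss: off by 2 points in green and blue.
    {"file": "example-tile.png", "group": "Color", "asset": "#004DA1", "guide": "#004B9F"},
    # From the sample report: off by 20 points in blue.
    {"file": "email-header-march.png", "group": "Color", "asset": "#0052B3", "guide": "#004B9F"},
    {"file": "webinar-promo-9.png", "group": "Legal"},
]

ordered = [f["file"] for f in sorted(findings, key=priority)]
print(ordered)
# ['webinar-promo-9.png', 'email-header-march.png', 'example-tile.png']
```

The same rule in a prompt might read: "List legal violations first, and rank colors within 5 points per channel last."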

6. Ready to try for yourself?

Audit at the scale and pace your team can act on. From one prompt in Claude Cowork, high-confidence violations go to Asana, the items worth a second look stay in the folder, and the summary lands in Slack.