Encode the brand as a skill

Every Claude output across the org stays on-brand.

15 min · Design · Claude Cowork

Set up

Connect your tools

Claude can do more when it works directly with your systems. You control permissions and access.

Add a connector for each tool you want Claude to use.

Figma: Read published variables, type styles, and components straight from the library file.

Notion: Pull the brand guidelines and voice doc from where the team already maintains them.

GitHub (optional): Read the design-tokens package so the skill stays in sync with what ships.

Set your working folder

Drag the files you'll use (the brand guidelines PDF, the voice and tone doc, the tokens JSON) into one folder on your machine, then give Claude access to it in the Claude desktop app. Claude reads from it and writes the skill definition back to it. If you maintain the brand system, create a project from that folder so updates to the guidelines flow through.

Brand / System-Source
brand-guidelines-2026.pdf · Feb 3, 2026 · 3.4 MB
voice-and-tone.docx · Feb 3, 2026 · 52 KB
tokens.json · Apr 20, 2026 · 18 KB

In Cowork’s chat bar: Brand / System-Source
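
It can help to confirm that tokens.json lists what you expect before Claude treats it as the source of truth. Here is a minimal sketch, assuming the file nests groups and marks each token with a "$value" key (the Design Tokens Community Group convention). The `flatten_tokens` helper and the sample values are hypothetical, and your export may use a different shape.

```python
import json


def flatten_tokens(node, path=()):
    """Map dotted token names to their values (hypothetical helper)."""
    # Assumption: any object carrying a "$value" key is a token.
    if "$value" in node:
        return {".".join(path): node["$value"]}
    flat = {}
    for key, child in node.items():
        # Skip metadata keys such as "$type" and descend only into groups.
        if not key.startswith("$") and isinstance(child, dict):
            flat.update(flatten_tokens(child, path + (key,)))
    return flat


# Made-up stand-in for the contents of tokens.json.
SAMPLE = """
{
  "color": {
    "$type": "color",
    "primary": {"$value": "#0B5FFF"},
    "text": {"default": {"$value": "#1A1A1A"}}
  },
  "space": {"sm": {"$value": "8px"}}
}
"""

tokens = flatten_tokens(json.loads(SAMPLE))
for name, value in tokens.items():
    print(f"{name} = {value}")
```

A flat list like this makes missing or misnamed tokens easy to spot before they become rules.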

The prompt

Copy this into Claude

Turn the brand docs in this folder into a shared skill called /on-brand. The skill should enforce our color tokens, typography, spacing, and voice rules on any content or UI it generates, and refuse off-brand patterns with a short reason.

Folder chip: Brand / System-Source
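
To picture what this prompt asks for, the sketch here builds a skill definition with one section per area plus a refusal rule. It assumes the skill is a SKILL.md file with `name` and `description` front matter. The `render_skill` helper, the headings, and the rules are all hypothetical; Claude's actual draft will come from your docs and may be organized differently.

```python
import json


def render_skill(name, description, sections):
    """Return SKILL.md text: front matter, then one heading per rule group."""
    # json.dumps quotes the description so punctuation stays valid YAML.
    lines = ["---", f"name: {name}", f"description: {json.dumps(description)}", "---", ""]
    for heading, rules in sections.items():
        lines.append(f"## {heading}")
        lines.extend(f"- {rule}" for rule in rules)
        lines.append("")
    return "\n".join(lines)


# Placeholder rules; real ones would come from the guidelines and tokens.
skill_md = render_skill(
    "on-brand",
    "Apply brand color, typography, spacing, and voice rules to content and UI.",
    {
        "Color": ["Use only colors defined in tokens.json."],
        "Typography": ["Use only the published type styles."],
        "Spacing": ["Use only values on the spacing scale."],
        "Voice": ["Follow voice-and-tone.docx."],
        "Refusals": ["Decline off-brand requests and give a one-line reason."],
    },
)
print(skill_md)
```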

Why this works

Source

Point at your docs. The folder chip plus "in this folder" tells Claude your guidelines are the authority, not what it knows about branding in general.

Prompt

Name the output. Asking for "a shared skill called /on-brand" instead of "brand guidelines" is the difference between a reusable command and a one-time answer.

Prompt

List what it covers. Naming the parts ("color tokens, typography, spacing, and voice") means Claude reads those sections of your docs first instead of guessing what counts as brand.

Prompt

Define the failure case. "Refuse off-brand patterns with a short reason" is what makes the skill enforce rather than suggest, and the reason teaches whoever gets refused.
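
The difference between enforcing and suggesting is easier to see as a check that returns reasons. This is a rough sketch using simple pattern matching, not how Claude applies a skill. The `review` function, the allowed values, and the banned phrase are all assumptions for illustration.

```python
import re

# Hypothetical brand rules covering the four named areas.
COLORS = {"#0b5fff", "#1a1a1a", "#ffffff"}
FONTS = {"inter"}
SPACING_PX = {0, 4, 8, 16, 24}
BANNED_PHRASES = {"best-in-class"}


def review(text):
    """Return one short reason per violation; an empty list means it passes."""
    reasons = []
    # Color: six-digit hex values must be tokens.
    for color in re.findall(r"#[0-9a-fA-F]{6}\b", text):
        if color.lower() not in COLORS:
            reasons.append(f"{color} is not a color token")
    # Typography: check the first family in each font-family declaration.
    for font in re.findall(r"font-family:\s*([^;,]+)", text):
        family = font.strip().strip("\"'")
        if family.lower() not in FONTS:
            reasons.append(f"{family} is not a brand typeface")
    # Spacing: every pixel value in margin, padding, or gap must be on the scale.
    for value in re.findall(r"(?:margin|padding|gap):\s*([^;]+)", text):
        for px in re.findall(r"(\d+(?:\.\d+)?)px", value):
            if float(px) not in SPACING_PX:
                reasons.append(f"{px}px is not on the spacing scale")
    # Voice: flag banned phrases regardless of case.
    for phrase in sorted(BANNED_PHRASES):
        if phrase in text.lower():
            reasons.append(f'"{phrase}" is off-voice')
    return reasons


print(review("color: #FF00AA; font-family: Inter; padding: 10px;"))
# ['#FF00AA is not a color token', '10px is not on the spacing scale']
```

Each reason names the offending value and the rule it breaks, so the person who gets refused knows what to change.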

Get a better draft

Practice

Add an example to match. Drop an example you like into the folder and Claude matches its structure and voice.

Practice

Ask it to flag uncertainty. Add "flag anything you're not confident about" so you know where to look first when you review the draft.

Make Claude work for you

Your first /on-brand is a starting draft. Once Claude gives you a skill that passes your own brand review, ask it to harden the skill. Layer in your exception list, your sub-brand variations, your accessibility minimums, and the phrasing you never want to see. After a few minutes of conversation, the skill enforces your system from then on.

Edit the /on-brand skill with my feedback.

Folder chip: Brand / System-Source
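
An accessibility minimum works best as a number the skill can test against. One possible sketch, assuming your minimum is the WCAG 2 AA contrast ratio of 4.5:1 for normal text: the formula comes from WCAG, while the function names and the single exception entry are hypothetical.

```python
MIN_CONTRAST = 4.5  # Assumed minimum: WCAG 2 AA for normal-size text.

# Hypothetical exception list: (foreground, background) -> why it is allowed.
EXCEPTIONS = {("#999999", "#ffffff"): "disabled controls"}


def luminance(hex_color):
    """WCAG relative luminance of a #rrggbb color."""
    channels = [int(hex_color[i:i + 2], 16) / 255 for i in (1, 3, 5)]
    # Convert each sRGB channel to linear light.
    r, g, b = (
        c / 12.92 if c <= 0.04045 else ((c + 0.055) / 1.055) ** 2.4
        for c in channels
    )
    return 0.2126 * r + 0.7152 * g + 0.0722 * b


def contrast(fg, bg):
    """Contrast ratio from 1 to 21, lighter color over darker color."""
    lighter, darker = sorted((luminance(fg), luminance(bg)), reverse=True)
    return (lighter + 0.05) / (darker + 0.05)


def check_pair(fg, bg):
    """Return (allowed, reason), consulting the exception list first."""
    exception = EXCEPTIONS.get((fg.lower(), bg.lower()))
    if exception:
        return True, f"allowed by exception: {exception}"
    ratio = contrast(fg, bg)
    verdict = "meets" if ratio >= MIN_CONTRAST else "is below"
    return ratio >= MIN_CONTRAST, f"{ratio:.2f}:1 {verdict} {MIN_CONTRAST}:1"


print(check_pair("#000000", "#FFFFFF"))
print(check_pair("#999999", "#FFFFFF"))
```

Recording why each exception exists keeps the list reviewable as it grows.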

Make it repeatable

Share it as an artifact

Guidelines change; the skill should too. Ask Claude to publish a brand-compliance summary as an artifact so anyone can see exactly what /on-brand enforces today. Ask again whenever the skill changes so the summary reflects the latest guidelines.

Publish a one-page summary of what /on-brand enforces as an artifact for the whole company.

Folder chip: Brand / System-Source
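
A published summary goes stale the moment the skill changes, so it helps to know when to ask again. One way to tell, sketched here under the assumption that the rules can be written as a simple dictionary, is to stamp the summary with a hash of those rules. The helper names, the "Rules version" line, and the sample rules are hypothetical, not a Claude feature.

```python
import hashlib
import json


def fingerprint(rules):
    """Short, stable hash of the rule set (key order does not matter)."""
    canonical = json.dumps(rules, sort_keys=True)
    return hashlib.sha256(canonical.encode("utf-8")).hexdigest()[:8]


def render_summary(rules):
    """One line per area, headed by the version stamp."""
    lines = ["What /on-brand enforces", f"Rules version: {fingerprint(rules)}", ""]
    for area, items in rules.items():
        lines.append(f"{area}: {'; '.join(items)}")
    return "\n".join(lines)


def is_stale(summary, rules):
    """True when the summary was rendered from a different rule set."""
    return f"Rules version: {fingerprint(rules)}" not in summary


# Placeholder rules for illustration.
published = {"Color": ["tokens only"], "Voice": ["no jargon"]}
current = {"Color": ["tokens only"], "Voice": ["no jargon", "active voice"]}

summary = render_summary(published)
print(is_stale(summary, published))  # False
print(is_stale(summary, current))  # True
```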

Re-sync it with every guideline change

The brand evolves; the skill should follow without a ticket. Ask Claude to set up a scheduled task, or open Scheduled in the sidebar and create one there. Claude then drafts an update to /on-brand each week from the source folder and the Figma library.

Set up a scheduled task for Mondays at 9am: re-read Brand / System-Source and the Figma library and rebuild /on-brand, then give me a short changelog of what the skill now enforces differently.

Folder chip: Brand / System-Source

Scheduled task (active): Brand skill re-sync

Each Monday at 9am, re-reads the guidelines folder and Figma library, drafts an update to /on-brand, and gives you a short changelog of what the update enforces differently.

Schedule: every Monday at 9:00 AM

To use a folder on your computer during a scheduled task, keep your computer on and awake with the Claude desktop app open so Claude can access it.
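
The weekly changelog amounts to comparing last week's rules with this week's. A minimal sketch of that comparison, assuming both versions are flattened into name-to-value pairs; the `changelog` function and the token values are made up, and Claude may word its own changelog differently.

```python
def changelog(old, new):
    """List added, removed, and changed rules in alphabetical order."""
    entries = []
    # The union of keys covers rules that exist in only one version.
    for name in sorted(old.keys() | new.keys()):
        if name not in old:
            entries.append(f"Added {name}: {new[name]}")
        elif name not in new:
            entries.append(f"Removed {name} (was {old[name]})")
        elif old[name] != new[name]:
            entries.append(f"Changed {name}: {old[name]} -> {new[name]}")
    return entries or ["No enforcement changes."]


# Hypothetical snapshots from two consecutive Mondays.
last_week = {"color.primary": "#0B5FFF", "font.legacy": "Arial", "space.sm": "8px"}
this_week = {"color.primary": "#0A58EB", "space.sm": "8px", "space.xs": "4px"}

print("\n".join(changelog(last_week, this_week)))
# Changed color.primary: #0B5FFF -> #0A58EB
# Removed font.legacy (was Arial)
# Added space.xs: 4px
```

Unchanged rules stay out of the output, which keeps the Monday review short.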

Share with your teammates

Your /on-brand skill now carries your tokens, your type scale, your voice rules, and your refusal list. Share it workspace-wide so marketing, product, sales, and support all generate from the same system, and the design team stops policing the brand after the fact.

What changes for the design system team