1. Describe the task
Claude can read hundreds of deal notes and identify recurring themes in minutes. Combine that analysis with your strategic insight to create a set of competitive intelligence battlecards that reveal patterns across competitors and live in one place.
Ask Claude to build a dashboard covering multiple competitors, with an individual battlecard for each. Every card should include specific talk tracks, objection handling scripts, and positioning strategies drawn from your CRM and competitive intelligence sources.
Pull the closed-lost deals in our CRM from the last 6 months where DataGuard, BackupPro, or SecureVault appear in the competitor field. Read the deal notes for each competitor and tell me what patterns you see for each one. Search the web for their websites, G2 reviews, and recent positioning to find additional information.
Then, build a React-based competitive intelligence dashboard with a list view showing all three competitors and detailed battlecards for each. Build it like a modern analytics dashboard - clean, flat, metric-dense, with that tech meets creative minimalism. Think calculator app but for competitive intelligence.
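The first half of this prompt is a filter you can state precisely, which helps when checking that the right deals were pulled. Here is a minimal sketch of that selection logic. The Deal shape, its field names, and the groupLostDeals function are assumptions for illustration, not a HubSpot or Salesforce schema.

```typescript
// Hypothetical closed-deal record; real CRM exports use different field names.
interface Deal {
  id: string;
  stage: "closed-won" | "closed-lost";
  competitor: string; // assumed to be a free-text field
  closedAt: Date;
  notes: string;
}

const COMPETITORS = ["DataGuard", "BackupPro", "SecureVault"];

// Hypothetical helper: groups closed-lost deals from the last 6 months by competitor.
function groupLostDeals(deals: Deal[], now: Date): Record<string, Deal[]> {
  // Step back 6 calendar months (month-end dates may roll forward a few days).
  const cutoff = new Date(now.getTime());
  cutoff.setUTCMonth(cutoff.getUTCMonth() - 6);

  const groups: Record<string, Deal[]> = {};
  for (const competitor of COMPETITORS) {
    groups[competitor] = deals.filter(
      (deal) =>
        deal.stage === "closed-lost" &&
        deal.closedAt.getTime() >= cutoff.getTime() &&
        // Case-insensitive substring match on the competitor field.
        deal.competitor.toLowerCase().includes(competitor.toLowerCase())
    );
  }
  return groups;
}
```

Because the match is a substring, a deal that lists two competitors lands in both groups, so its notes inform both battlecards.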
2. Give Claude context
Claude needs details about your product, your competitors, and your typical sales scenarios to create battlecards that reflect real selling situations.
Required context
Connect your CRM, like HubSpot or Salesforce, so Claude can pull your closed-lost deals automatically.
Make sure Web Search is turned on so Claude can research competitor sites and reviews. If you have the new Claude experience, there's no web search toggle. Claude searches the web when it helps.
Upload a screenshot of your website or sales materials if you want the battlecards to match your brand's colors and fonts.
3. What Claude creates
Claude produces a dashboard with a battlecard for each competitor, structured for quick reference during sales calls. Each card covers competitive positioning, differentiation strategies, objection handling scripts, and talk tracks to help your sales team win more competitive deals.
I've created a competitive intelligence dashboard tracking DataGuard, BackupPro, and SecureVault based on your CRM data and competitive research.
Overview page:
- Competitor cards - Each competitor shows their win rate, trend direction, average deal size, and sales cycle at a glance
- Pattern detection - Highlighted key patterns like "Security hooks early, decisions turn on 'more customers' + 'too simple'" with frequency data
- Comparative metrics - See your win rate against each competitor side-by-side (72% vs DataGuard, 81% vs BackupPro, 68% vs SecureVault)
Center content - Tabbed sections:
- Vulnerabilities - Three major weak points with specific ask questions: "Show me day-one deployment" exposes their 12-week implementation gap
- Talk tracks - Power positioning with exact wording: "DataGuard confuses complexity with sophistication. Apple secures 2 billion devices with one button."
- Discovery questions - Trap questions in grid format: "Can you restore files in-app?" forces them to admit they'll send an engineer
- Objections - Common objections you'll hear → what to say → proof points to reference
- Positioning - How to reframe their claims: "enterprise-grade" → operational excellence, "military security" → recovery speed
Right sidebar:
- Red flags - When to walk away from a deal (no timeline, purely feature-driven decisions, zero incumbent dissatisfaction)
- Win metrics - Your success rates when using the battlecard (72% win rate, 2.4× faster close, $147K average won deal)
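This sketch shows one plausible way to compute the numbers on each competitor card, assuming win rate means won deals divided by all closed deals against that competitor. The ClosedDeal and CardMetrics types and the cardMetrics function are hypothetical, not the code Claude generates.

```typescript
// Hypothetical input: one closed deal against a single competitor.
interface ClosedDeal {
  competitor: string;
  won: boolean;
  amountUsd: number;
  cycleDays: number;
}

// Hypothetical output: the figures shown on a competitor card.
interface CardMetrics {
  winRatePct: number;
  avgDealUsd: number;
  avgCycleDays: number;
}

// Arithmetic mean; callers must pass a non-empty array.
function mean(values: number[]): number {
  return values.reduce((sum, v) => sum + v, 0) / values.length;
}

// Returns null when there are no deals, rather than a misleading 0%.
function cardMetrics(deals: ClosedDeal[], competitor: string): CardMetrics | null {
  const matched = deals.filter((d) => d.competitor === competitor);
  if (matched.length === 0) return null;

  // Assumed definition: win rate = won / (won + lost), as a whole percentage.
  const wins = matched.filter((d) => d.won).length;
  return {
    winRatePct: Math.round((wins / matched.length) * 100),
    avgDealUsd: mean(matched.map((d) => d.amountUsd)),
    avgCycleDays: mean(matched.map((d) => d.cycleDays)),
  };
}
```

Under this definition, a hypothetical 18 wins and 7 losses gives 18 / 25 = 72%. A win rate needs closed-won deals as well as closed-lost ones, so include both in the CRM pull if you want this metric.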
4. Follow-up prompts
Continue the conversation with Claude to refine, expand, or explore further.
Generate training scenarios
Turn the competitive intelligence into realistic role-play scenarios for new sales team members, based on actual objections in your loss data.
Create three realistic sales call scenarios using actual objections from our BackupPro losses. Include the objection, our response, and likely follow-up questions.
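One reasonable way to choose the three scenarios is to start from the objections that appear in the most losses. This is a rough sketch, assuming each lost deal has already been tagged with short objection labels; LossRecord and topObjections are hypothetical names.

```typescript
// Hypothetical record: a lost deal tagged with objection labels.
interface LossRecord {
  competitor: string;
  objections: string[];
}

// Hypothetical helper: the n objections raised in the most lost deals.
function topObjections(losses: LossRecord[], competitor: string, n = 3): string[] {
  const counts = new Map<string, number>();
  for (const loss of losses) {
    if (loss.competitor !== competitor) continue;
    // A Set counts each objection once per deal, even if it was tagged twice.
    new Set(loss.objections).forEach((objection) => {
      counts.set(objection, (counts.get(objection) ?? 0) + 1);
    });
  }
  return Array.from(counts.entries())
    // Highest count first; ties broken alphabetically for a stable order.
    .sort((a, b) => b[1] - a[1] || a[0].localeCompare(b[0]))
    .slice(0, n)
    .map(([objection]) => objection);
}
```

Counting deals rather than mentions keeps one long, repetitive deal note from dominating the training material.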
Analyze competitive trends over time
Claude can track how competitor positioning changes quarter over quarter, helping you anticipate their next moves and adjust your strategy.
Compare our current DataGuard intelligence to the battlecard from Q2. What has changed in their positioning, and should we update our counter-messaging?
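At its simplest, a quarter-over-quarter comparison asks which positioning claims are new, which were dropped, and which persisted. The sketch below assumes each battlecard's positioning is stored as a list of short phrases; diffPositioning is a hypothetical helper that matches exact phrases only.

```typescript
// Hypothetical result of comparing two quarters of positioning claims.
interface PositioningDiff {
  added: string[];
  dropped: string[];
  unchanged: string[];
}

// Normalize case and surrounding whitespace so trivial edits don't count as changes.
const normalize = (claim: string): string => claim.trim().toLowerCase();

// Hypothetical helper: set difference between previous and current claims.
function diffPositioning(previous: string[], current: string[]): PositioningDiff {
  const before = new Set(previous.map(normalize));
  const after = new Set(current.map(normalize));
  return {
    added: current.filter((c) => !before.has(normalize(c))),
    dropped: previous.filter((c) => !after.has(normalize(c))),
    unchanged: current.filter((c) => before.has(normalize(c))),
  };
}
```

Added claims are candidates for new counter-messaging, and dropped claims may point to talk tracks you can retire. An exact match treats a reworded claim as one drop plus one addition, so read the pairs before acting on them.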
5. Tricks, tips, and troubleshooting
Combine multiple data sources for better intelligence
Connect your CRM for sales data, Google Drive for competitive research documents, and Slack for team discussions about competitor challenges. Claude finds patterns across all three sources, creating richer battlecards with more context. For example, if your Slack #sales channel mentions DataGuard's implementation delays and your CRM notes confirm it, Claude will emphasize that vulnerability.
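The underlying idea is corroboration: a finding that shows up in several independent sources deserves more weight. This sketch illustrates it by ranking findings on the number of distinct sources that mention them. The Mention type and rankByCorroboration function are hypothetical.

```typescript
// The three sources named above.
type IntelSource = "crm" | "drive" | "slack";

// Hypothetical record: one mention of a finding in one source.
interface Mention {
  finding: string;
  source: IntelSource;
}

// Hypothetical helper: ranks findings by how many distinct sources back them.
function rankByCorroboration(mentions: Mention[]): { finding: string; sources: number }[] {
  const byFinding = new Map<string, Set<IntelSource>>();
  for (const { finding, source } of mentions) {
    const seen = byFinding.get(finding) ?? new Set<IntelSource>();
    seen.add(source); // repeated mentions in one source count once
    byFinding.set(finding, seen);
  }
  return Array.from(byFinding.entries())
    .map(([finding, seen]) => ({ finding, sources: seen.size }))
    .sort((a, b) => b.sources - a.sources);
}
```

With this ranking, implementation delays mentioned in both Slack and the CRM come out ahead of a complaint repeated many times in Slack alone.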
Always verify specific facts before sharing
Claude excels at identifying patterns in your deal notes and synthesizing information across competitors. However, always double-check specific competitor pricing, feature launch dates, and customer names that appear in a battlecard. Ask Claude to include citations and reference links so each detail is easy to verify.
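If battlecard facts are stored as structured entries, this check can become a review queue. A minimal sketch, assuming each fact is tagged with a kind and an optional citation link; the BattlecardFact type, the kind labels, and reviewQueue are hypothetical.

```typescript
// Hypothetical fact entry; the kind labels are assumptions for illustration.
interface BattlecardFact {
  text: string;
  kind: "pricing" | "launch-date" | "customer-name" | "pattern";
  citationUrl?: string;
}

// The detail types that should always be double-checked.
const MUST_VERIFY = new Set<BattlecardFact["kind"]>(["pricing", "launch-date", "customer-name"]);

// Hypothetical helper: every must-verify fact, with uncited ones listed first.
function reviewQueue(facts: BattlecardFact[]): BattlecardFact[] {
  const toCheck = facts.filter((f) => MUST_VERIFY.has(f.kind));
  const uncited = toCheck.filter((f) => !f.citationUrl);
  const cited = toCheck.filter((f) => Boolean(f.citationUrl));
  return uncited.concat(cited);
}
```

Cited facts stay in the queue on purpose: a link makes a claim easy to verify, but someone still has to confirm that the source says what the battlecard says.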
6. Ready to try for yourself?
Equip your sales team with unified competitive intelligence. Work with Claude to synthesize what you know about multiple competitors into one dashboard that helps you close more deals.
