Build a custom bucket list

Turn any tracker, organizer, or goal system you've imagined into a working interactive tool. Describe what you want and watch Claude build it.

15 min · Personal · Claude

1. Describe the task

Claude can build custom interactive tools tailored to your goals. Describe the experience and interface you want, and Claude designs an app with the features and feel you have in mind.

Tell Claude what you want to track, organize, or build, and how you want it to look and feel.

I want to create an interactive "bucket list builder" that feels like browsing a beautiful, high-end boutique, but for life experiences instead of products.

The concept: Transform "I should make a future goals list" into something more joyful. Instead of just a normal list, I want an experience.

Design: This needs to look like a world-class iOS app. Clean, intentional graphic design. Every detail (typography, spacing, hierarchy) should feel curated and thought-through. The end result should be stunning.

Include: Experiences by category; saving certain experiences to "My List"; toggles between browsing and viewing saved items, satisfying interactions when selecting items.

Populate it with beautiful life experiences to browse. Then, add in some additional fun surprises!

2. Give Claude context

Claude can build interactive apps directly in conversation. For more sophisticated designs, giving Claude direction about the aesthetic you want produces dramatically better results.

Required context

No uploads or external tools needed.

3. What Claude creates

Claude builds a fully interactive application that matches your specifications: browsable, clickable, and styled to your design standards.

I've created your bucket list builder with that high-end boutique feel. Here's what I built:

Design approach: Clean iOS-style aesthetics with SF Pro typography sensibility, generous whitespace, and subtle elevation changes on hover. The color palette stays neutral (#1C1C1E, #8E8E93, #F2F2F7) so the experience descriptions become the color, through imagination.

Features:

  • Category filtering across Wonder, Adventure, Craft, and Achievement
  • Toggle between Browse and My List views, each experience card shows timeframe and relative cost, and smooth hover states and satisfying save interactions
  • Various curated experiences from Northern Lights to Japanese tea ceremonies

Click any card to add it to your list. The saved count updates automatically. Try filtering by category, then switching to My List to see your curated collection.

Want me to adjust the styling, add more experiences, or change how the categories work?
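
Curious what might sit behind those features? Here is a minimal sketch of how filtering, the Browse/My List toggle, and saving could share one small piece of state. It is not the code Claude generates. The type and function names, the "All" filter, the 1 to 3 cost scale, the click-again-to-unsave behavior, and the sample timeframes, costs, and category assignments are all assumptions for illustration.

```typescript
type Category = "Wonder" | "Adventure" | "Craft" | "Achievement";

// Hypothetical shape of one experience card.
interface Experience {
  id: string;
  name: string;
  category: Category;
  timeframe: string;
  cost: 1 | 2 | 3; // assumed scale for relative cost
}

interface AppState {
  view: "browse" | "myList";
  category: Category | "All"; // "All" is an assumed default filter
  savedIds: string[];
}

// Placeholder data: timeframes, costs, and categories are made up.
const catalog: Experience[] = [
  { id: "aurora", name: "See the Northern Lights", category: "Wonder", timeframe: "1 week", cost: 3 },
  { id: "tea", name: "Attend a Japanese tea ceremony", category: "Craft", timeframe: "1 day", cost: 2 },
];

// Save a card, or unsave it if it is already saved (assumed behavior).
// Returns a new state object and leaves the old one untouched.
function toggleSaved(state: AppState, id: string): AppState {
  const savedIds = state.savedIds.includes(id)
    ? state.savedIds.filter((saved) => saved !== id)
    : [...state.savedIds, id];
  return { ...state, savedIds };
}

// A card is shown only if it passes both the view and the category filter.
function visibleCards(state: AppState, cards: Experience[]): Experience[] {
  return cards.filter(
    (card) =>
      (state.view === "browse" || state.savedIds.includes(card.id)) &&
      (state.category === "All" || card.category === state.category),
  );
}
```

In this version the saved count is simply `savedIds.length`, so it cannot drift out of sync with what My List shows.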

4. Follow-up prompts

Continue the conversation with Claude to refine, expand, or explore further.

Turn dreams into plans

Make the app a launchpad, not just a list. Add a button that generates a ready-to-use prompt for a future Claude conversation, pre-filled with context about the experience you want to pursue.

Add a 'Make this happen' button on each saved card. When I click it, show me a prompt I can copy into a new Claude chat. The prompt should include the experience name and my description, then ask Claude to help me research to help me accomplish it.
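
A button like this mostly needs to fill in a template. Here is a rough sketch, assuming each saved card stores a name and your description. The `SavedCard` type, the `buildPlanPrompt` function, and the prompt wording are hypothetical, and Claude may structure it differently.

```typescript
// Hypothetical fields for a saved card.
interface SavedCard {
  name: string;
  description: string;
}

// Build the text you would paste into a new Claude chat.
// The wording is an assumption; adjust it to taste.
function buildPlanPrompt(card: SavedCard): string {
  const parts = [`I want to make this experience happen: ${card.name.trim()}.`];

  // Leave out the description paragraph when it is empty.
  const description = card.description.trim();
  if (description) {
    parts.push(`In my own words: ${description}`);
  }

  parts.push("Please help me research how to accomplish it.");
  return parts.join("\n\n");
}
```

In a browser, `navigator.clipboard.writeText` can copy the result, but clipboard access may be blocked in some embedded pages, so showing the prompt as selectable text is a sensible fallback.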

Receive suggestions for what's next

Embed Claude's intelligence directly in your app. Artifacts can call Claude to analyze your choices and generate fresh recommendations on the fly. This isn't static logic: it's Claude thinking inside your tool.

Add a 'Surprise me with something new' button. When I tap it, have the app send my saved experiences to Claude and ask it to suggest one I haven't considered—something that fits the patterns in what I've chosen and show Claude's reasoning.
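
The round trip behind that button might look like this sketch: list the saved items, ask for a structured reply, and check it before display. `askClaude` is a hypothetical stand-in for however the artifact actually calls Claude, not a real API. The other function names, the prompt wording, and the JSON reply format are also assumptions.

```typescript
// Hypothetical stand-in: sends a prompt to Claude and resolves to its text reply.
type AskClaude = (prompt: string) => Promise<string>;

// Assumed reply format.
interface Suggestion {
  name: string;
  reasoning: string;
}

function buildSurprisePrompt(saved: string[]): string {
  return [
    "These experiences are on my bucket list:",
    ...saved.map((item) => `- ${item}`),
    "Suggest one new experience that fits the patterns in these choices.",
    'Reply as JSON: {"name": "...", "reasoning": "..."}',
  ].join("\n");
}

// Returns null if the reply is malformed or repeats a saved item.
function parseSuggestion(reply: string, saved: string[]): Suggestion | null {
  // Tolerate extra text around the JSON by slicing to the outermost braces.
  const start = reply.indexOf("{");
  const end = reply.lastIndexOf("}");
  if (start === -1 || end <= start) return null;

  try {
    const data = JSON.parse(reply.slice(start, end + 1));
    if (typeof data.name !== "string" || typeof data.reasoning !== "string") return null;
    const suggested: string = data.name.trim();
    const isRepeat = saved.some((item) => item.toLowerCase() === suggested.toLowerCase());
    return isRepeat ? null : { name: suggested, reasoning: data.reasoning };
  } catch {
    return null; // the sliced text was not valid JSON
  }
}

// What the button handler could call.
async function surpriseMe(saved: string[], askClaude: AskClaude): Promise<Suggestion | null> {
  const reply = await askClaude(buildSurprisePrompt(saved));
  return parseSuggestion(reply, saved);
}
```

Asking for the reasoning as its own field makes it easy to show next to the suggestion, and a `null` result gives the app a clear cue to offer a retry.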

Add animation and personalization

Motion and small personal touches make the difference between a prototype and something you want to use. Ask for intro animations, hover effects, or a setup screen that tailors the experience to you.

Add a first-time setup that asks my name and birthday. Use my name in the header and calculate my age somewhere subtle. When I mark something complete, animate the card to explode into hundreds of tiny, dissolving particles that keep the card's colors. Make it satisfying.
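
Two pieces of that request involve a little arithmetic: the age and the particle burst. Here is a minimal sketch of both, without the drawing code. The function names, the YYYY-MM-DD birthday format, and the speed, gravity, and fade values are assumptions you would likely tune by eye.

```typescript
// Age in whole years. Assumes the birthday is stored as "YYYY-MM-DD".
function ageOn(birthday: string, today: Date): number {
  const [year, month, day] = birthday.split("-").map(Number);
  const thisMonth = today.getMonth() + 1; // getMonth() is zero-based
  const hadBirthday = thisMonth > month || (thisMonth === month && today.getDate() >= day);
  return today.getFullYear() - year - (hadBirthday ? 0 : 1);
}

interface Particle {
  x: number;
  y: number;
  vx: number; // pixels per second
  vy: number;
  color: string;
  opacity: number;
}

// Assumed tuning values.
const MAX_SPEED = 400; // pixels per second
const GRAVITY = 600; // pixels per second squared
const FADE_SECONDS = 1;

// Scatter particles across the card, each moving in a random direction
// and cycling through the card's own colors.
function burst(width: number, height: number, colors: string[], count = 300): Particle[] {
  return Array.from({ length: count }, (_, i) => {
    const angle = Math.random() * 2 * Math.PI;
    const speed = Math.random() * MAX_SPEED;
    return {
      x: Math.random() * width,
      y: Math.random() * height,
      vx: Math.cos(angle) * speed,
      vy: Math.sin(angle) * speed,
      color: colors[i % colors.length],
      opacity: 1,
    };
  });
}

// Advance by dt seconds and drop particles that have fully faded.
function advance(particles: Particle[], dt: number): Particle[] {
  return particles
    .map((p) => ({
      ...p,
      x: p.x + p.vx * dt,
      y: p.y + p.vy * dt,
      vy: p.vy + GRAVITY * dt, // screen y grows downward, so this pulls particles down
      opacity: p.opacity - dt / FADE_SECONDS,
    }))
    .filter((p) => p.opacity > 0);
}
```

An app could call `advance` from a `requestAnimationFrame` loop, draw what remains, and stop once the list is empty. Scaling by elapsed time keeps the burst roughly the same length on fast and slow screens.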

5. Tricks, tips, and troubleshooting

Use pictures as quick references

Upload a screenshot of an app you love. "Make it feel like this" gives Claude more to work with than describing aesthetics from scratch. You can also screenshot your artifact and circle something specific: "This part. Fix this."

Your artifact can think

Artifacts can call Claude directly instead of only showing static content. Your app can analyze what you've saved, generate personalized suggestions, write custom text, or respond to what you're doing. Ask Claude to "embed AI in the app" or "have the app call Claude" when you want your tool to reason, not just display.

Reuse what works

Once you have an aesthetic you like, ask Claude to apply it elsewhere. "Use this same design system for a reading list tracker" or "Make me a gift ideas app with this exact visual style." You've already done the hard work of defining the feel.
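
One way to make a look portable is to capture it as a handful of named values you can paste into the next request. This sketch uses the three neutral colors from the bucket list app. The token names, the role given to each color, the font stack, and the spacing values are assumptions for illustration.

```typescript
// Colors come from the bucket list palette; names, roles, and other values are assumed.
const theme: Record<string, string> = {
  ink: "#1C1C1E",
  muted: "#8E8E93",
  surface: "#F2F2F7",
  fontFamily: "system-ui, sans-serif",
  cardRadius: "16px",
  gap: "24px",
};

// Turn the tokens into CSS custom properties, converting camelCase to kebab-case.
function toCssVariables(tokens: Record<string, string>): string {
  const lines = Object.entries(tokens).map(([key, value]) => {
    const cssName = key.replace(/[A-Z]/g, (letter) => `-${letter.toLowerCase()}`);
    return `  --${cssName}: ${value};`;
  });
  return `:root {\n${lines.join("\n")}\n}`;
}
```

A reading list tracker or gift ideas app that styles itself with `var(--ink)` and `var(--card-radius)` would then share the same values as the original.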

6. Ready to try for yourself?

Create interactive tools with custom interfaces, tailored to how you like to explore and learn. Describe your ideas to Claude, then refine them together until the tool works for you.