1. Describe the task
In Cowork, Claude connects to your messaging apps, task tools, and dashboards at the same time. It reads full conversation histories, surfaces discussions you weren't part of, and ties metrics to the threads behind them.
In your prompt, describe how you want the briefing structured and what counts as urgent. Claude pulls together what matters into a single briefing.
I need my morning briefing. Pull from Slack and Notion, and visit my team dashboard: https://metrics.acme-corp.com/ops-team
Structure it as:
- Urgent items from the dashboard (anything red or trending down)
- Slack threads where I'm mentioned — read the full threads for context
- Threads I'm not in but should probably know about based on my current tasks
- Tasks due this week and anything blocking them
For urgent items, pull the deeper context: who's involved, what's been discussed, what's still unresolved.
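It can help to check what an urgency rule like "anything red or trending down" actually covers. Here is a minimal sketch of that rule read literally. It is not how Cowork evaluates your prompt: the Metric fields, the status values, and all the numbers are hypothetical placeholders.

```python
from dataclasses import dataclass


@dataclass
class Metric:
    """Hypothetical shape for one dashboard tile (assumption, not a Cowork type)."""
    name: str
    status: str      # assumed values: "green", "yellow", "red"
    previous: float  # value in the prior period
    current: float   # value in the current period


def is_urgent(metric: Metric) -> bool:
    """Literal reading of the prompt: red status, or a value that fell."""
    return metric.status == "red" or metric.current < metric.previous


# Placeholder data for illustration only.
metrics = [
    Metric("pipeline velocity", "yellow", previous=100, current=85),
    Metric("support tickets", "yellow", previous=100, current=123),
    Metric("budget", "red", previous=50, current=50),
]

urgent = [m.name for m in metrics if is_urgent(m)]
print(urgent)  # ['pipeline velocity', 'budget']
```

Read literally, the rule skips support tickets, where a rising number is the bad direction. If you track metrics like that, it may be worth naming them in your prompt.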
2. Give Claude context
Cowork is a workspace in Claude that connects to your tools via connectors and reads from browser tabs via Claude in Chrome. It lives in the Claude Desktop app, and with remote sessions (check availability for your plan) your Cowork sessions are available on web and mobile too. Add your messaging, task, and dashboard sources, and Cowork queries them in parallel.
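To picture what querying in parallel means, here is a rough sketch using Python's asyncio. It stands in for the idea only and is not Cowork's implementation: query_source, query_all, and the delays are hypothetical, and a sleep simulates each connector's response time.

```python
import asyncio


async def query_source(name: str, delay: float) -> tuple[str, list[str]]:
    """Hypothetical stand-in for one connector call."""
    await asyncio.sleep(delay)  # simulate waiting on the network
    return name, [f"item from {name}"]


async def query_all(delays: dict[str, float]) -> dict[str, list[str]]:
    """Start every query at once and wait for all of them to finish."""
    pairs = await asyncio.gather(
        *(query_source(name, delay) for name, delay in delays.items())
    )
    return dict(pairs)  # gather returns results in the order given


# Placeholder delays in seconds.
results = asyncio.run(query_all({"slack": 0.02, "notion": 0.01, "dashboard": 0.05}))
print(list(results))  # ['slack', 'notion', 'dashboard']
```

Because the waits overlap, the total time in this sketch is roughly that of the slowest source rather than the sum of all three.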
What to expect: After your initial prompt in Cowork, Claude may ask you questions, such as which channels matter most, what timeframe to cover, or how to format the briefing. It then builds a plan you can review in the sidebar. Settling these details up front helps Claude run more independently and deliver something closer to finished.
Required context
To get started:
- Download Claude Desktop (or go to Claude.ai with remote sessions) and start a Cowork session
- Add connectors for Slack, Notion, and any other tools you want in the briefing
- Install Claude in Chrome and add it as a connector for dashboard access
3. What Claude creates
Cowork creates a structured briefing organized by priority, combining related context from different platforms into a single item where relevant. Using the Claude in Chrome connector, Claude opens your dashboard in a new browser tab and reads it directly, pulling metrics and context alongside your Slack and Notion data.
Here's your morning briefing for January 22:
Dashboard alerts
- Pipeline velocity is down 15% this week — I found a related thread in #sales where Maria mentioned two deals slipping to next quarter.
- Support ticket volume trending up — 23% increase over the last 3 days.
Threads where you're needed
- #ops-team — Lisa tagged you about the vendor contract renewal. Related to your Notion task due Friday.
- #leadership — Discussion about headcount planning. You weren't tagged but it relates to your hiring request.
Tasks due this week
- "Finalize Q1 vendor agreements" — due Friday, blocked on budget confirmation
- "Review marketing brief" — due tomorrow
4. Follow-up prompts
Continue the conversation with Claude to refine, expand, or explore further.
Go deeper on a dashboard alert
Get the full context behind a metric. Cowork pulls the related threads, tasks, and history so you understand what's driving the number.
"Tell me more about the pipeline velocity drop. Pull the full thread from #sales, any related tasks, and what's been discussed about those slipping deals."
Draft a response with full context
Move from briefing to action. Cowork drafts a reply using everything it knows about the topic — the thread history, related tasks, and your current priorities.
"Draft a response to Lisa's vendor contract thread. I want to confirm we're moving forward but need to flag the budget dependency."
Surface everything on one topic
Pull together all mentions of a project, person, or issue across sources.
"What else has been said about headcount planning? Pull from Slack, Notion, and anything on the dashboard related to hiring or team size."
5. Tricks, tips, and troubleshooting
Watch the progress panel
Cowork shows which connectors are being queried in real time. If your briefing is taking longer than expected, you can see which platform is the bottleneck.
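As a rough analogy for reading the panel, this sketch reports each source as it finishes and lists the ones still pending. The functions and delays are hypothetical and do not reflect how Cowork builds its progress panel.

```python
import asyncio


async def timed_query(name: str, delay: float) -> str:
    """Hypothetical connector call; the sleep simulates response time."""
    await asyncio.sleep(delay)
    return name


async def watch_progress(delays: dict[str, float]) -> list[str]:
    """Print progress as queries finish and return the completion order."""
    pending = set(delays)
    finished = []
    queries = [timed_query(name, delay) for name, delay in delays.items()]
    for next_done in asyncio.as_completed(queries):
        name = await next_done
        pending.discard(name)
        finished.append(name)
        print(f"done: {name}; waiting on: {sorted(pending)}")
    return finished


# Placeholder delays in seconds.
order = asyncio.run(watch_progress({"slack": 0.05, "notion": 0.01, "dashboard": 0.2}))
print("bottleneck:", order[-1])  # bottleneck: dashboard
```

When queries run in parallel, the source left pending the longest is the one holding up the briefing.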
Iterate in the same conversation
Your first briefing request establishes context. Follow-up prompts can refine the briefing without re-querying every source.
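A cache is a loose mental model for this reuse of context. The sketch below assumes a hypothetical BriefingSession class and fetch function; it illustrates the idea rather than how Cowork stores a conversation.

```python
class BriefingSession:
    """Hypothetical model of one conversation's accumulated context."""

    def __init__(self, fetch):
        self._fetch = fetch  # callable that queries a source by name
        self._context = {}   # results gathered so far, keyed by source

    def get(self, source, refresh=False):
        """Reuse earlier results unless missing or a refresh is requested."""
        if refresh or source not in self._context:
            self._context[source] = self._fetch(source)
        return self._context[source]


calls = []  # records every real query made


def fake_fetch(source):
    """Placeholder for a connector call."""
    calls.append(source)
    return f"data from {source}"


session = BriefingSession(fake_fetch)
session.get("slack")                # first request: queries the source
session.get("slack")                # follow-up: reuses the context
session.get("slack", refresh=True)  # explicit refresh: queries again
print(calls)  # ['slack', 'slack']
```

Under this model, reused context can go stale, so it may be worth asking Claude to re-check a source when you return to the conversation later in the day.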
Briefings run remotely by default
A scheduled briefing runs on Anthropic's servers as a remote session, so it's ready even while your laptop is closed, and you can open it on desktop, web, or mobile.
6. Ready to try for yourself?
Connect your platforms to Cowork and start your day knowing where your attention is needed most.