Build analysis from browser charts and folder data

Pull your quarterly revenue from scattered board decks, then grab GDP and inflation data from FRED. Claude creates a comparison chart showing how your growth stacks up against the macro environment.

15 min · Finance · Claude Cowork

1. Describe the task

Claude reads files from your folders and pulls live data from the web in a single conversation. Point it at a folder of board decks and a data source like FRED. It extracts the revenue figures directly, no prep needed.

Tell Claude what comparison you're making and what format you want the deliverable in. Lead with the goal: a growth comparison for a board meeting. Set a clear boundary on the data (Q1 through Q4 2025) and say what the deliverable is and where Claude should save it. Brief Claude the way you'd brief a capable colleague, with the outcome and the sources, then let it run. Claude builds the analysis and saves the finished file to your computer.

I'm preparing for our board meeting and need to show how our growth compares to the broader economy.

  • Pull our revenue figures from the Q1-Q4 2025 board decks.
  • Use Claude in Chrome to open FRED in my browser and grab GDP growth and inflation for the same quarters.
  • Create a chart comparing our revenue growth to these economic indicators.
  • Save the chart and a summary to my desktop folder.

2. Give Claude context

When you start a task from the Claude Desktop app, Claude reads your local files through the app while it's open and connects to websites through Claude in Chrome. For this workflow, it extracts data from your PowerPoint decks and pulls live economic data from sites like FRED, then combines them into a single deliverable.
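To see what pulling figures out of a deck can involve, here is a minimal sketch, not a description of how Claude does it. A .pptx file is a ZIP archive of XML slides, so the standard library can read the text. The sketch assumes each figure sits in one text paragraph shaped like "Q1 2025 revenue: $12.4M". The function names and the pattern are hypothetical.

```python
import io
import re
import xml.etree.ElementTree as ET
import zipfile

A_NS = "{http://schemas.openxmlformats.org/drawingml/2006/main}"
SLIDE_RE = re.compile(r"ppt/slides/slide(\d+)\.xml")
# Assumption: the quarter comes first, then a dollar amount in millions.
REVENUE_RE = re.compile(r"(Q[1-4] \d{4}).*?\$(\d+(?:\.\d+)?)M")


def slide_paragraphs(pptx_file):
    """Yield the text of each paragraph, in slide file number order."""
    with zipfile.ZipFile(pptx_file) as deck:
        matches = [SLIDE_RE.fullmatch(name) for name in deck.namelist()]
        for m in sorted(filter(None, matches), key=lambda m: int(m.group(1))):
            root = ET.fromstring(deck.read(m.group(0)))
            for para in root.iter(A_NS + "p"):
                # One sentence is often split across several text runs.
                yield "".join(t.text or "" for t in para.iter(A_NS + "t"))


def extract_revenue(pptx_file):
    """Return {quarter: revenue in $M}, keeping the first match per quarter."""
    found = {}
    for text in slide_paragraphs(pptx_file):
        match = REVENUE_RE.search(text)
        if match and "revenue" in text.lower():
            found.setdefault(match.group(1), float(match.group(2)))
    return found


# Hypothetical one-slide stand-in for a real deck, built in memory.
demo = io.BytesIO()
with zipfile.ZipFile(demo, "w") as z:
    z.writestr(
        "ppt/slides/slide1.xml",
        '<sld xmlns:a="http://schemas.openxmlformats.org/drawingml/2006/main">'
        "<a:p><a:r><a:t>Q1 2025 revenue: </a:t></a:r>"
        "<a:r><a:t>$12.4M</a:t></a:r></a:p></sld>",
    )

print(extract_revenue(demo))  # {'Q1 2025': 12.4}
```

A fixed pattern like this misses figures stored in embedded charts or images, and decks rarely phrase revenue the same way every quarter.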

What to expect: After your initial prompt, Claude may ask you questions, like what to focus on or how to structure the output, then list its steps and mark each one done as it works. Your answers help it produce a more finished result. To review the approach first, ask Claude in your prompt to share its plan and wait for your OK.

Required context

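To get started, open the Claude Desktop app, connect Claude in Chrome, and point Claude at the folder that holds your board decks.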

3. What Claude creates

Claude extracts the revenue figures from each deck. Using the Claude in Chrome connector, it opens FRED in a new browser tab and pulls the economic indicators directly from the site. It then combines both sources into a comparison chart with supporting analysis.
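"GDP growth" can mean a year-over-year change or an annualized quarter-over-quarter change, and the two can differ for the same quarter. This sketch computes both from a quarterly level series. The column names and values are made-up placeholders, not FRED data, and the function names are hypothetical.

```python
import csv
import io

# Placeholder levels and column names (assumptions, not a real FRED export).
SAMPLE_CSV = """date,value
2024-01-01,100.0
2024-04-01,100.5
2024-07-01,101.0
2024-10-01,101.2
2025-01-01,102.0
"""


def load_levels(text):
    """Parse the CSV into (date, level) pairs, oldest first."""
    return [(r["date"], float(r["value"])) for r in csv.DictReader(io.StringIO(text))]


def yoy(levels):
    """Percent change versus the same quarter one year (4 rows) earlier."""
    return {
        levels[i][0]: (levels[i][1] / levels[i - 4][1] - 1) * 100
        for i in range(4, len(levels))
    }


def annualized_qoq(levels):
    """One quarter's change, compounded over four quarters."""
    return {
        levels[i][0]: ((levels[i][1] / levels[i - 1][1]) ** 4 - 1) * 100
        for i in range(1, len(levels))
    }


levels = load_levels(SAMPLE_CSV)
print(round(yoy(levels)["2025-01-01"], 1))             # 2.0
print(round(annualized_qoq(levels)["2025-01-01"], 1))  # 3.2
```

Because revenue growth in this workflow is reported year over year, asking for year-over-year indicators keeps the comparison like for like.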

I've extracted the revenue data from your four board decks and pulled economic indicators from FRED. Here's the comparison:

Your Revenue (from board decks)

  • Q1 2025: $12.4M (+18% YoY)
  • Q2 2025: $14.2M (+22% YoY)
  • Q3 2025: $15.8M (+19% YoY)
  • Q4 2025: $17.1M (+16% YoY)

Full year: $59.5M, representing 19% average quarterly growth.

Economic Context (from FRED)

  • GDP Growth: 2.1% → 2.4% → 2.2% → 1.9% (averaging 2.2%)
  • Inflation (CPI): 3.2% → 3.0% → 2.8% → 2.6% (declining trend)

The Story

Your 19% average growth significantly outpaced the 2.2% GDP growth rate. You're growing roughly 9x faster than the broader economy.

Files Created

  • Revenue-vs-Economy-Chart.png: comparison chart ready for your deck
  • Economic-Context-Summary.md: talking points for the board discussion
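The headline numbers in that sample response can be reproduced in a few lines. This sketch uses only the figures shown there. The inflation adjustment at the end is an added step that rests on an assumption: revenue growth is nominal while the GDP figures are real (inflation-adjusted), which the sample doesn't state.

```python
from statistics import mean

# Q1-Q4 2025 figures from the sample response.
revenue_m = [12.4, 14.2, 15.8, 17.1]
revenue_yoy = [18, 22, 19, 16]
gdp_growth = [2.1, 2.4, 2.2, 1.9]
cpi = [3.2, 3.0, 2.8, 2.6]

total = sum(revenue_m)
avg_growth = mean(revenue_yoy)
avg_gdp = mean(gdp_growth)
multiple = avg_growth / avg_gdp

# Assumption: GDP growth is real, so deflate revenue growth by CPI to match.
real_growth = mean(
    ((1 + g / 100) / (1 + p / 100) - 1) * 100 for g, p in zip(revenue_yoy, cpi)
)
real_multiple = real_growth / avg_gdp

print(f"Full year: ${total:.1f}M")                    # Full year: $59.5M
print(f"{avg_growth:.2f}% vs {avg_gdp:.2f}%")         # 18.75% vs 2.15%
print(f"Nominal multiple: {multiple:.1f}x")           # Nominal multiple: 8.7x
print(f"CPI-adjusted multiple: {real_multiple:.1f}x")  # CPI-adjusted multiple: 7.2x
```

The 8.7x result is what rounds to roughly 9. Under the assumption above, the multiple drops to about 7x, so confirm which GDP series was used before quoting it.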

4. Follow-up prompts

Continue the conversation with Claude to refine, expand, or explore further.

Compare against multiple economic indicators

Add more context in one pass. Claude pulls additional indicators from FRED and updates the chart with all of them.

"Add unemployment rate and consumer confidence to the comparison. Update the chart to show all four indicators against our revenue growth."
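The unemployment rate is published monthly, while your revenue is quarterly, so the series need a common frequency before they share a chart. One simple option, sketched here, is to average the three months in each quarter. The values are placeholders, not FRED data, and the function names are hypothetical.

```python
from collections import defaultdict
from datetime import date
from statistics import mean


def quarter_label(iso_date):
    """Map '2025-02-01' to 'Q1 2025' (assumes calendar quarters)."""
    d = date.fromisoformat(iso_date)
    return f"Q{(d.month - 1) // 3 + 1} {d.year}"


def to_quarterly(monthly):
    """Average monthly values per quarter, dropping incomplete quarters."""
    buckets = defaultdict(list)
    for iso_date, value in monthly:
        buckets[quarter_label(iso_date)].append(value)
    return {q: round(mean(v), 2) for q, v in buckets.items() if len(v) == 3}


# Placeholder monthly readings; April alone is not a full second quarter.
sample = [
    ("2025-01-01", 4.0),
    ("2025-02-01", 4.1),
    ("2025-03-01", 4.2),
    ("2025-04-01", 4.3),
]
print(to_quarterly(sample))  # {'Q1 2025': 4.1}
```

If your fiscal quarters don't match calendar quarters, say so in the prompt so the months are grouped correctly.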

Extend to prior years

Show the longer trend. If you have older board decks, Claude reads those too and builds a multi-year comparison.

"I also have 2024 and 2023 board decks in the archive folder. Pull those and extend the chart to show a 3-year trend of our growth vs the economy."
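Older decks also give you a consistency check: each 2025 figure and its YoY rate imply a 2024 figure. This sketch backs those values out of the sample 2025 numbers. The results are approximate because the inputs are rounded, and they assume revenue is defined the same way in both years. The variable names are illustrative.

```python
# (revenue in $M, YoY growth in %) from the sample response.
fy2025 = {
    "Q1": (12.4, 18),
    "Q2": (14.2, 22),
    "Q3": (15.8, 19),
    "Q4": (17.1, 16),
}

# prior = current / (1 + growth); assumes a consistent revenue definition.
implied_2024 = {q: rev / (1 + g / 100) for q, (rev, g) in fy2025.items()}

total_2025 = sum(rev for rev, _ in fy2025.values())
full_year_growth = (total_2025 / sum(implied_2024.values()) - 1) * 100

print({q: round(v, 1) for q, v in implied_2024.items()})
# {'Q1': 10.5, 'Q2': 11.6, 'Q3': 13.3, 'Q4': 14.7}
print(f"{full_year_growth:.1f}%")  # 18.6%
```

If the 2024 decks show noticeably different numbers, look for a restatement or an extraction error before extending the chart.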

Create a board-ready slide

Go straight to the deliverable. Claude creates a formatted PowerPoint slide with the chart and key takeaways.

"Create a single PowerPoint slide with the chart, the key numbers, and three bullet points I can use as talking points. Save it to my board-prep folder."

5. Tricks, tips, and troubleshooting

Claude in Chrome reads visual data

When you point Claude at a chart in your browser, it extracts the underlying numbers, not just the labeled values. This works on dashboards, reports, and data tools that don't offer easy exports.

Local files plus web data in one workflow

The value is in the combination: Claude reads your scattered internal documents and pulls live web data in the same conversation, then merges them into a single output.
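Conceptually, the merge is a join on the quarter. This minimal sketch joins two quarters of the sample figures into a Markdown table and refuses to continue if the sources cover different periods. The data layout, table columns, and function name are assumptions for illustration.

```python
# Hypothetical layout: one dict per source, keyed by quarter.
decks = {"Q1 2025": (12.4, 18), "Q2 2025": (14.2, 22)}   # ($M, YoY %)
fred = {"Q1 2025": (2.1, 3.2), "Q2 2025": (2.4, 3.0)}    # (GDP %, CPI %)


def summary_table(internal, external):
    """Join both sources by quarter and render a Markdown table."""
    if internal.keys() != external.keys():
        unmatched = sorted(internal.keys() ^ external.keys())
        raise ValueError(f"quarters do not line up: {unmatched}")
    rows = ["| Quarter | Revenue | YoY | GDP | CPI |", "|---|---|---|---|---|"]
    for quarter, (revenue, growth) in internal.items():
        gdp, cpi = external[quarter]
        rows.append(f"| {quarter} | ${revenue}M | {growth}% | {gdp}% | {cpi}% |")
    return "\n".join(rows)


table = summary_table(decks, fred)
print(table.splitlines()[2])  # | Q1 2025 | $12.4M | 18% | 2.1% | 3.2% |
```

Raising an error on a mismatch is deliberate: silently dropping a quarter would change the averages without anyone noticing.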

Everything saves to your folder

Charts, summaries, and slide decks land directly in your working folder. No downloading from chat, no extra steps.

Check the numbers before they reach the board

Before the chart goes into your deck, open one of the original board decks and confirm the extracted revenue figures match what's on the slide, and check that the FRED values line up with the quarters you asked for. A quick spot check now beats a correction in the meeting.
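Both checks can be scripted once you've typed in the values you read off the slides. In this sketch, the wrong Q3 figure and the shifted date range are planted on purpose to show what gets flagged. The tolerance and function names are assumptions.

```python
from datetime import date


def revenue_mismatches(extracted, from_slides, tol=0.05):
    """Quarters missing on either side or differing by more than tol ($M)."""
    return [
        q
        for q in sorted(extracted.keys() | from_slides.keys())
        if q not in extracted
        or q not in from_slides
        or abs(extracted[q] - from_slides[q]) > tol
    ]


def missing_quarters(observation_dates, wanted):
    """Requested quarters with no observation (assumes calendar quarters)."""
    seen = set()
    for iso_date in observation_dates:
        d = date.fromisoformat(iso_date)
        seen.add(f"Q{(d.month - 1) // 3 + 1} {d.year}")
    return [q for q in wanted if q not in seen]


from_slides = {"Q1 2025": 12.4, "Q2 2025": 14.2, "Q3 2025": 15.8, "Q4 2025": 17.1}
extracted = {**from_slides, "Q3 2025": 15.3}  # planted error
dates = ["2024-10-01", "2025-01-01", "2025-04-01", "2025-07-01"]  # off by one quarter

print(revenue_mismatches(extracted, from_slides))  # ['Q3 2025']
print(missing_quarters(dates, list(from_slides)))  # ['Q4 2025']
```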

6. Ready to try for yourself?

Use Claude to connect internal data with external context and deliver the full picture.