Build customer personas

Create personas with demographics, goals, and pain points synthesized from your research data.

15 min · Marketing · Claude

1. Describe the task

Building customer personas usually means manually reviewing interviews, surveys, and support tickets to find patterns. Claude analyzes all your research data together, spotting behavioral trends across hundreds of data points that are easy to miss when you review files one by one. It then builds personas based on how customers actually use your product.

Tell Claude what you're trying to understand about your customers, then ask for data-driven personas with journey maps showing where people struggle.

I've uploaded customer feedback from different sources—could be sales call notes, support conversations, survey responses, whatever we've collected. Figure out what types of customers we have based on their actual behavior and problems.

Create an interactive artifact where I can explore each persona and see their journey. Show their goals, what frustrates them, and include actual quotes from customers. Make the artifact professionally and elegantly designed, as it will be shared with others. Focus on creating analytical and helpful content. Take time to analyze thoroughly, outline carefully, and validate your work.

2. Give Claude context

To create personas grounded in evidence rather than assumptions, give Claude data that reflects real customer behavior: how customers describe their problems, which support questions they ask most often, when they seek help, which features they mention (and which they never do), and how they talk about competitors' solutions.

Combine uploaded research files with connected CRM and customer experience tools so Claude can look for patterns that hold across sources, not just within one.

Required context

Upload your customer research files, then enable access to your CRM (such as HubSpot) and your customer service data (such as Intercom).

  • Customer interview transcripts (PDF)
  • Survey responses (file)
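
If some of your feedback arrives as raw exports, it can help to put it into one consistent shape before uploading, so each comment stays tied to a customer and a source. Here is a minimal sketch of that optional step. The source labels, field names (company_id, note, user_id, body, respondent, answer), helper functions, and sample rows are all hypothetical and are not the export format of HubSpot, Intercom, or any other tool.

```python
import json

# Assumption: hypothetical (customer ID field, text field) pairs per source.
# Replace these with the column names in your own exports.
FIELD_MAP = {
    "crm": ("company_id", "note"),
    "support": ("user_id", "body"),
    "survey": ("respondent", "answer"),
}


def normalize_rows(source, rows):
    """Map one export's rows to {customer_id, source, text} records."""
    id_key, text_key = FIELD_MAP[source]
    records = []
    for row in rows:
        # Collapse runs of whitespace; treat a missing field as empty text.
        text = " ".join((row.get(text_key) or "").split())
        if text:  # Skip rows with no feedback in them.
            records.append(
                {"customer_id": str(row[id_key]), "source": source, "text": text}
            )
    return records


def to_jsonl(records):
    """Serialize records as JSON Lines: one JSON object per line."""
    return "\n".join(json.dumps(record) for record in records)


# Placeholder rows for illustration only, not real customer data.
exports = {
    "crm": [{"company_id": 1, "note": "Asked about  team seats"}],
    "support": [{"user_id": 2, "body": "Export keeps failing"}],
    "survey": [{"respondent": 3, "answer": ""}],
}

combined = [
    record
    for source, rows in exports.items()
    for record in normalize_rows(source, rows)
]
print(to_jsonl(combined))
```

Keeping the source on every record makes it easier to tell whether a pattern shows up everywhere or only in, say, sales notes. The sketch assumes customer IDs already match across tools; if they don't, reconcile them first.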

3. What Claude creates

Claude analyzes your Intercom conversations, HubSpot deal notes, interview transcripts, and survey responses to find behavioral segments that explain why feature adoption varies across customers. It then creates an interactive artifact where you can explore each persona, click through their journey stages, and see the data behind each behavioral pattern.

I've analyzed your customer feedback and built an interactive persona explorer. Here's what I found:

The artifact shows 3 distinct customer types based on behavioral patterns in your data. Click between personas to see:

  • Who they are and what they're trying to accomplish
  • Their journey from first contact through daily use
  • Specific pain points at each stage with actual customer quotes
  • Where they get stuck and why

Each journey stage is clickable so you can navigate through the timeline and see the quotes that define each moment. The patterns are based on recurring themes across your feedback—not assumptions about who we think customers are, but what the data actually shows about how different groups use your product and where they struggle.
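
Because the personas lean on customer quotes, you may want to spot-check that each quote really appears in your research before sharing the artifact. A minimal sketch follows, assuming the personas and source text are available as plain Python data. The persona layout (name, journey, stage, quotes), the helper names, and the sample text are hypothetical and do not describe how the artifact stores its data.

```python
# Map curly quotes to straight ones so typography doesn't cause false misses.
QUOTE_MAP = str.maketrans(
    {"\u2018": "'", "\u2019": "'", "\u201c": '"', "\u201d": '"'}
)


def normalize(text):
    """Lowercase, straighten quotes, and collapse whitespace."""
    return " ".join(text.translate(QUOTE_MAP).lower().split())


def unsupported_quotes(personas, sources):
    """Return (persona, stage, quote) for quotes not found in any source."""
    haystacks = [normalize(source) for source in sources]
    missing = []
    for persona in personas:
        for stage in persona["journey"]:
            for quote in stage["quotes"]:
                needle = normalize(quote)
                if not any(needle in haystack for haystack in haystacks):
                    missing.append((persona["name"], stage["stage"], quote))
    return missing


# Assumption: hypothetical persona layout and placeholder text.
sources = ["Honestly, I couldn\u2019t find the  export button for a week."]
personas = [
    {
        "name": "Persona A",
        "journey": [
            {"stage": "Onboarding", "quotes": ["Setup was painless"]},
            {"stage": "Daily use", "quotes": ["I couldn't find the export button"]},
        ],
    }
]

flagged = unsupported_quotes(personas, sources)
print(flagged)  # [('Persona A', 'Onboarding', 'Setup was painless')]
```

Substring matching is deliberately strict: a lightly trimmed or paraphrased quote gets flagged too, so treat the results as a list to review by hand rather than a list of errors.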

4. Follow-up prompts

Continue the conversation with Claude to refine, expand, or explore further.

Create a written report for distribution

Convert the interactive visualization into a document you can distribute. Claude writes a narrative report that leadership can read on their own time, with findings and implications spelled out so no one has to explore the artifact to find them.

Create a written report from your analysis that I can share with our executive team. Include the behavioral segments you found, what each segment needs, journey friction points, and specific recommendations for our product roadmap.

Identify the biggest revenue opportunity

Turn persona insights into concrete product decisions by identifying which segment to focus on and which specific changes would improve their experience and help them get more value from the product.

Which segment represents the biggest revenue opportunity if we optimized the product experience for them? Walk through what we'd need to change.
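
One simple way to sanity-check the answer is to estimate each segment's opportunity as accounts × average annual revenue × expected uplift. That formula is an assumption for illustration, not the method Claude uses, and the segment names, field names, and figures in this sketch are hypothetical placeholders.

```python
from typing import NamedTuple


class Segment(NamedTuple):
    # Assumption: hypothetical fields; pull real values from your CRM.
    name: str
    accounts: int
    avg_annual_revenue: float
    expected_uplift: float  # Fractional revenue gain, e.g. 0.10 for 10%.


def opportunity(segment):
    """Estimated extra annual revenue, rounded to whole currency units."""
    return round(
        segment.accounts * segment.avg_annual_revenue * segment.expected_uplift
    )


def rank_by_opportunity(segments):
    """Return (name, estimate) pairs, largest estimate first."""
    ordered = sorted(segments, key=opportunity, reverse=True)
    return [(segment.name, opportunity(segment)) for segment in ordered]


# Placeholder numbers for illustration only.
segments = [
    Segment("Segment A", 200, 1200, 0.10),
    Segment("Segment B", 40, 15000, 0.05),
    Segment("Segment C", 500, 300, 0.15),
]

ranking = rank_by_opportunity(segments)
print(ranking)  # [('Segment B', 30000), ('Segment A', 24000), ('Segment C', 22500)]
```

In this toy case the smallest segment ranks first, which is why the largest segment and the biggest opportunity are worth asking about separately. The uplift is a judgment call, so try a few values and see whether the ranking holds.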

Find quick wins from support tickets

Make the research immediately actionable by identifying quick wins that would reduce support volume and improve the experience for your largest customer group.

For the largest segment, pull the most common support ticket themes and show me which product changes would eliminate the top three issues.
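
The counting part of this request can be sketched in a few lines, assuming each customer already has a segment and each ticket already has a theme. The function name, segment labels, themes, and tickets here are hypothetical; deciding which product changes would fix each theme still takes analysis.

```python
from collections import Counter


def top_themes_for_largest_segment(customer_segment, tickets, n=3):
    """Return the segment with the most customers and its n most common themes."""
    # "Largest" is measured by customer count, not ticket count.
    largest, _ = Counter(customer_segment.values()).most_common(1)[0]
    themes = Counter(
        theme
        for customer, theme in tickets
        if customer_segment.get(customer) == largest
    )
    return largest, themes.most_common(n)


# Assumption: placeholder segments and (customer, theme) tickets.
customer_segment = {"c1": "A", "c2": "A", "c3": "A", "c4": "B"}
tickets = [
    ("c1", "setup"), ("c2", "setup"), ("c3", "setup"),
    ("c1", "export"), ("c3", "export"),
    ("c2", "billing"),
    ("c4", "api"), ("c4", "api"),
]

segment, top = top_themes_for_largest_segment(customer_segment, tickets)
print(segment, top)  # A [('setup', 3), ('export', 2), ('billing', 1)]
```

This counts tickets, so one very vocal customer can push a theme up the list. Counting distinct customers per theme is a reasonable alternative if that is a concern.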

5. Tricks, tips, and troubleshooting

Check the actual files before requesting changes

Claude's in-chat preview shows a simplified version of what it created. The actual file (Word document, spreadsheet, or artifact) contains formatting, features, and design elements that may not appear in the preview. Open it to see the complete work before asking Claude to revise anything.

Connect your tools to avoid stale data

Uploading files gives Claude a snapshot of your data at one moment. If you store customer interviews in Google Drive, support tickets in Zendesk, or feedback in Intercom, add those connectors so Claude can pull data directly. That way, your personas reflect current information and you don't have to export and upload files each time.

Use Projects for ongoing work

A Project keeps context (uploaded files, previous work, and ongoing decisions) available across all of its conversations through Project Knowledge and Memory. This helps with work that develops over time: upload your initial customer research to a Project, and when you add new interviews weeks later, Claude still has access to the original data. Your personas build on previous context rather than starting fresh in each conversation, because a Project works like a persistent workspace instead of an isolated chat.

6. Ready to try for yourself?

Connect your customer data sources and see which behavioral patterns Claude finds across interactions, so you can segment customers by how they actually behave rather than by assumptions.