Build financial models

Create investment analyses with complete financial models, scenario planning, and risk evaluation.

20 min · Finance · Claude

1. Describe the task

Investment analysis means pulling data from research platforms, building financial models, and formatting them to firm standards. That work can occupy analysts for days. Claude connects to your data sources and generates working models from your deal parameters. Instead of building from scratch, you review the assumptions and edit directly in Excel with formulas intact.

Tell Claude about your investment opportunity and what your partners need to see. Be specific about the deal parameters, key questions, and timeline.

I'm evaluating MediTech Solutions (healthcare SaaS) and need a complete investment analysis.

Deal structure: $75M growth equity stake at 3.6x ARR entry, exit at 7.0x in year 5. Current metrics are $50M ARR growing 35% with 18% EBITDA margin.

Get the company financials from Daloopa - search for MediTech Solutions and pull their historical revenue, EBITDA margins, customer metrics, and growth rates.

Pull healthcare SaaS comparables from S&P Global - find public companies in the sector and get their current trading multiples, growth rates, and margin profiles. I need this to validate our 7.0x exit assumption.

Search the web for healthcare SaaS customer concentration benchmarks - the company mentioned their top 3 customers represent about 40% of revenue and I need to know if that's typical or concerning for this sector. Also look up recent healthcare SaaS growth trends to stress-test the 35% growth assumption.

Retrieve our IC template from Box - search the "IC Templates" folder and use the private equity model format as the structure.

Key questions to address: How do returns look if growth slows to 25% or 20%? What does the customer concentration risk mean for our downside scenario? How does our 7.0x exit assumption compare to where public healthcare SaaS companies are trading today?

Create an Excel model with scenarios (base, upside, downside), sensitivity analysis on growth and exit multiple, risk assessment focusing on customer concentration, and a comps table showing where public companies trade. Use sophisticated private equity formatting with premium visual quality, an intentional color scheme, working formulas, frozen panes, and conditional formatting.
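Before reviewing the workbook, it can help to know roughly what the deal terms in this prompt imply. The sketch below runs the 35%, 25%, and 20% growth cases under simplifying assumptions the prompt does not state: the 3.6x entry multiple is post-money, there is no net debt or dilution, growth is constant for five years, and the only cash flows are the investment and the exit. The helper name simple_returns is hypothetical.

```python
ENTRY_ARR = 50.0       # $M, from the prompt
ENTRY_MULTIPLE = 3.6   # x ARR, from the prompt
INVESTMENT = 75.0      # $M, from the prompt
EXIT_MULTIPLE = 7.0    # x ARR, from the prompt
YEARS = 5


def simple_returns(growth, exit_multiple=EXIT_MULTIPLE):
    """Hypothetical helper: return (exit ARR in $M, MOIC, IRR)."""
    # Assumption: post-money entry value, no net debt, no later dilution.
    stake = INVESTMENT / (ENTRY_ARR * ENTRY_MULTIPLE)
    # Assumption: the same growth rate holds in every year.
    exit_arr = ENTRY_ARR * (1 + growth) ** YEARS
    proceeds = stake * exit_arr * exit_multiple
    moic = proceeds / INVESTMENT
    # With one outflow and one inflow, IRR is the annualized MOIC.
    irr = moic ** (1 / YEARS) - 1
    return exit_arr, moic, irr


for growth in (0.35, 0.25, 0.20):
    arr, moic, irr = simple_returns(growth)
    print(f"{growth:.0%} growth: ${arr:.0f}M exit ARR, {moic:.1f}x, {irr:.0%} IRR")
```

Looping over exit_multiple as well turns this into a growth-by-multiple sensitivity grid. A full model that slows growth over time or allows for dilution would show lower returns than this shortcut.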

2. Give Claude context

Connect your data platforms so Claude can research and analyze current data directly, without you gathering it by hand from multiple sources.

Required context

Use connectors to give Claude access to financial data providers. Browse through the connector library in your settings to find tools from trusted financial partners.

Enable connections to S&P Global, Daloopa, and Box so Claude can access your financial research stack.

Optional context

Make sure Web Search is enabled so Claude can incorporate current market context and historical scenario precedents.

3. What Claude creates

Claude pulls financials from Daloopa, analyzes healthcare SaaS comparables from S&P Capital IQ, builds three-scenario projections with sensitivity analysis, and formats the multi-sheet model to match your IC template standards.

I've created your investment analysis model.

Data sources used:

  • Pulled MediTech's financial history from Daloopa (verified the $50M ARR, 35% growth rate, 18% EBITDA margin)
  • Retrieved 7 healthcare SaaS comparables from S&P Global (Veeva, Doximity, Health Catalyst, Phreesia, Certify, NextGen, HealthStream)
  • Searched web for healthcare SaaS customer concentration norms - found 40-45% concentration in top 3 customers is common for companies at this scale, though concentration typically decreases as ARR crosses $100M
  • Used the "Growth Equity Model Template v3" from your IC Templates folder in Drive

Model structure:

  • Executive Summary - Deal parameters, three-scenario returns (Bear: 2.2x/17% IRR, Base: 3.0x/25% IRR, Bull: 4.1x/33% IRR), investment thesis, and risk overview
  • Financial Model - 5-year projections with blue-text assumption cells, automatic calculations through P&L and cash flows, exit valuation at 7.0x ($225M EV, $146M cash return on $75M invested)
  • Scenario Analysis - Three scenarios varying growth (25-45% range), margin expansion (18-24% EBITDA), and exit multiples (5.5-8.5x), plus IRR sensitivity table across 25 combinations
  • Risk Assessment - Seven risks mapped: customer concentration (42% in top 3), CMS reimbursement changes, Epic/Cerner competition, platform scalability, key person risk, data security compliance, and market saturation. Each includes likelihood, impact, and mitigation approach
  • Comps & Valuation - Public healthcare SaaS companies trading at 4.5x median ARR multiple vs. MediTech's 3.6x entry. MediTech shows 35% growth vs. peer median of 18% and Rule of 40 score of 53 vs. peer median of 28
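Headline figures like these can be spot-checked by hand. This minimal sketch assumes a five-year hold with no interim distributions, so IRR follows directly from the return multiple, and it assumes the Rule of 40 score adds growth to EBITDA margin. The function names are hypothetical.

```python
YEARS = 5  # holding period from the deal terms


def implied_irr(moic, years=YEARS):
    """Hypothetical helper. Assumption: a single inflow at exit."""
    return moic ** (1 / years) - 1


def rule_of_40(growth_pct, margin_pct):
    """Hypothetical helper. Assumption: the margin is EBITDA margin."""
    return growth_pct + margin_pct


for name, moic in (("Bear", 2.2), ("Base", 3.0), ("Bull", 4.1)):
    print(f"{name}: {moic:.1f}x implies {implied_irr(moic):.0%} IRR")
# Bear: 2.2x implies 17% IRR
# Base: 3.0x implies 25% IRR
# Bull: 4.1x implies 33% IRR

print(rule_of_40(35, 18))  # 53
```

Under these assumptions, the scenario IRRs and the Rule of 40 score reconcile. The exit line is worth tracing in the workbook: 7.0x on today's $50M ARR is already $350M, while $225M equals 3.0x on $75M and $146M is roughly $75M scaled by 7.0/3.6.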

Customer concentration finding: The 42% concentration matches sector norms at this revenue scale. Web research shows similar-sized healthcare SaaS companies typically see this decrease to 25-30% as they cross $100M ARR through customer base expansion.
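To see what that decline would require, the sketch below splits ARR into the top three customers and everyone else. It assumes the 42% share applies to ARR, that the same three customers remain the largest, and, for the loss case, that they are equal in size. None of this is confirmed by the model, and required_growth is a hypothetical helper.

```python
ARR_NOW = 50.0     # $M
ARR_LATER = 100.0  # $M
SHARE_NOW = 0.42   # Assumption: top-3 share of ARR, not only of revenue


def required_growth(target_share):
    """Hypothetical helper: cumulative growth of (top 3, all other customers)."""
    top3_now = ARR_NOW * SHARE_NOW
    rest_now = ARR_NOW - top3_now
    # Assumption: today's top 3 are still the top 3 at the later ARR level.
    top3_later = ARR_LATER * target_share
    rest_later = ARR_LATER - top3_later
    return top3_later / top3_now - 1, rest_later / rest_now - 1


for target in (0.25, 0.30):
    top3, rest = required_growth(target)
    print(f"{target:.0%} share: top 3 grow {top3:.0%}, others grow {rest:.0%}")

# Assumption: equal split, so losing one account removes a third of the share.
arr_at_risk = ARR_NOW * SHARE_NOW / 3
print(f"ARR lost if one top customer churns today: ${arr_at_risk:.0f}M")
```

On these assumptions, the rest of the customer base has to grow from $29M to $70-75M, and losing one top account today would remove about $7M (14%) of ARR.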

Exit multiple assumption: The 7.0x exit sits above current public comps (4.5x median) but below where faster-growing peers traded 18 months ago (8-10x range). Assumes market multiples recover partially and MediTech's growth premium commands a valuation spread.
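One way to gauge how much rests on that recovery is to ask how fast ARR must compound to reach the 3.0x base return at each exit multiple. The sketch assumes no dilution or net debt, so the return multiple is ARR growth times multiple expansion. The name breakeven_cagr is hypothetical.

```python
ENTRY_MULTIPLE = 3.6
YEARS = 5


def breakeven_cagr(target_moic, exit_multiple):
    """Hypothetical helper: annual ARR growth needed to hit target_moic."""
    # Assumption: MOIC = (exit ARR / entry ARR) * (exit multiple / entry multiple)
    expansion = exit_multiple / ENTRY_MULTIPLE
    arr_factor = target_moic / expansion
    return arr_factor ** (1 / YEARS) - 1


# 4.5x is the current peer median; 5.5x to 8.5x is the scenario range.
for multiple in (4.5, 5.5, 7.0, 8.5):
    print(f"{multiple:.1f}x exit needs {breakeven_cagr(3.0, multiple):.1%} ARR CAGR")
```

In this simplified view, a 3.0x return needs about 9% annual ARR growth at a 7.0x exit and about 19% if the exit lands at today's 4.5x median.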

All formulas are functional. Color coding follows PE standards (blue inputs, black calculations, green cross-sheet references).
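That color convention reduces to a simple rule, which can help when auditing cells you edit later. The sketch below assumes formulas are strings starting with "=", that a "!" outside a quoted string marks a cross-sheet reference, and that text labels fall outside the convention. The function expected_color and the sample cells are hypothetical.

```python
import re


def expected_color(value):
    """Hypothetical helper: font color a cell should have, or None for labels."""
    if isinstance(value, str) and value.startswith("="):
        # Drop string literals so text such as "Check!" is not read as a sheet reference.
        formula = re.sub(r'"[^"]*"', "", value)
        # Assumption: named ranges that point to other sheets are not detected.
        return "green" if "!" in formula else "black"
    if isinstance(value, (int, float)):
        return "blue"  # hard-coded input
    return None  # labels and empty cells


# Hypothetical cell contents.
for cell in (0.35, "=B4*(1+B5)", "='Financial Model'!G12", "ARR growth"):
    print(repr(cell), expected_color(cell))
```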

4. Follow-up prompts

Continue the conversation with Claude to refine, expand, or explore further.

Create the IC memo

Turn your financial model into a written investment recommendation. Claude converts the numbers and analysis into a narrative memo that explains the returns, risks, and why this deal makes sense.

Take the key insights from this model and create an investment memo. Use our standard IC template from Drive. Structure it with these sections: Deal Overview, Investment Thesis, Returns Summary, Key Risks, Recommendation.

Validate the growth assumptions

Check whether your projections match reality. Claude researches how similar companies grew at this stage and tells you whether your forecast is reasonable or too optimistic.

These growth numbers feel optimistic. Pull actual growth trajectories from similar healthcare SaaS companies—either from our portfolio or public comps. Show me year-over-year growth rates for companies that started at $50M ARR. Does our path match reality or are we being too aggressive?
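The comparison this prompt asks for might look like the following sketch, which aligns each peer on the year it reached about $50M ARR and compares the yearly median growth with a flat 35% plan. The peer names and ARR figures are invented placeholders, not real company data, and the flat plan and helper names are assumptions for illustration.

```python
from statistics import median

PLAN_GROWTH = 0.35  # Assumption: the same plan rate in every year

# Hypothetical placeholder ARR paths in $M; replace with sourced figures.
peers = {
    "peer_a": [50, 68, 88, 108],
    "peer_b": [52, 65, 78, 90],
    "peer_c": [49, 64, 80, 96],
}


def yoy(series):
    """Hypothetical helper: year-over-year growth rates for an ARR series."""
    return [later / earlier - 1 for earlier, later in zip(series, series[1:])]


def median_by_year(paths):
    """Hypothetical helper: median peer growth for each year after the start."""
    return [median(rates) for rates in zip(*(yoy(path) for path in paths))]


for year, rate in enumerate(median_by_year(peers.values()), start=1):
    gap = (PLAN_GROWTH - rate) * 100
    print(f"Year {year}: peer median {rate:.0%}, plan gap {gap:+.1f} pts")
```

Using the median keeps a single breakout peer from making the plan look more typical than it is.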

Research recent exit multiples

Use Research to find current transaction data across multiple sources. Research takes a few minutes but delivers a thorough report with verified citations. With financial data connectors enabled, Claude can cross-reference your internal knowledge with external market data.

Find healthcare SaaS exit transactions in the last 18 months for companies in the $50-100M ARR range. What multiples did they actually achieve? How does our 7.0x exit assumption compare to recent deals, not just public trading multiples?

5. Tricks, tips, and troubleshooting

Keep comps fresh with connected data

Once you connect S&P Capital IQ or Daloopa, you can refresh comparable company multiples without updating them by hand. Say: "Pull latest healthcare SaaS comps and update the valuation sheet." Your benchmarking stays current as public market multiples shift.

Work directly in your spreadsheet with Claude

Once Claude creates your financial model, download and open the file in Excel. With Claude for Excel, you can get instant explanations of any formula, test scenarios without breaking dependencies, or trace errors to their source. Claude provides cell-level citations for every calculation. Claude for Excel is available on all paid plans.

Unlock further capabilities

Beyond financial data connections, Claude for Financial Services adds specialized Skills for institutional-grade analysis and frameworks, such as those for financial analysis or valuation. It also includes expert implementation support through tailored onboarding, training, and best practices.

6. Ready to try for yourself?

Connect Claude to your data platforms, point it to the deal you're evaluating, and get a working spreadsheet for your financial analysis.