Build interactive diagram tools

From body systems to molecular structures, turn a detailed prompt into a working reference app with the depth and design you specify.

15 min · Personal · Claude

1. Describe the task

Claude can build interactive tools that let you engage with material directly, whether that's anatomy, chemistry diagrams, or historical timelines. The precision of your prompt shapes the sophistication of the result.

Describe the experience you want: what you're learning, how you want to interact with it, where the data comes from, and your aesthetic standards. Think of your prompt as a design brief.

Your first prompt doesn't need to be as specific as the example below. Begin with the experience you want, then fold in technical constraints, like its notes on SVG fills and UBERON IDs, as you discover what trips up the build.

Build an interactive anatomy explorer using @ebi-gene-expression-group/anatomogram from npm. Use homo_sapiens.male.svg and homo_sapiens.brain.svg. Don't generate diagrams yourself—these SVGs contain accurate illustrations with UBERON ontology IDs already embedded. Embed the SVGs directly into the HTML—no fetch requests needed.

Critical: The SVGs style all elements with fill:none;stroke:none by default, making them invisible. After loading, apply default fills and strokes before any other styling. Also set cleanupIds: false when optimizing (the UBERON IDs are how you target elements) and remove the visibility:hidden attribute in JavaScript.

Design requirements: Restrained and sophisticated. No glows, no emojis, no neon. Warm colors over cold. Serif headings, sans-serif body, monospace for data. Think premium medical reference, not generic AI output.

Add tabbed information panels, physical-feeling sound feedback, and content rich enough to actually learn from. Build to flagship quality from the start—I'll iterate until this is exceptional.
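
The "Critical" note in that prompt is the difference between a diagram and a blank screen. Here is a minimal sketch of what the fix might look like, assuming the SVG is already inlined in the page. The function name revealSvg, the two colors, and the list of shape tags are illustrative assumptions, and the sketch clears visibility in both attribute and inline-style form because either could be present.

```javascript
// Hypothetical warm defaults; swap in your own palette.
const DEFAULT_FILL = "#d9b8a0";
const DEFAULT_STROKE = "#5b6470";

// Assumption: the drawable parts of the SVG use these standard shape tags.
const SHAPES = "path, circle, ellipse, rect, polygon, polyline";

// Hypothetical helper: makes an inlined SVG visible and returns how many shapes it painted.
function revealSvg(svg) {
  // Clear "hidden" on the root and every descendant, as an attribute or an inline style.
  for (const el of [svg, ...svg.querySelectorAll("*")]) {
    if (el.getAttribute("visibility") === "hidden") {
      el.removeAttribute("visibility");
    }
    if (el.style && el.style.getPropertyValue("visibility") === "hidden") {
      el.style.removeProperty("visibility");
    }
  }

  // Overwrite fill:none and stroke:none with visible defaults.
  const shapes = [...svg.querySelectorAll(SHAPES)];
  for (const shape of shapes) {
    shape.style.setProperty("fill", DEFAULT_FILL);
    shape.style.setProperty("stroke", DEFAULT_STROKE);
  }
  return shapes.length;
}
```

In the browser, you would call revealSvg(document.querySelector("svg")) before any per-system coloring, so later styles build on a visible baseline. A return value of 0 suggests the selector missed the shapes.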

2. Give Claude context

The prompt above supplies its own context: the data source (the anatomogram package with its UBERON IDs), the interaction model (hover, click, tabbed body systems), and the design standard (premium medical reference, warm colors, serif headings). Claude builds from exactly what you pin down, so each of those choices shows up in the result.
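
The UBERON IDs are what connect the drawing to the content. As a rough sketch, an app could key its panel text by ID and look it up from whichever shape the pointer is over. The underscore ID format, the record fields, and the names structureFor and attachHover are assumptions for illustration; check the two sample IDs against the actual SVG.

```javascript
// Assumption: SVG elements use ids such as "UBERON_0000948".
// The record fields (name, system, role) are hypothetical.
const STRUCTURES = new Map([
  ["UBERON_0000948", { name: "Heart", system: "circulatory", role: "Pumps blood" }],
  ["UBERON_0002048", { name: "Lung", system: "respiratory", role: "Exchanges gases" }],
]);

// Hypothetical helper: finds the nearest UBERON-tagged element (the target
// itself or an ancestor) and returns its record, or null if there is none.
function structureFor(target) {
  const el = target.closest('[id^="UBERON"]');
  if (!el) return null;
  const record = STRUCTURES.get(el.id);
  return record ? { id: el.id, ...record } : null;
}

// Hypothetical helper: one delegated listener covers every shape in the SVG.
function attachHover(svg, onHover) {
  svg.addEventListener("pointerover", (event) => onHover(structureFor(event.target)));
}
```

Walking up with closest matters because one structure may be drawn as several paths inside a single tagged group.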

Required context

Artifacts are standalone, interactive outputs that Claude creates in a dedicated window alongside your conversation. When you ask for an interactive tool like this anatomy explorer, Claude typically builds it as an artifact automatically, rendered and ready to use.

Optional context

For complex multi-component apps, raise the effort level in the model menu, or turn on thinking if your model has that toggle, so Claude can plan architecture before building.

3. What Claude creates

Claude builds a fully functional React application with the visual design, interaction patterns, and educational content you specified, ready to use immediately in the artifact viewer.

Done! I've built your anatomy explorer with the medical-grade SVGs, proper UBERON targeting, and the restrained design system you described.

What's included:

1. Dual-view explorer

Toggle between full-body and brain views. The full-body view organizes systems by color (skeletal, muscular, nervous, circulatory, respiratory, digestive) with proper anatomical positioning.

2. Interactive elements

Hover any structure to see its name, UBERON ID, and primary function. Click for deeper information: clinical relevance, related structures, and quick facts. I've populated approximately 40 structures with learning-grade content.

3. System filters

Tabs let you isolate individual body systems. When you select "Skeletal," non-skeletal structures fade while relevant bones gain emphasis and become interactive.

4. Sound design

Subtle audio feedback on hover and selection. Soft clicks and tones that feel physical, not digital. Muted by default; toggle in the corner.

5. Design details

Warm beige background, terracotta and slate accents, no harsh colors. Playfair Display for headings, Inter for body text, IBM Plex Mono for data. Generous whitespace, no visual clutter.
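
Two of those features, the system filters and the sound design, come down to small pieces of logic. This is one possible sketch, not the code Claude generates: the function names, the 0.15 fade opacity, and the click's pitch, length, and volume are all assumptions you could tune.

```javascript
// Hypothetical helper: styles for one structure given the selected tab.
// activeSystem === null means no filter is applied.
function filterStyle(structureSystem, activeSystem) {
  const active = activeSystem === null || structureSystem === activeSystem;
  return {
    opacity: active ? 1 : 0.15, // assumed fade level
    pointerEvents: active ? "auto" : "none", // faded structures ignore the pointer
  };
}

// Hypothetical helper: a short sine tone with an exponential decay.
// The default pitch, duration, and 0.2 peak amplitude are assumptions.
function clickSamples(sampleRate, freqHz = 420, durationS = 0.04) {
  const samples = new Float32Array(Math.round(sampleRate * durationS));
  const decayS = durationS / 5;
  for (let i = 0; i < samples.length; i++) {
    const t = i / sampleRate;
    samples[i] = 0.2 * Math.exp(-t / decayS) * Math.sin(2 * Math.PI * freqHz * t);
  }
  return samples;
}

// Hypothetical helper: plays the click through a Web Audio AudioContext.
// Muted by default; returns whether a sound was started.
function playClick(ctx, muted = true) {
  if (muted) return false;
  const samples = clickSamples(ctx.sampleRate);
  const buffer = ctx.createBuffer(1, samples.length, ctx.sampleRate);
  buffer.copyToChannel(samples, 0);
  const source = ctx.createBufferSource();
  source.buffer = buffer;
  source.connect(ctx.destination);
  source.start();
  return true;
}
```

The fast decay is what makes the tone read as a tap rather than a beep, and disabling pointer events keeps faded structures from intercepting hovers meant for the selected system.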

4. Follow-up prompts

Continue the conversation with Claude to refine, expand, or explore further.

Add self-testing

Layer in more functionality, like an active learning mode that reinforces retention.

Add a quiz mode where I'm shown a description or function and have to identify the correct structure. Track my accuracy and show which systems I struggle with.
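
Behind a request like that sits a per-system tally of attempts and correct answers. A minimal sketch, assuming each question records its body system and the ID of the correct structure; createQuizTracker, its methods, and the sample IDs are hypothetical.

```javascript
// Hypothetical tracker. Assumption: a question looks like { system, answerId }.
function createQuizTracker() {
  const stats = new Map(); // system -> { correct, total }

  return {
    // Records one answer and returns whether it was correct.
    record(question, pickedId) {
      const entry = stats.get(question.system) ?? { correct: 0, total: 0 };
      const isCorrect = pickedId === question.answerId;
      entry.total += 1;
      if (isCorrect) entry.correct += 1;
      stats.set(question.system, entry);
      return isCorrect;
    },
    // Lists systems from lowest to highest accuracy.
    weakestFirst() {
      return [...stats]
        .map(([system, s]) => ({ system, accuracy: s.correct / s.total, total: s.total }))
        .sort((a, b) => a.accuracy - b.accuracy);
    },
  };
}

// Placeholder ids for illustration only.
const quiz = createQuizTracker();
quiz.record({ system: "skeletal", answerId: "a" }, "a");
quiz.record({ system: "nervous", answerId: "b" }, "c");
quiz.record({ system: "nervous", answerId: "d" }, "d");
console.log(quiz.weakestFirst().map((s) => s.system)); // nervous (0.5) before skeletal (1)
```

Keeping the attempt count alongside accuracy lets the app avoid flagging a system as weak after a single miss.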

Add advanced features

Ask Claude to expand anatomical detail where you want more granularity.

Add more body systems to the diagram. Also make the brain view more detailed.

Generate companion materials from the same session

Keep learning in other formats. When the app and the study materials draw on the same data, their terminology stays consistent.

From the anatomical data in this explorer, generate a printable PDF study guide with the same structures organized by system, plus a set of Anki-compatible flashcards I can import. Keep the terminology and clinical correlations consistent with what's in the app.
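
One way to keep the flashcards consistent with the app is to generate them from the same records. A sketch, assuming a recent Anki version that reads header lines in text imports; the record fields, the sample entry, and the name toAnkiTsv are assumptions for illustration.

```javascript
// Escapes HTML, then replaces characters that would break a tab-separated row.
function cleanField(text) {
  return text
    .replace(/&/g, "&amp;")
    .replace(/</g, "&lt;")
    .replace(/>/g, "&gt;")
    .replace(/"/g, "&quot;")
    .replace(/\t/g, " ")
    .replace(/\r?\n/g, "<br>");
}

// Hypothetical exporter. Assumption: records look like { name, system, role, clinical }.
// Columns: front (function), back (name plus clinical note), tags (body system).
function toAnkiTsv(structures) {
  // Assumption: your Anki version supports these import header lines.
  const header = ["#separator:tab", "#html:true", "#tags column:3"];
  const rows = structures.map((s) =>
    [
      cleanField(s.role),
      `${cleanField(s.name)}<br>${cleanField(s.clinical)}`,
      s.system.trim().replace(/\s+/g, "_"), // Anki splits tags on spaces
    ].join("\t")
  );
  return [...header, ...rows].join("\n");
}

// Sample record for illustration only.
const deck = toAnkiTsv([
  { name: "Heart", system: "circulatory", role: "Pumps blood", clinical: "Myocardial infarction" },
]);
console.log(deck);
```

Saved as a UTF-8 text file, the output can be brought in through Anki's import dialog, with each card tagged by body system.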

5. Tricks, tips, and troubleshooting

Paste errors directly into chat

When something breaks, like a structure that won't highlight or a system tab that stops filtering, paste the error message or describe what you're seeing. Claude can trace the logic and identify the issue so you don't need to debug the code yourself.

Long sessions compound rather than drift

Claude maintains your design decisions and technical context across extended conversations. Your tenth iteration still remembers your original aesthetic requirements, technical constraints, and every refinement in between. You can plan for sustained building sessions rather than trying to specify everything upfront.

Include known troubleshooting upfront

If you've hit quirks before, whether in previous Claude sessions or your own debugging, mention them in the prompt. This example notes that the anatomogram SVGs render invisible by default and that UBERON IDs get stripped during optimization unless cleanupIds is off. Without those notes, Claude can write code that runs without errors but shows a blank screen, then spend several iterations diagnosing why.
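
For the ID problem, a quick before-and-after comparison can catch the loss early. A minimal sketch, assuming the optimizer is SVGO version 3 or later (where the plugin is spelled cleanupIds) and that IDs are written as double-quoted attributes starting with UBERON. Disabling removeHiddenElems is an extra precaution added here, since these SVGs start out hidden; the helper names and sample strings are hypothetical.

```javascript
// Assumption: SVGO v3+ config shape, passed to its optimize() call or svgo.config file.
const svgoConfig = {
  plugins: [
    {
      name: "preset-default",
      params: {
        overrides: {
          cleanupIds: false, // keep the UBERON ids used for targeting
          removeHiddenElems: false, // precaution: keep elements that start hidden
        },
      },
    },
  ],
};

// Hypothetical helper: collects ids that start with "UBERON" from SVG source text.
function uberonIds(svgText) {
  return new Set([...svgText.matchAll(/\sid="(UBERON[^"]*)"/g)].map((m) => m[1]));
}

// Hypothetical helper: lists ids present before optimization but missing after.
function lostIds(before, after) {
  const kept = uberonIds(after);
  return [...uberonIds(before)].filter((id) => !kept.has(id));
}

// Placeholder markup for illustration only.
const original = '<svg><path id="UBERON_1"/><path id="UBERON_2"/></svg>';
const optimized = '<svg><path id="UBERON_1"/><path/></svg>';
console.log(lostIds(original, optimized)); // lists only UBERON_2
```

An empty list means every targetable structure survived optimization.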

Spot-check the panels before you study from them

The anatomogram package supplies the accurate illustrations, but Claude writes the text in the information panels: each structure's function, clinical relevance, and quick facts. Before relying on the explorer as a study tool, click through a few structures and compare what the panels say against your textbook or lecture notes. Flag anything that doesn't match and ask Claude to correct it.

Add sources to make it yours

Claude's context window handles substantial material. If you have a textbook chapter, lecture notes, or syllabus you want the app to cover, paste the whole thing rather than summarizing. Claude extracts structure and prioritizes content more effectively from complete sources than from your condensed version.

6. Ready to try for yourself?

Pick something you've been meaning to understand. Claude builds the tool; you do the learning.