Call prep

Where the deal is and what to ask on this call.

10 min · Sales · Claude Cowork

Set up

Try a plugin

The Sales plugin ships with /call-prep and other deal-cycle skills as a starting point. The skill is already structured to read the opportunity record, the transcripts, and the plan, then write a sheet you can scan a minute before the call. If your admin manages plugins and this one isn't available yet, skip this step. The prompt below works without it.

Sales: Prospect, craft outreach, and build deal strategy faster. Prep for calls, manage your pipeline, and write personalized messaging that moves deals forward.
/call-prep: Prepare for a sales call with account context, attendee research, and suggested agenda.
/account-research: Research a company or person and get actionable sales intel.

Connect your tools

Claude can do more when it works directly with your systems. You control permissions and access.

Add a connector for each tool you want Claude to use.

Salesforce
Apollo (optional): Surface recent intent signals and contact changes so the prep sheet is current.
Google Drive

Set your working folder

Drag the files you'll use (the mutual action plan, your own notes, the proposal) into one folder on your machine, then point Claude at it. Claude reads from that folder and writes the prep sheet back to it. The prompt also refers to Gong transcripts, so make sure Claude can reach them, for example by saving them to the same folder. If you prep calls regularly, create a project from that folder so your account context, instructions, and memory stay attached.

Accounts / Northwind / calls
mutual-action-plan.xlsx · Apr 14, 2026 · 22 KB
call-notes-apr10.docx · Apr 10, 2026 · 11 KB
proposal-v2.pdf · Apr 8, 2026 · 410 KB
In Cowork’s chat bar: Accounts / Northwind / calls

The prompt

Copy this into Claude

I'm meeting Northwind tomorrow. From the Salesforce record, the last three Gong transcripts, and the mutual action plan, write the prep sheet: where the deal is, what they care about, the two or three asks I should make on this call, and the likely objections with our response.

Working folder: Accounts / Northwind / calls

Why this works

Prompt

Ask for what to do on the call. "Two or three asks I should make" turns the sheet from a recap into a plan, so you walk in knowing what you need to land before the call ends.

Prompt

Pair objections with responses. "With our response" means each likely pushback comes with the line you'll use, drawn from what has already worked in the transcripts.

Source

Give enough history to spot patterns. Naming the last three Gong calls lets Claude see what the buyer keeps returning to, which is where "what they care about" comes from.

Source

Include the documents you maintain. The mutual action plan and your own notes sit in the working folder, so deal status is read from the document you actually maintain, not just the CRM stage field.
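The four things the prompt asks for amount to a checklist you can hold a draft against. Here is a minimal sketch of that checklist, assuming the sheet has already been split into its four parts. PrepSheet, its field names, and review are hypothetical names for illustration, not the format /call-prep uses.

```python
from dataclasses import dataclass


# Hypothetical structure: one field per item requested in the prompt.
@dataclass
class PrepSheet:
    deal_status: str             # where the deal is
    priorities: list[str]        # what they care about
    asks: list[str]              # the asks to make on this call
    objections: dict[str, str]   # likely objection -> our response


# Hypothetical helper: returns the gaps found in a draft sheet.
def review(sheet: PrepSheet) -> list[str]:
    gaps = []
    if not sheet.deal_status.strip():
        gaps.append("deal status is missing")
    if not sheet.priorities:
        gaps.append("no buyer priorities listed")
    # The prompt asks for two or three asks, so anything else is flagged.
    if not 2 <= len(sheet.asks) <= 3:
        gaps.append(f"expected 2 or 3 asks, found {len(sheet.asks)}")
    # Every objection should come paired with a response.
    for objection, response in sheet.objections.items():
        if not response.strip():
            gaps.append(f"no response for: {objection}")
    return gaps
```

An empty result only means the sheet has the shape you asked for. Whether the asks are the right ones is still your call.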

Get a better draft

Practice

Add an example to match. Drop a prep sheet you like into the folder and Claude matches its structure and voice.

Practice

Ask it to flag uncertainty. Add "flag anything you're not confident about" so you know where to look first when you review the draft.

Make Claude work for you

A plugin skill is a starting point. Customize it with your own practices and expertise, or save what you've done as a skill of your own. A few minutes of conversation and it runs with your standards from then on.

Make what we've done in this task so far into a skill, or edit the /call-prep skill with my feedback.

Working folder: Accounts

Make it repeatable

Run it before every external call

Prep should be waiting before the meeting reminder fires. Ask Claude to set up a scheduled task, or open Scheduled in the sidebar, and the customized skill builds a sheet for every external call on your calendar each morning.

Set up a scheduled task for every weekday at 7:30am: run /call-prep for each external meeting on today's calendar and write each sheet to the matching account's calls folder under Accounts.

Working folder: Accounts

Scheduled task (Active)
Morning call prep

Runs /call-prep for each external meeting on today's calendar and writes the sheet to the account's calls folder.

Every weekday at 7:30 AM
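The scheduled prompt leaves two decisions open: what counts as an "external meeting" and which folder is the "matching account's". This minimal sketch shows one way to define both, assuming a meeting is external when any attendee's email domain differs from yours and that domains map to account names. The domains, the file name pattern, Meeting, and plan_sheets are all hypothetical, and this is not how Claude runs the task internally.

```python
import re
from dataclasses import dataclass
from datetime import date
from pathlib import PurePosixPath

# Assumptions: placeholder domains and a hand-maintained account map.
OUR_DOMAIN = "example.com"
ACCOUNT_BY_DOMAIN = {"northwind.example": "Northwind"}


# Hypothetical calendar entry.
@dataclass
class Meeting:
    title: str
    attendees: list[str]  # email addresses


# Hypothetical helper: returns (sheet paths to write, meetings to check by hand).
def plan_sheets(
    meetings: list[Meeting], day: date
) -> tuple[list[PurePosixPath], list[str]]:
    paths: list[PurePosixPath] = []
    unmatched: list[str] = []
    if day.weekday() >= 5:  # Saturday or Sunday: the task runs on weekdays only
        return paths, unmatched
    for meeting in meetings:
        domains = {a.rsplit("@", 1)[-1].lower() for a in meeting.attendees}
        external = domains - {OUR_DOMAIN}
        if not external:
            continue  # internal meeting, no sheet needed
        accounts = {ACCOUNT_BY_DOMAIN[d] for d in external if d in ACCOUNT_BY_DOMAIN}
        if len(accounts) != 1:
            unmatched.append(meeting.title)  # unknown or ambiguous account
            continue
        # Assumed naming: date plus title, so differently titled calls on one day get separate files.
        slug = re.sub(r"[^a-z0-9]+", "-", meeting.title.lower()).strip("-")
        name = f"prep-{day.isoformat()}-{slug}.md"
        paths.append(PurePosixPath("Accounts", accounts.pop(), "calls", name))
    return paths, unmatched
```

If rules like these fit your calendar, state them in plain words in the scheduled prompt, including what to do when an external meeting matches no account folder.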

Share with your teammates

Your customized /call-prep now carries your discovery framework, your objection playbook, and your sheet format. Share it so every rep walks into calls with the same prep, and managers can read any sheet the same way.

Going forward