Build a campaign brief

A formatted campaign brief from rough notes.

10 min · Marketing · Claude Cowork

Set up

Try a plugin

The Marketing plugin ships with /campaign-plan as a starting point, already structured around objective, audience, message, and metrics. If your admin manages plugins and it's not available yet, skip this step. The prompt below works without it.

Marketing: Create content, plan campaigns, and analyze performance across marketing channels. Maintain brand voice consistency, track competitors, and report on what’s working.
/campaign-plan: Generate a full campaign brief with objectives, audience, messaging, channel strategy, content calendar, and success metrics.
/draft-content: Draft blog posts, social media, email newsletters, landing pages, press releases, and case studies with channel-specific formatting and SEO recommendations.

Connect your tools

Claude can do more when it works directly with your systems. You control permissions and access.

Add a connector for each tool you want Claude to use.

Set your working folder

Drag the files you'll use (the strategy notes, your brief template, the brand guidelines) into one folder on your machine, then give Claude access to it in the Claude desktop app. Claude reads from it and writes the formatted brief and deck back to it. If you'll spin up campaigns regularly, create a project from the parent Campaigns folder so the template and brand voice stay attached.

Campaigns / Spring-Launch
File                         Date           Size
strategy-notes.docx          Apr 24, 2026   22 KB
brand-guidelines-2026.pdf    Jan 8, 2026    2.1 MB
brief-template.docx          Feb 3, 2026    18 KB

In Cowork’s chat bar: Campaigns / Spring-Launch
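If you set up campaign folders often, you could script the drag-and-drop step. Here is a minimal sketch that copies the three example files into a campaign folder and reports any it can't find. The file names come from the example folder. The function name, its parameters, and the idea of a single source folder are hypothetical, and you still give Claude access to the folder in the desktop app.

```python
import shutil
from pathlib import Path

# File names taken from the example working folder.
INPUTS = [
    "strategy-notes.docx",
    "brand-guidelines-2026.pdf",
    "brief-template.docx",
]


# Hypothetical helper: not part of Claude or the Marketing plugin.
def set_up_working_folder(
    source: Path, campaigns: Path, campaign: str
) -> tuple[Path, list[str]]:
    """Copy the input files into campaigns/campaign and list any not found."""
    folder = campaigns / campaign
    folder.mkdir(parents=True, exist_ok=True)
    missing = []
    for name in INPUTS:
        dest = folder / name
        if dest.exists():
            continue  # Never overwrite a file already in the working folder.
        src = source / name  # Assumption: all inputs start in one source folder.
        if src.is_file():
            shutil.copy2(src, dest)  # copy2 also tries to keep timestamps.
        else:
            missing.append(name)
    return folder, missing
```

For example, set_up_working_folder(Path("Downloads"), Path("Campaigns"), "Spring-Launch") returns the folder path and a list of anything still to add. An empty list means all three files are in place.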

The prompt

Copy this into Claude

Turn the strategy notes into a formatted campaign brief: objective, audience, key message, channel plan, timeline, and success metrics. Then build a short deck from the brief to walk the team through at kickoff. Keep the voice consistent with our brand guidelines.

Working folder: Campaigns / Spring-Launch

Why this works

Prompt

Name the sections. Listing objective, audience, message, channels, timeline, and metrics up front means the brief follows your template, not a generic outline reviewers have to remap.

Prompt

Ask for both deliverables at once. "Build a short deck from the brief" gets you the kickoff artifact in the same pass, so the brief and the slides tell exactly the same story.

Source

Point to your style guide. "Consistent with our brand guidelines" sends Claude to the guidelines file in the folder, so headlines and copy come back sounding like you, not like a template.

Source

Let the working folder supply context. Claude reads the strategy notes, template, and brand guide from the working folder and writes the brief and deck back next to them, so the campaign folder is complete from day one.
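Naming the sections also makes the result easy to check. This is a small sketch, assuming you have the brief as plain text with each heading on its own line. The six section names come from the prompt. The function name, the heading format, and the sample draft are hypothetical.

```python
# Section names as listed in the prompt.
REQUIRED = [
    "Objective",
    "Audience",
    "Key message",
    "Channel plan",
    "Timeline",
    "Success metrics",
]


# Hypothetical helper: not part of Claude or the Marketing plugin.
def missing_sections(brief_text: str) -> list[str]:
    """Return the required sections that have no matching heading line."""
    # Assumption: a heading is its own line, optionally marked with # or a colon.
    lines = {
        line.strip().strip("#:").strip().casefold()
        for line in brief_text.splitlines()
    }
    return [name for name in REQUIRED if name.casefold() not in lines]


# Placeholder draft with three of the six sections.
draft = "# Objective\nTBD\n# Audience\nTBD\nTimeline:\nTBD"
print(missing_sections(draft))  # ['Key message', 'Channel plan', 'Success metrics']
```

The match is exact apart from case, so a heading reworded as "Channels" is reported as missing. That is the same remapping a reviewer would otherwise do by hand.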

Get a better draft

Practice

Add an example to match. Drop a brief you like into the folder, and Claude matches its structure and voice.

Practice

Ask for options. Add "draft three versions with different angles" and pick the one that works best, or mix the best lines.

Make Claude work for you

Tell Claude your own rules for this task, such as your brand voice and your metrics framework, then save what you've done as a skill of your own. A few minutes of conversation and it runs with your standards from then on.

Make what we've done in this task so far into a skill called /campaign-brief.

Working folder: Campaigns

Review the skill, and save it if Claude hasn't already.

Make it repeatable

Run it on every new campaign

When new strategy notes land in the folder, the brief should get drafted without anyone asking. Ask Claude to set up a scheduled task, or open Scheduled in the sidebar, so that /campaign-brief runs every weekday morning against any new strategy-notes files in Campaigns.

Set up a scheduled task for weekdays at 9 am: check Campaigns for new strategy-notes files and run /campaign-brief on each one, writing the brief and kickoff deck to a subfolder named for the campaign.

Working folder: Campaigns

Scheduled task (Active): Campaign brief from strategy notes

Checks Campaigns each weekday morning for new strategy-notes files, runs /campaign-brief on each, and writes the brief and deck to a campaign subfolder.

Every weekday at 9 am, Campaigns folder

To use a folder on your computer during a scheduled task, keep your computer on and awake with the Claude desktop app open so Claude can access it.
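The task depends on what counts as a "new" strategy-notes file, so it helps to pin that down. One possible rule is sketched here: a campaign needs a brief when its folder has strategy notes but no brief yet, or when the notes changed after the brief was written. This is an illustration, not how Claude's scheduled tasks detect files. The function name, the campaign-brief.docx output name, and the one-subfolder-per-campaign layout are assumptions.

```python
from pathlib import Path

# Assumption: the brief is saved under this hypothetical file name.
BRIEF_NAME = "campaign-brief.docx"


# Hypothetical helper: not part of Claude or its scheduled tasks.
def pending_campaigns(campaigns: Path) -> list[str]:
    """Return campaign folders whose brief is missing or older than the notes."""
    pending = set()
    # Assumption: notes live one level down, as in Campaigns/Spring-Launch.
    for notes in campaigns.glob("*/strategy-notes*"):
        brief = notes.parent / BRIEF_NAME
        # Compare modification times only when a brief already exists.
        if not brief.exists() or notes.stat().st_mtime > brief.stat().st_mtime:
            pending.add(notes.parent.name)
    return sorted(pending)
```

Checking for the brief, rather than for files added since yesterday, means a campaign missed while your computer was asleep is still picked up on the next run. If you want that behavior, state the rule in the scheduling prompt.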

Share with your teammates

Your /campaign-brief skill now carries your template, your brand voice, and your metrics framework. Share it so every campaign owner starts from the same structure, and stakeholders see one consistent brief format no matter who runs the program.

Going forward