A team discussing a metric in a channel can ask for the number in the thread and get it there, as a chart, while the discussion is still going. With Claude Tag connected to the data warehouse, anyone in the channel can ask, whether or not they write SQL. The query arrives with the chart, so the people who own the metric can see how it was counted.
Ask in the thread, and Claude runs the query and posts both the chart and the query there as artifacts. Anyone on the team can reply in the thread to correct it. Claude can save a correction for the channel, and it can set up a routine to post a number the team checks every week.
Set up
What to ask Claude, and what it does
Each time you need a number from the data warehouse, ask in the thread where the discussion is happening. Name the metric and the time period. Claude reads the whole thread, so you can refer to something said earlier without describing it again.
Open the query to see what it counted and what it left out, and reply in the thread if your team counts the metric differently.
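
As a rough illustration of what to look for when you open a query, here is a minimal sketch that uses an in-memory SQLite database in place of a warehouse. The accounts table, its columns, and its rows are hypothetical, and the query Claude posts will depend on your own schema and SQL dialect.

```python
import sqlite3

# Hypothetical table and made-up rows standing in for a data warehouse.
conn = sqlite3.connect(":memory:")
conn.execute("CREATE TABLE accounts (id INTEGER, created_on TEXT, is_test INTEGER)")
conn.executemany(
    "INSERT INTO accounts VALUES (?, ?, ?)",
    [
        (1, "2025-03-03", 0),
        (2, "2025-03-04", 0),
        (3, "2025-03-04", 1),  # test account
        (4, "2025-03-10", 0),  # falls after the requested week
    ],
)

QUERY = """
SELECT created_on, COUNT(*) AS signups  -- what is counted: one row per account
FROM accounts
WHERE created_on >= '2025-03-03'        -- time period: start date included
  AND created_on <  '2025-03-10'        -- time period: end date excluded
  AND is_test = 0                       -- what is left out: test accounts
GROUP BY created_on
ORDER BY created_on
"""

rows = conn.execute(QUERY).fetchall()
print(rows)  # [('2025-03-03', 1), ('2025-03-04', 1)]
```

The WHERE clause is usually the place to start: in this sketch it drops two of the four accounts, one for being a test account and one for falling outside the week.
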
Follow-ups
Correct how the metric is counted, and have Claude remember it for the channel
When someone posts a correction in the thread, Claude redraws the chart. If the correction should apply from now on, for example that reactivated accounts should not count as signups, ask Claude to remember it for the channel (see channel memory).
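
A correction like this one often amounts to a single extra filter in the query. A minimal sketch, assuming a hypothetical signup_events table whose kind column marks reactivations; your warehouse may record them differently.

```python
import sqlite3

# Hypothetical table and made-up rows; the "kind" column is an assumption.
conn = sqlite3.connect(":memory:")
conn.execute("CREATE TABLE signup_events (account_id INTEGER, kind TEXT NOT NULL)")
conn.executemany(
    "INSERT INTO signup_events VALUES (?, ?)",
    [(1, "new"), (2, "new"), (3, "reactivated")],
)

# Before the correction: every event counts as a signup.
before = conn.execute("SELECT COUNT(*) FROM signup_events").fetchone()[0]

# After the correction: reactivated accounts are left out.
after = conn.execute(
    "SELECT COUNT(*) FROM signup_events WHERE kind <> 'reactivated'"
).fetchone()[0]

print(before, after)  # 3 2
```
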
Get key metrics posted on a schedule
Claude can run a query and post the chart every morning as a routine. Name the format so each post stays short, and name the time zone so the post arrives when you expect it.
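
The time zone can change both when a post arrives and which day a record belongs to. A minimal sketch, assuming a hypothetical team at a fixed UTC-8 offset (ignoring daylight saving time) and made-up timestamps.

```python
from datetime import datetime, timedelta, timezone

# Assumption: the team works at a fixed UTC-8 offset, with no daylight saving.
team_tz = timezone(timedelta(hours=-8))

# A 9:00 morning post in the team's zone, expressed in UTC.
post_time = datetime(2025, 3, 4, 9, 0, tzinfo=team_tz)
post_utc = post_time.astimezone(timezone.utc)
print(post_utc.strftime("%H:%M"))  # 17:00

# One made-up signup, stored in UTC, lands on a different day in each zone.
signup = datetime(2025, 3, 4, 2, 30, tzinfo=timezone.utc)
day_utc = signup.date().isoformat()
day_team = signup.astimezone(team_tz).date().isoformat()
print(day_utc, day_team)  # 2025-03-04 2025-03-03
```
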
Ask Claude which routines are set up in this channel
Claude lists a channel's routines when asked. Check the list before adding a routine, and stop one by naming it (see manage standing work).
Chart numbers people posted in the channel, without a warehouse
Without a warehouse connection, Claude can chart numbers people posted in the channel, such as request volume in a triage channel.
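
The idea is to pull the numbers out of the messages and plot them. This minimal sketch uses a regular expression and a text bar chart as stand-ins; the messages and their format are hypothetical, and this is not a description of how Claude itself reads a channel.

```python
import re

# Hypothetical messages from a triage channel.
messages = [
    "Mon: 12 requests",
    "Tue: 8 requests",
    "thanks, looking now",  # does not match the pattern, so it is skipped
    "Wed: 15 requests",
]

# Assumed message format: "<day>: <count> requests".
PATTERN = re.compile(r"^(\w+): (\d+) requests$")

counts = {}
for message in messages:
    match = PATTERN.match(message)
    if match:
        counts[match.group(1)] = int(match.group(2))

# One row per day, with one "#" per request followed by the count.
chart = [f"{day} {'#' * n} {n}" for day, n in counts.items()]
print("\n".join(chart))
```
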
Tips
Keep each task in its own thread
Claude treats a thread as one continuing conversation, so each reply builds on the last and follow-up questions can be short. A new message in the channel starts a fresh conversation, so include what Claude needs, such as the metric and the time period.
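
One way to picture this is a separate history for each thread. The toy model below is only a sketch: the post helper and thread names are hypothetical, it ignores channel memory, and it does not describe how Claude Tag is built.

```python
from collections import defaultdict

# Toy model (an assumption): each thread keeps its own list of messages.
threads = defaultdict(list)


def post(thread_id, text):
    """Hypothetical helper: add a message and return that thread's history."""
    threads[thread_id].append(text)
    return list(threads[thread_id])


post("thread-1", "Chart weekly signups for March")

# A reply in the same thread carries the metric and time period with it.
in_thread = post("thread-1", "Now split it by region")

# The same words as a new channel message have nothing for "it" to refer to.
new_message = post("thread-2", "Now split it by region")

print(len(in_thread), len(new_message))  # 2 1
```
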
Related resources
- Learn more in the Introduction to Claude Tag course.
- Get started with Claude Tag: add @Claude to a channel and see what it can read there.
- Answer data questions: the Claude Tag docs page this use case is based on.