Chart your data in conversation with Claude before you commit to a reading

Upload a CSV and Claude builds a correlation matrix inline, flagging the patterns worth a second look. The flags are a starting point: you click into what's interesting, and the conversation goes from there.

15 min · Education · Claude

1. Describe the task

You have data and want to see what's in it before you start working. Ask Claude, and the chart comes back with a read on what stands out. From there, you work through it together.

Here, a researcher is preparing for a committee meeting with survey data on study habits and GPA. Claude builds a clickable correlation matrix, opens scatter plots on demand, and flags two findings worth a closer look.

"Show me what this data is telling me. I'm looking for the strongest relationships in here. Can you give me a correlation matrix and let me click into any pair to see the scatter? Flag anything that surprises you. Don't hold back on making this readable; I'm presenting this to a committee."

2. Give Claude context

The CSV is the context. Two phrases in the prompt shape what comes back: "flag anything that surprises you" asks Claude for an interpretation alongside the chart, and naming the audience ("I'm presenting this to a committee") sets how much background the labels assume.

Required context

Upload the CSV.

Survey responses (CSV)

3. What Claude creates

Claude builds the matrix, then calls out what stands out. The clickable matrix shows the correlation for every pair of variables; below it, Claude flags the cells that cut against the expected story. Check those flags before you rely on them: a striking cell can reflect a real relationship, a confound, or a quirk of this sample, and the chart makes all three look the same. The follow-ups below are how you figure out which.

[Image: Claude's response with a clickable correlation matrix for the survey data. It shows summary cards for students, average GPA, sleep, and attendance; a five-by-five grid of correlation cells with a legend; and two flagged findings: attendance outpredicts study hours on GPA, and screen time barely touches GPA directly.]
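
If you want to spot-check the numbers in the grid yourself, here is a minimal sketch that computes a correlation for every pair of columns and ranks the pairs by strength. It assumes Pearson correlation and a CSV with only numeric, complete columns; it is not necessarily how Claude computes the matrix. The column names, the rows, and the helpers pearson and ranked_pairs are hypothetical.

```python
import csv
import io
from itertools import combinations
from math import sqrt


def pearson(xs, ys):
    """Pearson correlation of two equal-length numeric sequences."""
    mx, my = sum(xs) / len(xs), sum(ys) / len(ys)
    dx = [x - mx for x in xs]
    dy = [y - my for y in ys]
    spread = sqrt(sum(a * a for a in dx) * sum(b * b for b in dy))
    return sum(a * b for a, b in zip(dx, dy)) / spread


def ranked_pairs(csv_text):
    """Return (col_a, col_b, r) for every column pair, strongest first."""
    rows = list(csv.DictReader(io.StringIO(csv_text)))
    # Assumption: every column is numeric and has no missing values.
    cols = {name: [float(row[name]) for row in rows] for name in rows[0]}
    pairs = [(a, b, pearson(cols[a], cols[b])) for a, b in combinations(cols, 2)]
    # Rank by absolute value so strong negative relationships also rise.
    return sorted(pairs, key=lambda pair: abs(pair[2]), reverse=True)


# Hypothetical columns and made-up rows, not the survey data.
SAMPLE = """gpa,study_hours,attendance
2.0,10,60
2.5,5,75
3.0,15,75
3.5,10,90
"""

ranked = ranked_pairs(SAMPLE)
for a, b, r in ranked:
    print(f"{a} vs {b}: r = {r:.2f}")
```

A five-by-five matrix holds only ten distinct pairs, since the diagonal is always 1 and the two halves mirror each other, so the ranked list stays short enough to check by eye.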

4. Follow-up prompts

Continue the conversation with Claude to refine, expand, or explore further.

Click into the visual to go deeper on one piece

Click any cell in the matrix and Claude opens a scatter plot for that pair beneath it, with the grid still in view. You can then ask Claude to split the scatter by a third variable to see whether the relationship holds within each group.

"Split the attendance-GPA relationship by study hours. For students in the top quartile of study time, does attendance still predict GPA?"
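
That split can be sketched as follows: keep only the students at or above the 75th percentile of study hours, then recompute the correlation within that group. This is a minimal sketch assuming Pearson correlation and the default method of Python's statistics.quantiles; the lists and helper names are hypothetical, and the values are made up so that the relationship disappears in the top quartile.

```python
from math import sqrt
from statistics import quantiles


def pearson(xs, ys):
    """Pearson correlation of two equal-length numeric sequences."""
    mx, my = sum(xs) / len(xs), sum(ys) / len(ys)
    dx = [x - mx for x in xs]
    dy = [y - my for y in ys]
    spread = sqrt(sum(a * a for a in dx) * sum(b * b for b in dy))
    return sum(a * b for a, b in zip(dx, dy)) / spread


def r_in_top_quartile(x, y, split):
    """Correlate x and y among rows in the top quartile of `split`."""
    cutoff = quantiles(split, n=4)[2]  # third cut point = 75th percentile
    kept = [(a, b) for a, b, s in zip(x, y, split) if s >= cutoff]
    xs, ys = zip(*kept)
    # Return the subgroup size too, since the split shrinks the sample.
    return pearson(xs, ys), len(kept)


# Hypothetical, made-up values for twelve students, not the survey data.
study_hours = [1, 2, 3, 4, 5, 6, 7, 8, 9, 10, 11, 12]
attendance = [50, 55, 60, 65, 70, 75, 80, 85, 90, 80, 90, 100]
gpa = [2.0, 2.2, 2.4, 2.6, 2.8, 3.0, 3.2, 3.4, 3.6, 3.8, 3.6, 3.8]

overall_r = pearson(attendance, gpa)
top_r, top_n = r_in_top_quartile(attendance, gpa, study_hours)
print(f"all students: r = {overall_r:.2f}")
print(f"top quartile: r = {top_r:.2f} (n = {top_n})")
```

A quartile keeps roughly a quarter of the rows, so read the subgroup's r together with its size. A drop can mean the relationship weakens for heavy studiers, or simply that too few students are left to tell.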

Ask Claude to write up what the chart showed

Claude drafts the report paragraph from what the chart showed, marks where to hedge, and leaves you to edit from there.

"Write the paragraph about attendance and GPA for my report, based on what the chart shows. Flag where I should hedge."
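
One way to decide how hard to hedge is to put a confidence interval around the correlation. This minimal sketch uses the Fisher z-transformation, a standard approximation chosen here for illustration, which assumes independent responses and roughly bivariate normal data. The helper fisher_interval, the value r = 0.3, and both sample sizes are hypothetical.

```python
from math import atanh, sqrt, tanh
from statistics import NormalDist


def fisher_interval(r, n, level=0.95):
    """Approximate confidence interval for a Pearson r from n rows (n > 3)."""
    z = atanh(r)                # Fisher z-transformation of r
    se = 1 / sqrt(n - 3)        # approximate standard error on the z scale
    crit = NormalDist().inv_cdf(0.5 + level / 2)  # two-sided critical value
    # Transform the endpoints back to the correlation scale.
    return tanh(z - crit * se), tanh(z + crit * se)


# Hypothetical values: the same r from a small and a large survey.
small = fisher_interval(0.3, 30)
large = fisher_interval(0.3, 300)
print(f"n = 30:  {small[0]:.2f} to {small[1]:.2f}")
print(f"n = 300: {large[0]:.2f} to {large[1]:.2f}")
```

With 30 responses the interval includes zero, so the sentence needs a hedge; with 300 it does not. Either way, the interval speaks only to sampling noise and says nothing about causation.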

Ask Claude to turn the chart into a quiz

Claude picks cells from the matrix, you say what you'd conclude from each, and Claude catches your overclaims before the committee does.

"Quiz me on the matrix. Show me a few cells and ask what I'd conclude. Catch me if I read causation into a confound."

5. Tricks, tips, and troubleshooting

How you word your prompt shapes what you get

Adding "flag anything that surprises you" gets you interpretation alongside the chart: which cells deserve attention and which cut against the expected story. Without that line, you get the matrix and do the reading yourself. The same phrase works on any data you're about to write about, such as results before a report or exported analytics before a status doc.

Check the visual against your own understanding

Treat each pattern Claude flags as a starting point. The chart alone can't tell you whether a striking cell is real, a confound, or a quirk of the sample. Use the follow-ups to test it against what you know about the data; you decide what holds up.
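
One quick check for a suspected confound needs only three cells from the matrix. This minimal sketch uses first-order partial correlation, which removes the linear influence of a third variable z from the x-y relationship. The technique is an illustrative choice, and the helper partial_r and all correlation values are hypothetical.

```python
from math import sqrt


def partial_r(r_xy, r_xz, r_yz):
    """Correlation of x and y after linearly controlling for z."""
    return (r_xy - r_xz * r_yz) / sqrt((1 - r_xz ** 2) * (1 - r_yz ** 2))


# Hypothetical cells: x = attendance, y = GPA, z = study hours.
# Case 1: the x-y link equals what the shared tie to z would produce.
explained = partial_r(r_xy=0.42, r_xz=0.6, r_yz=0.7)
# Case 2: the x-y link is stronger than z alone accounts for.
survives = partial_r(r_xy=0.7, r_xz=0.6, r_yz=0.7)
print(f"case 1: {explained:.2f}, case 2: {survives:.2f}")
```

In the first case the partial correlation falls to about zero; in the second it shrinks but stays clearly positive. Surviving this check rules out only the variable you controlled for, and only linearly; anything the survey didn't measure can still be driving the pattern.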

What to do with the visual next

Hover over the visual for options: copy it as an image for slides, or choose Save as Artifact if you want something interactive to share with collaborators. You can also ask Claude to write the report paragraph from what the chart showed; that's the piece you bring to the committee.

6. Ready to try for yourself?

Try it on the dataset you've been meaning to look at: upload the CSV, ask what's in it, and let the first chart show you where to dig. Start on web or desktop at claude.ai.