Clean up promotional emails

Claude in Chrome can scan your inbox, identify promotional and marketing emails, and flag them for your review. You choose what to delete in bulk instead of clicking through messages one by one.

15 min · Claude in Chrome

1. Describe the task

Promotional emails accumulate faster than you can unsubscribe. Claude in Chrome can scan your inbox for marketing emails, newsletters, and automated notifications, then list them so you can review them before deleting in bulk.

Tell Claude what to look for and what to leave alone. It flags candidates for deletion and is instructed to wait for your approval before deleting anything. For example:

Find emails I likely don't need so I can review and bulk delete.

Flag these:

  • Promotional emails from retailers/brands
  • Newsletters I haven't opened in 3+ months
  • Automated notifications (delivered shipping updates, expired calendar reminders)
  • Marketing emails from SaaS products

Don't flag:

  • Emails from actual people (not automated)
  • Anything with attachments
  • Anything from [my company domain]

Output: Show me the list organized by sender so I can review before deleting.
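
It can help to see how the two lists in this prompt interact. The Python below is a minimal sketch of one way to read them, not how Claude processes your inbox. It assumes that "Don't flag" always wins over "Flag these" and that "3+ months" means 90 days. The Email fields, category labels, function names, and addresses are all hypothetical.

```python
from collections import Counter
from dataclasses import dataclass
from datetime import date, timedelta
from typing import Optional

# Assumption: "3+ months" is approximated as 90 days.
STALE_AFTER = timedelta(days=90)

# Hypothetical labels for categories flagged regardless of open history.
ALWAYS_FLAG = {"retail_promo", "expired_notification", "saas_marketing"}


@dataclass
class Email:
    """Hypothetical record of what the prompt's rules need to know."""
    sender: str
    kind: str
    automated: bool
    has_attachment: bool
    last_opened: Optional[date] = None  # None means never opened


def should_flag(email: Email, company_domain: str, today: date) -> bool:
    """Return True if the email is a candidate for review and deletion."""
    domain = email.sender.rsplit("@", 1)[-1].lower()
    # Assumption: exclusions are checked first, so they override every flag rule.
    if not email.automated or email.has_attachment or domain == company_domain.lower():
        return False
    # Newsletters are flagged only if never opened or unopened for 90+ days.
    if email.kind == "newsletter":
        return email.last_opened is None or today - email.last_opened >= STALE_AFTER
    return email.kind in ALWAYS_FLAG


# Hypothetical inbox: a promo, a promo with an attachment, a stale newsletter, a person.
inbox = [
    Email("deals@shop.example", "retail_promo", True, False),
    Email("deals@shop.example", "retail_promo", True, True),
    Email("news@letter.example", "newsletter", True, False, date(2025, 2, 1)),
    Email("alex@friend.example", "personal", False, False),
]

# Count flagged emails per sender, as the prompt's "Output" line requests.
flagged = Counter(
    e.sender for e in inbox if should_flag(e, "corp.example", date(2025, 6, 1))
)
print(dict(flagged))  # {'deals@shop.example': 1, 'news@letter.example': 1}
```

Under this reading, a retailer promo with an attachment is left alone even though it matches the first list. If you want a different tie-break, state it in your prompt.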

2. Give Claude context

Claude works within your Gmail session. It can read email content, see sender information, and check whether you've opened messages.

Required context

Before starting your Claude in Chrome session, make sure you're logged into your Gmail account.

3. What Claude creates

Claude uses your session to scan and sort your inbox, then presents what it found, organized for your review. A response might look like this:

I've scanned your inbox and found 847 emails that match your criteria. Here's the breakdown by sender:

Retailers and brands (312 emails)

  • Amazon promotional: 89 emails
  • Target Circle: 45 emails
  • Nordstrom: 38 emails
  • Best Buy deals: 31 emails
  • Various other retailers: 109 emails

Unopened newsletters (203 emails)

  • Morning Brew: 67 emails (last opened 4 months ago)
  • The Hustle: 52 emails (never opened)
  • Various Substack newsletters: 84 emails

Automated notifications (198 emails)

  • Amazon shipping updates: 76 emails (all delivered)
  • Google Calendar reminders: 44 emails (past events)
  • LinkedIn notifications: 78 emails

SaaS marketing (134 emails)

  • Notion tips: 23 emails
  • Figma updates: 19 emails
  • Various trial follow-ups: 92 emails

I left alone:

  • All emails from people (not automated senders)
  • 34 emails with attachments
  • Everything from your company domain

Ready to delete all 847, or would you like to keep any of these senders?
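
Before approving a bulk delete, it is worth checking that the per-sender counts add up to the category headings and to the total. This is a small sketch of that check. The counts come from the sample response above; the variable names are hypothetical.

```python
# Counts copied from the sample response; variable names are illustrative.
breakdown = {
    "Retailers and brands": [89, 45, 38, 31, 109],
    "Unopened newsletters": [67, 52, 84],
    "Automated notifications": [76, 44, 78],
    "SaaS marketing": [23, 19, 92],
}

# Sum each category, then sum the categories.
subtotals = {category: sum(counts) for category, counts in breakdown.items()}
total = sum(subtotals.values())

print(list(subtotals.values()))  # [312, 203, 198, 134]
print(total)  # 847
```

If the numbers in your own list don't match, ask Claude to recount before you confirm.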

4. Follow-up prompts

Continue the conversation with Claude to adjust the list, unsubscribe from senders, or find forgotten subscriptions.

Adjust and proceed

Keep certain senders or categories, then confirm the deletion.

Keep Morning Brew and the Figma updates. Delete everything else.
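
As a rough check, and assuming no new mail has arrived since the scan, this prompt keeps 67 Morning Brew emails and 19 Figma updates out of the 847 in the sample response:

$$847 - 67 - 19 = 761$$

You would expect Claude to delete about 761 emails in that example.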

Unsubscribe from unwanted messages

For senders that keep filling your inbox, have Claude unsubscribe instead of just deleting.

For the retailers with more than 15 emails, go through and unsubscribe me instead of just deleting. I don't want to continue receiving these messages.
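
The threshold in this prompt is a simple filter. The sketch below applies it to the named retailers from the sample response, assuming "more than 15" is strict (a sender with exactly 15 emails is skipped). The function name is hypothetical, and it only selects senders; it does not unsubscribe from anything.

```python
# Named retailers and counts from the sample response.
retailers = {
    "Amazon promotional": 89,
    "Target Circle": 45,
    "Nordstrom": 38,
    "Best Buy deals": 31,
}


def unsubscribe_candidates(counts: dict, threshold: int = 15) -> list:
    """Hypothetical helper: senders above the threshold, busiest first."""
    # Assumption: "more than 15" means strictly greater than 15.
    over = [sender for sender, n in counts.items() if n > threshold]
    return sorted(over, key=counts.get, reverse=True)


print(unsubscribe_candidates(retailers))
# ['Amazon promotional', 'Target Circle', 'Nordstrom', 'Best Buy deals']
```

"Various other retailers" (109 emails) is left out because it combines many senders. Ask Claude to break that row down by sender so you can see which ones cross the threshold.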

Flag subscription emails you may have missed

While scanning emails, Claude can spot receipts and payment confirmations from services you might have forgotten about.

While you're in there, can you find any recurring payment emails? I want to see which subscriptions I'm paying for and see if there are some I forgot to cancel.
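
One simple way to define "recurring" is receipts from the same sender at a steady interval. The sketch below illustrates that idea for monthly charges; it is not how Claude identifies subscriptions. The three-receipt minimum, the 26 to 35 day window, the function name, and the addresses are all assumptions.

```python
from collections import defaultdict
from datetime import date


def monthly_senders(receipts, min_count=3, min_gap=26, max_gap=35):
    """Hypothetical helper: senders whose receipts arrive roughly monthly."""
    by_sender = defaultdict(list)
    for sender, paid_on in receipts:
        by_sender[sender].append(paid_on)

    recurring = []
    for sender, dates in by_sender.items():
        dates.sort()
        # Days between each pair of consecutive receipts.
        gaps = [(later - earlier).days for earlier, later in zip(dates, dates[1:])]
        # Assumption: 3+ receipts, all 26 to 35 days apart, suggests a monthly plan.
        if len(dates) >= min_count and all(min_gap <= g <= max_gap for g in gaps):
            recurring.append(sender)
    return sorted(recurring)


# Hypothetical receipts: one monthly service and one irregular shop.
receipts = [
    ("billing@stream.example", date(2025, 1, 5)),
    ("orders@shop.example", date(2025, 1, 2)),
    ("billing@stream.example", date(2025, 2, 5)),
    ("orders@shop.example", date(2025, 1, 9)),
    ("billing@stream.example", date(2025, 3, 5)),
    ("orders@shop.example", date(2025, 3, 20)),
]
print(monthly_senders(receipts))  # ['billing@stream.example']
```

A rule like this misses annual plans, so mention them in your prompt if you want those included too.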

5. Tricks, tips, and troubleshooting

Permissions before taking actions

Whether Claude asks for approval before clicking "send," "publish," "post," "submit," or similar action buttons depends on your request and your permission mode. These buttons trigger actions such as sending emails, posting to social media, submitting forms, or messaging others on your behalf. To review these actions before they happen, say so in your prompt and consider switching to Manually approve (called Ask before acting in the classic side panel).

Save and schedule your cleanup

Once your cleanup prompt works well, ask Claude to save it as a skill. Next time, just type "/" to select it instead of rewriting the whole prompt. If you still have the classic side panel, click the shortcut icon below the prompt to save it as a shortcut.

To run the cleanup on a schedule, open Claude Desktop and set up a scheduled task with the same prompt, plus a line asking Claude to use Claude in Chrome. Set the task to require your computer. The task runs only while your computer is awake and both Claude Desktop and Chrome are open.

Claude keeps working in the background

As long as Chrome is open, Claude keeps scanning even when you switch to other tabs. Turn on notifications in the extension settings to get alerted when Claude finishes or needs your approval. You'll then see a desktop notification when the cleanup list is ready.

6. Ready to try for yourself?

Claude in Chrome is available to all paid plan users. Install the extension, sign in with your Claude account, and try this workflow on your inbox today. Pin the extension to your toolbar for quick access.