Clickable prototype from real components

A clickable HTML prototype built from your real library.

15 min · Design · Claude Cowork

Set up

Try a plugin

The Design plugin ships with /design-handoff already structured to read a flow description and a component library and emit a wired, clickable HTML build. If your admin manages plugins and it's not available yet, skip this step. The prompt below works without it.

Design: Accelerate design workflows (critique, design system management, UX writing, accessibility audits, research synthesis, and dev handoff). From exploration to pixel-perfect specs.
/design-handoff: Generate developer handoff specs from a design.
/ux-copy: Write or review UX copy (microcopy, error messages, empty states, CTAs).

Connect your tools

Claude Cowork can do more when it works directly with your systems. You control permissions and access.

Go to Customize → Connectors in Cowork to set up the connectors.

Figma: Read the published components and variables so the prototype uses the real library.
GitHub: Pull the design-system package so generated markup matches what engineering ships.
Google Drive (optional): Read the flow description and write the prototype link back to the project doc.

Set your working folder

Drag the files you'll use (the flow description or spec, the component library export, your tokens, sample content) into one folder on your machine, then point Cowork at it. Cowork reads from it and writes the prototype HTML back into a subfolder. If you prototype regularly, create a Cowork project from that folder so your library and conventions stay attached.

Prototypes / Invite-Flow
invite-flow-spec.docx · Apr 26, 2026 · 31 KB
tokens.json · Apr 20, 2026 · 18 KB
design-system.css · Apr 20, 2026 · 142 KB

In Cowork’s chat bar: Prototypes / Invite-Flow

The prompt

Copy this into Claude Cowork

Build a clickable HTML prototype of the flow in this folder using only components from our design system library. Wire up the navigation, use realistic placeholder data, and write it to prototype/index.html so I can click through in a browser.

Folder: Prototypes / Invite-Flow
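
To make "wire up the navigation" concrete, here is a minimal sketch of one way a single index.html can click through several screens, using URL fragments and the CSS :target selector. It is not necessarily how Cowork builds the file. The FLOW data, the screen ids, the render_prototype helper, and the ds-card and ds-button class names are all hypothetical; your library's names will differ.

```python
import json
from html import escape

# Hypothetical flow: screen id -> (title, [(button label, target screen id)]).
FLOW = {
    "start": ("Invite a teammate", [("Add email", "confirm")]),
    "confirm": ("Invite dana@example.com?", [("Send invite", "sent"), ("Back", "start")]),
    "sent": ("Invite sent", [("Invite another", "start")]),
}


def render_prototype(flow, first):
    """Return one HTML page with a section per screen, linked by #fragment."""
    sections = []
    for screen_id, (title, actions) in flow.items():
        for _, target in actions:
            if target not in flow:
                raise ValueError(f"{screen_id} links to unknown screen {target}")
        # Assumption: the library styles buttons and cards with these class names.
        links = "".join(
            f'<a class="ds-button" href="#{escape(target)}">{escape(label)}</a>'
            for label, target in actions
        )
        sections.append(
            f'<section class="ds-card" id="{escape(screen_id)}">'
            f"<h1>{escape(title)}</h1>{links}</section>"
        )
    return (
        '<!doctype html>\n<html lang="en">\n<head>\n<meta charset="utf-8">\n'
        "<title>Prototype</title>\n"
        # The page lives in prototype/, so the stylesheet is one level up.
        '<link rel="stylesheet" href="../design-system.css">\n'
        # Hide every screen except the one named in the URL fragment.
        "<style>section:not(:target) { display: none; }</style>\n"
        "</head>\n<body>\n"
        + "\n".join(sections)
        # With no fragment in the URL, open on the first screen.
        + f"\n<script>if (!location.hash) location.hash = {json.dumps(first)};</script>\n"
        + "</body>\n</html>\n"
    )
```

Write render_prototype(FLOW, "start") to prototype/index.html and open it. Because each screen has its own fragment, the browser's Back button steps through the flow too.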

Why this works

Prompt: Limit it to your own materials. No invented UI; everything maps to the real library.

Prompt: Describe what each interaction should do. Clicks move between screens, so users test a flow, not pictures.

Prompt: Ask for realistic sample content. No lorem ipsum; the screens read like the product.

Source: Give it the source files directly. Tokens and CSS ship into the prototype unchanged.
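
You can spot-check the first three points yourself. This is a rough sketch, assuming your components are identified by class names in design-system.css and the screens link to each other with #fragment hrefs. The PrototypeScan and audit names are hypothetical, and the regex only approximates CSS parsing.

```python
import re
from html.parser import HTMLParser


class PrototypeScan(HTMLParser):
    """Collect class names, element ids, and in-page links (hypothetical helper)."""

    def __init__(self):
        super().__init__()
        self.classes, self.ids, self.links = set(), set(), set()

    def handle_starttag(self, tag, attrs):
        attrs = dict(attrs)
        self.classes.update((attrs.get("class") or "").split())
        if attrs.get("id"):
            self.ids.add(attrs["id"])
        href = attrs.get("href") or ""
        if href.startswith("#"):
            self.links.add(href)


def audit(html, css):
    """Report invented classes, dead in-page links, and filler text."""
    css = re.sub(r"/\*.*?\*/", "", css, flags=re.S)  # drop CSS comments
    # Approximation: treat the text before each "{" as a selector list.
    selectors = re.findall(r"([^{}]+)\{", css)
    known = {
        name
        for selector in selectors
        for name in re.findall(r"\.(-?[A-Za-z_][\w-]*)", selector)
    }
    scan = PrototypeScan()
    scan.feed(html)
    scan.close()
    return {
        "unknown_classes": sorted(scan.classes - known),
        # A bare "#" counts as dead: it leads to no screen.
        "dead_links": sorted(h for h in scan.links if h[1:] not in scan.ids),
        "has_lorem_ipsum": "lorem ipsum" in html.lower(),
    }
```

Pass it the text of prototype/index.html and design-system.css. Anything under unknown_classes is a candidate for invented UI, though classes from your own wrapper page will show up there as well.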

Get a better draft

Practice: Add an example to match. Drop an example you like into the folder and Cowork matches its structure and voice.

Practice: Ask it to flag uncertainty. Add "flag anything you're not confident about" so you know where to look first when you review the draft.

Make Cowork work for you

The plugin's /design-handoff is a generic starting point. Once Step 2 produces a build you'd actually put in front of a participant, tell Cowork to write your version of the skill. Layer in your component naming, your data fixtures, your interaction conventions, and the wrapper page your prototypes always sit in. A few minutes of conversation and the skill runs with your standards from then on.

Make what we've done in this task so far into a skill, or edit the /design-handoff skill with my feedback.

Folder: Prototypes

Make it repeatable

Share it as an artifact

A prototype you have to email around goes stale. Ask Cowork to publish it as an artifact so every reviewer and test participant has one link, then re-run the skill (or schedule it) to refresh it.

Publish that prototype as an artifact. Add a small "v2, v3" version stamp in the corner.

Folder: Prototypes / Invite-Flow
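
The stamp only helps if it counts up across rebuilds. A minimal sketch of that logic, assuming the stamp is a single div with a fixed id; the version-stamp id, the inline style, and both function names are hypothetical, and Cowork may mark versions differently.

```python
import re

# Assumption: the stamp is one div with this (hypothetical) id, e.g. "v2".
STAMP = re.compile(r'<div id="version-stamp"[^>]*>v(\d+)</div>')


def next_version(previous_html):
    """Return the previous build's version plus one, or 1 if it has no stamp."""
    match = STAMP.search(previous_html)
    return int(match.group(1)) + 1 if match else 1


def apply_stamp(html, version):
    """Replace any existing stamp with a small one pinned to the bottom-right corner."""
    html = STAMP.sub("", html)
    head, body_close, tail = html.rpartition("</body>")
    if not body_close:
        raise ValueError("no </body> tag to insert the stamp before")
    tag = (
        '<div id="version-stamp" '
        'style="position:fixed;right:8px;bottom:8px;font-size:12px">'
        f"v{version}</div>"
    )
    return head + tag + body_close + tail
```

Read the old prototype/index.html before overwriting it, then write apply_stamp(new_html, next_version(old_html)). If you overwrite first, the count resets to v1.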

Rebuild it on every spec change

When the spec moves, the prototype should follow without anyone asking. Type /schedule in the prompt, or open Scheduled in the Cowork sidebar, and set the customized skill to rebuild each morning from whatever is in the folder.

/schedule Weekdays at 7am, check Prototypes/Invite-Flow for changes and re-run /design-handoff, rebuilding prototype/index.html and bumping the version stamp.

Folder: Prototypes

Scheduled task · Active
Daily prototype rebuild

Each weekday at 7am, checks the project folder for spec or library changes, re-runs /design-handoff, and rebuilds the clickable HTML with a bumped version stamp.

Every weekday at 7am · checks Prototypes/Invite-Flow for changes
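
"Check for changes" can be as simple as hashing the inputs and comparing against the last build. This is a sketch of that idea, not how Cowork's scheduler works internally; the .source-hash file and the three function names are hypothetical.

```python
import hashlib
from pathlib import Path

OUTPUT_DIR = "prototype"     # where index.html is written
STATE_FILE = ".source-hash"  # hypothetical file holding the last build's hash


def fingerprint(folder):
    """Hash the relative path and contents of every input file in the folder."""
    folder = Path(folder)
    digest = hashlib.sha256()
    for path in sorted(folder.rglob("*")):
        relative = path.relative_to(folder)
        # Skip directories and the generated output.
        if not path.is_file() or relative.parts[0] == OUTPUT_DIR:
            continue
        digest.update(relative.as_posix().encode() + b"\0")
        digest.update(hashlib.sha256(path.read_bytes()).digest())
    return digest.hexdigest()


def needs_rebuild(folder):
    """True if nothing was recorded yet or the inputs differ from the last build."""
    state = Path(folder) / OUTPUT_DIR / STATE_FILE
    return not state.exists() or state.read_text() != fingerprint(folder)


def record_build(folder):
    """Store the current fingerprint; call this after a successful rebuild."""
    output = Path(folder) / OUTPUT_DIR
    output.mkdir(exist_ok=True)
    (output / STATE_FILE).write_text(fingerprint(folder))
```

Skipping prototype/ matters because the output sits inside the folder being watched. Without that, every rebuild would look like a change and bump the version stamp the next morning.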

Share with your teammates

Your customized /design-handoff now carries your component map, your data fixtures, and your wrapper page. Share it so any designer on the team can go from spec to clickable build the same way, and concept testing stops waiting on someone who knows how to wire frames by hand.

What changes for early concept testing