Find the cloud cost anomaly

Where the bill jumped, why, and who owns the fix.

10 min · Engineering · Claude Cowork

Set up

Connect your tools

Claude can do more when it works directly with your systems. You control permissions and access.

Add a connector for each tool you want Claude to use.

Snowflake
Query the cost-and-usage tables in the warehouse so the anomaly report runs against the same data Finance sees.
Datadog
Correlate a cost spike with the traffic, deploy, or job that ran in the same window.
GitHub (optional)
Check what merged into the owning service around the date the spend changed.

Set your working folder

Drop the billing CSV, your tag-to-team mapping, and last month's report into one folder, then give Claude access to it in the Claude desktop app. With these files, Claude has the baseline and the ownership map, and it writes the anomaly report back to the same folder. Create a project from the folder so your thresholds and accepted exceptions persist from month to month.

Infra / cloud-cost / 2026-04
aws-cur-2026-04.csv · Apr 28, 2026 · 22 MB
tag-team-map.csv · Feb 3, 2026 · 4 KB
2026-03-anomaly-report.md · Mar 31, 2026 · 9 KB
In Cowork’s chat bar: Infra / cloud-cost / 2026-04
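To see why the billing CSV and the tag map belong together, here is a minimal sketch of joining them into one total per service and team. The column names (service, tag, cost, team), the "unowned" label, the function names, and the sample rows are all hypothetical; a real export has its own, much wider, set of columns.

```python
import csv
import io
from collections import defaultdict
from decimal import Decimal


def load_owners(f):
    """Read the tag-to-team map. Hypothetical columns: tag, team."""
    return {row["tag"]: row["team"] for row in csv.DictReader(f)}


def totals_by_service_and_team(f, owners):
    """Sum cost per (service, team). Hypothetical columns: service, tag, cost."""
    totals = defaultdict(Decimal)
    for row in csv.DictReader(f):
        # Assumption: blank or unmapped tags go into an "unowned" bucket.
        team = owners.get(row["tag"], "unowned")
        totals[(row["service"], team)] += Decimal(row["cost"])
    return dict(totals)


# Made-up sample data standing in for the two CSV files.
owners = load_owners(io.StringIO("tag,team\nsearch,discovery\n"))
bill = io.StringIO(
    "service,tag,cost\n"
    "EC2,search,100.50\n"
    "EC2,search,20.00\n"
    "S3,,5.25\n"
)
totals = totals_by_service_and_team(bill, owners)
print(totals)
```

Keeping an "unowned" bucket means untagged spend shows up as a gap in the map instead of dropping out of the totals.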

The prompt

Copy this into Claude

Compare this month's AWS costs to the trailing three-month average by service and tag:team. Flag any line more than 20% over trend, trace each to the workload or change behind it, and write the cost-anomaly report with an owner and recommended action for every item. Put a one-line summary for the infra channel at the top.

Infra / cloud-cost / 2026-04
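If you want to spot-check the result, the comparison the prompt asks for can be sketched as follows. This is not how Claude necessarily computes it. The function name, the sample numbers, ranking by dollar increase, and flagging spend that has no history are assumptions added for illustration.

```python
from statistics import mean


def flag_anomalies(current, history, threshold=0.20):
    """Flag lines more than `threshold` over the trailing three-month average.

    current: {(service, team): cost} for this month
    history: list of the same dicts, oldest month first
    """
    flagged = []
    for key, cost in current.items():
        # A line missing from a past month counts as zero spend that month.
        baseline = mean(month.get(key, 0) for month in history[-3:])
        if baseline > 0:
            over = (cost - baseline) / baseline
            is_anomaly = over > threshold
        else:
            # Assumption: new spend has no percentage, so flag it outright.
            over = None
            is_anomaly = cost > 0
        if is_anomaly:
            flagged.append({"key": key, "delta": cost - baseline, "over": over})
    # Assumption: rank by dollar increase, largest first.
    return sorted(flagged, key=lambda a: a["delta"], reverse=True)


# Made-up monthly totals.
history = [
    {("EC2", "search"): 100, ("S3", "data"): 50},
    {("EC2", "search"): 110, ("S3", "data"): 50},
    {("EC2", "search"): 90, ("S3", "data"): 50},
]
current = {("EC2", "search"): 135, ("S3", "data"): 55, ("RDS", "ml"): 40}
anomalies = flag_anomalies(current, history)
for a in anomalies:
    print(a)
```

In this sample, EC2 is 35% over its average of 100 and is flagged, S3 is only 10% over and is not, and RDS is flagged because it has no history to compare against.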

Why this works

Prompt

Set the comparison baseline. One month is noise; three months is a baseline.

Prompt

Set the threshold. "More than 20% over" turns a wall of numbers into a short list worth reading.

Prompt

Ask what caused each anomaly. A likely cause and an owning team are what make a finding useful, so each anomaly says where it came from and who to talk to about it.

Source

Include who owns what. Every anomaly has an owner, so the report is a to-do list, not an FYI.
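One simple way to picture "cause plus owner" is to pair each anomaly with the changes that landed just before the spend moved. This is a minimal sketch, assuming a three-day lookback window; the field names, function name, workload names, and events are hypothetical.

```python
from datetime import date, timedelta


def to_action_item(anomaly, events, owners, days=3):
    """Attach an owner and candidate causes to one anomaly."""
    spike = anomaly["date"]
    start = spike - timedelta(days=days)  # assumption: three-day lookback
    candidates = [
        e for e in events
        if e["workload"] == anomaly["workload"] and start <= e["date"] <= spike
    ]
    # The change closest to the spike comes first.
    candidates.sort(key=lambda e: e["date"], reverse=True)
    return {
        "workload": anomaly["workload"],
        "owner": owners.get(anomaly["workload"], "unowned"),
        "likely_causes": [e["what"] for e in candidates],
    }


# Made-up deploys, merges, and jobs.
events = [
    {"workload": "indexer", "date": date(2026, 4, 1), "what": "config tweak"},
    {"workload": "indexer", "date": date(2026, 4, 9), "what": "merged PR"},
    {"workload": "indexer", "date": date(2026, 4, 10), "what": "backfill job"},
    {"workload": "api", "date": date(2026, 4, 10), "what": "deploy"},
]
item = to_action_item(
    {"workload": "indexer", "date": date(2026, 4, 11)},
    events,
    {"indexer": "search"},
)
print(item)
```

A match in time is a lead, not proof, so the owner still confirms which change drove the spend.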

Get a better draft

Practice

Add an example to match. Drop an example you like into the folder and Claude matches your structure and voice.

Practice

Ask it to flag uncertainty. Add "flag anything you're not confident about" so you know where to look first when you review the draft.

Finish it where the file lives

Make Claude work for you

Tell Claude your own rules for this task, such as your tag scheme and the spikes you've already accepted, then save what you've done as a skill of your own. A few minutes of conversation and it runs with your standards from then on.

Make what we've done in this task so far into a skill called /cost-anomalies.

Infra / cloud-cost

Review the skill, and save it if Claude hasn't already.
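When you review the skill, it helps to state accepted spikes as explicit rules. The sketch below shows one possible shape, not the skill's actual format: the cost cap, the expiry date, and every name and value are assumptions.

```python
from datetime import date

# Hypothetical accepted spikes: (service, team) -> cost cap and expiry date.
ACCEPTED = {
    ("EC2", "search"): {"max_cost": 150, "until": date(2026, 6, 30)},
}


def drop_accepted(anomalies, accepted, today):
    """Keep anomalies that no current exception covers."""
    remaining = []
    for a in anomalies:
        rule = accepted.get(a["key"])
        covered = (
            rule is not None
            and today <= rule["until"]         # exception has not expired
            and a["cost"] <= rule["max_cost"]  # spend is within the cap
        )
        if not covered:
            remaining.append(a)
    return remaining


# Made-up flagged lines.
flagged = [
    {"key": ("EC2", "search"), "cost": 135},
    {"key": ("RDS", "ml"), "cost": 40},
]
remaining = drop_accepted(flagged, ACCEPTED, date(2026, 5, 4))
print(remaining)
```

The cap and expiry keep an exception from hiding a line forever: it comes back if the spend keeps growing or the date passes.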

Make it repeatable

Run it when the bill closes

The report should be waiting before anyone opens the console. Ask Claude to set up a scheduled task, or open Scheduled in the sidebar, so /cost-anomalies runs against each new export on the first Monday after it lands in the folder.

Set up a scheduled task for every Monday at 7am: if a new month's billing export is in Infra/cloud-cost, run /cost-anomalies against it, write the anomaly report to that month's folder, and put the one-line summary for the infra channel at the top.

Infra / cloud-cost
Scheduled task · Active
Monthly cloud-cost anomaly report

Runs /cost-anomalies on the closed month, writes the ranked anomaly report to the dated folder, and puts the one-line summary for the infra channel at the top.

Every Monday at 7:00am

To use a folder on your computer during a scheduled task, keep your computer on and awake with the Claude desktop app open so Claude can access it.
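The task runs weekly but should act only once per month. The "is there a new export?" check can be sketched as below, assuming every month follows the folder and file naming shown earlier and that a month counts as new until its own report exists. The function name is hypothetical.

```python
import tempfile
from pathlib import Path


def months_needing_report(root):
    """List month folders that have an export but no report for that month."""
    pending = []
    for folder in sorted(Path(root).iterdir()):
        if not folder.is_dir():
            continue
        month = folder.name  # assumption: folders are named like 2026-04
        export = folder / f"aws-cur-{month}.csv"
        report = folder / f"{month}-anomaly-report.md"
        if export.exists() and not report.exists():
            pending.append(month)
    return pending


# Demo in a temporary directory with empty placeholder files.
with tempfile.TemporaryDirectory() as root:
    layout = {
        "2026-03": ["aws-cur-2026-03.csv", "2026-03-anomaly-report.md"],
        "2026-04": ["aws-cur-2026-04.csv", "2026-03-anomaly-report.md"],
    }
    for month, names in layout.items():
        (Path(root) / month).mkdir()
        for name in names:
            (Path(root) / month / name).touch()
    pending = months_needing_report(root)

print(pending)  # ['2026-04']
```

Matching the report name to the folder's month matters because last month's report also sits in the folder and should not count as this month's.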

Share with your teammates

Your /cost-anomalies skill now knows your tag scheme, your threshold, and the spikes you've already accepted. Share it so any infra engineer can run the same analysis mid-month when something looks off.

What changes for the bill review