1. Describe the task
Comparing vendor proposals means reading through multiple PDFs, tracking different pricing structures, separating what's included from what's an add-on, and catching differences in contract terms buried in the fine print. Claude reads all the proposals, extracts the details you need to decide, and creates a comparison spreadsheet.
Upload your vendor proposals and tell Claude what matters for your decision. Claude identifies pricing structures, highlights meaningful differences, and flags terms that need attention.
I'm evaluating three payroll providers and need to decide by Friday. I've uploaded proposals from PayFlow Pro, TeamSync HR, and WorkForce Central.
Extract and compare base monthly costs and fees, onboarding timelines, contract lengths and terms, key feature differences, and support options. Create a comparison spreadsheet that shows everything side by side. Make it easy to scan: I need to present this to our CFO, and we need to make a decision fast. Flag anything important I should know: hidden fees, concerning contract terms, major feature gaps.
This spreadsheet should be extremely well-designed. Think: professional not playful, expert-grade execution, and surgical precision and craft.
2. Give Claude context
Provide the vendor proposals you received so Claude can compare their pricing, features, and contract terms.
Required context
Click the (+) button in the chat to upload files, or drag them directly into the conversation. Claude can work with a variety of formats and types of data, so you don’t need to organize or clean up the documents first.
3. What Claude creates
Claude reads each proposal completely, extracts pricing and terms, identifies differences that matter for your decision, and creates a comparison spreadsheet.
I've analyzed all three payroll proposals. Here's what you need to know:
[View your vendor comparison spreadsheet]
The spreadsheet has four tabs:
- Pricing Comparison: Monthly costs broken down by component, annual total with first-year costs including onboarding, and cost per employee calculated for easy scaling analysis.
- Features Matrix: Side-by-side comparison of what's included versus paid add-ons. PayFlow Pro includes benefits admin in base price; TeamSync HR charges $5/employee extra. WorkForce Central bundles time tracking; others charge separately.
- Contract Terms: Length (PayFlow Pro: month-to-month, TeamSync HR: 12 months, WorkForce Central: 24 months), cancellation notice requirements, penalties for early termination, and price lock guarantees.
- Integration & Support: QuickBooks integration (all three supported), Slack integration (only TeamSync HR native, others via Zapier), support hours, and whether you get a dedicated rep.
Red flags to discuss:
- WorkForce's 24-month contract with 90-day cancellation notice—you're locked in for 2+ years
- TeamSync’s implementation fee is $500, buried on page 8 of their proposal
- PayFlow Pro’s benefits admin requires 5+ employees; you're at 20 so you qualify, but worth noting
My recommendation based purely on the numbers: If you value flexibility, PayFlow Pro gives you month-to-month with solid features. If you're certain you're scaling past 30 employees this year, WorkForce Central's flat rate becomes attractive. TeamSync HR is most expensive but has the tightest Slack integration if that workflow matters to your team.
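If you want to spot-check the first-year totals in the Pricing Comparison tab, the arithmetic is short. Here is a minimal sketch in Python. The $500 implementation fee and the 20-person headcount come from the example response. The $40 base fee, the $8 per-employee rate, and the function name are hypothetical placeholders to swap for the figures in your own proposals.

```python
def first_year_cost(headcount, base_monthly, per_employee_monthly,
                    addon_per_employee_monthly=0, one_time_fees=0):
    """Hypothetical helper: 12 months of recurring charges plus one-time fees."""
    monthly = base_monthly + headcount * (
        per_employee_monthly + addon_per_employee_monthly
    )
    return 12 * monthly + one_time_fees


HEADCOUNT = 20
BASE_MONTHLY = 40  # hypothetical placeholder
PER_EMPLOYEE = 8   # hypothetical placeholder

# Headline price only: no add-ons, no one-time fees.
headline = first_year_cost(HEADCOUNT, BASE_MONTHLY, PER_EMPLOYEE)

# All-in price: the $500 fee.
all_in = first_year_cost(HEADCOUNT, BASE_MONTHLY, PER_EMPLOYEE,
                         one_time_fees=500)

print(headline)            # 2400
print(all_in)              # 2900
print(all_in / HEADCOUNT)  # 145.0 per employee for the first year
```

With these placeholder prices, the implementation fee raises the first-year total by $500, which is why it pays to compare all-in totals rather than headline rates.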
4. Follow-up prompts
Continue the conversation with Claude to refine, expand, or explore further.
Draft the decision memo from the analysis
Claude synthesizes the comparison data into a recommendation document you can share with your CFO or team. This saves you from writing up the analysis by hand and helps you communicate the trade-offs clearly.
Write a memo recommending which vendor we should choose. Include the cost comparison, why this vendor fits our needs better than the alternatives, what we're giving up by not choosing the others, and what we need to negotiate before signing. Make it professionally formatted and include visual elements like tables or charts, if needed.
Create questions for vendor calls after reviewing the comparison
Ask Claude to spot unclear terms, missing information, and potential concerns in the proposals. Then turn those findings into a prep document for your vendor meetings so you can negotiate better terms or clarify what matters before signing.
I'm meeting with each vendor this week. Based on what you found in the proposals, what questions should I ask? Focus on the unclear terms, the add-on costs, and anything that needs clarification before we commit.
Calculate costs for your business
Claude can extract pricing data from the vendor proposals and use it to build financial models that project your costs as the business scales.
At what team size does WorkForce's flat rate become cheaper than TeamSync's per-employee model? Show me the breakeven point and create a chart showing total cost as we scale from 20 to 50 employees.
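To verify the breakeven point Claude reports, you can run the numbers yourself. This is a rough sketch, assuming the per-employee plan is a base fee plus a fixed monthly rate per person, the flat plan has no headcount tiers, and one-time fees are left out. All three prices and both function names are hypothetical, not figures from the proposals.

```python
def per_employee_cost(headcount, base_fee, rate):
    """Hypothetical helper: monthly cost of a base-plus-per-employee plan."""
    return base_fee + rate * headcount


def breakeven_headcount(flat_fee, base_fee, rate):
    """Smallest team size (at least 1) where the flat fee is strictly cheaper."""
    if rate <= 0:
        raise ValueError("rate must be positive")
    # Solve flat_fee < base_fee + rate * n for the smallest whole number n.
    return max(1, int((flat_fee - base_fee) // rate) + 1)


# Hypothetical monthly prices; replace them with the quoted amounts.
FLAT_FEE, BASE_FEE, RATE = 420, 50, 12

print(breakeven_headcount(FLAT_FEE, BASE_FEE, RATE))  # 31

# Monthly cost of each plan from 20 to 50 employees, in steps of 10.
for n in range(20, 51, 10):
    print(n, per_employee_cost(n, BASE_FEE, RATE), FLAT_FEE)
```

With these placeholder prices, the per-employee plan costs $410 a month at 30 people and $422 at 31, so the $420 flat rate wins from 31 onward. If a proposal has volume discounts or headcount tiers, this single formula no longer applies, and you would compare the two plans at each team size instead.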
5. Tricks, tips, and troubleshooting
Download the actual spreadsheet
The chat preview shows basic structure, but the Excel file has proper formatting, color-coding for easy scanning, and notes in cells highlighting concerns. Open the file to see the complete comparison.
Use specific design language
The example prompt sets specific design standards like "expert-grade execution" and "surgical precision and craft." These cues push Claude toward a more polished result than its default output.
6. Ready to try for yourself?
Claude reads unstructured documents, extracts what matters for your decision, and creates structured comparisons you can use immediately. Upload any set of competing proposals (software vendors, insurance quotes, contractor bids) and get clear analysis to inform your decision.