Compare products across sites

Claude in Chrome reads the specs from multiple product pages you have open, normalizes the data, and creates a comparison table in a Google Doc. You stop tab-switching and start deciding.

15 min · Personal · Claude in Chrome

1. Describe the task

You've got four browser tabs open with different laptops (or TVs, or vacuums, or whatever you're comparing). Each site shows specs differently: one says "RAM," another says "Memory," and a third buries it in a collapsible section. You're switching back and forth, trying to remember which one had better battery life. Claude in Chrome can read each product page, pull the specs, normalize the labels, and build a comparison table in Google Docs.

Open the product pages you want to compare. Tell Claude which specs matter to you, and it handles the rest.

I'm trying to decide between a few laptops and I have the product pages open in different tabs. Can you look at each one, pull out the specs, and put them in a Google Doc so I can compare them side by side?

I care most about: processor, RAM, storage, screen size, battery life, and weight. Let me know which one wins on each category.

2. Give Claude context

Claude reads directly from the product pages you have open. It switches between tabs to extract the specs, then creates a comparison table with everything normalized into consistent columns.
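You don't need any code for this, but a small sketch can show what "normalized into consistent columns" means: labels that name the same spec are mapped to one column. This is an illustration, not how Claude works internally. The alias map, the `normalize_specs` helper, and the "CPU" label are hypothetical; only the "RAM" versus "Memory" mismatch and the Dell values come from this walkthrough.

```python
# Hypothetical alias map (assumption): lowercase site label -> table column.
LABEL_ALIASES = {
    "ram": "RAM",
    "memory": "RAM",
    "processor": "Processor",
    "cpu": "Processor",
    "battery": "Battery",
    "battery life": "Battery",
}


def normalize_specs(raw_specs, wanted):
    """Hypothetical helper: map one page's labels onto the wanted columns."""
    row = {}
    for label, value in raw_specs.items():
        column = LABEL_ALIASES.get(label.strip().lower())
        # Skip labels that are unknown or that were not asked for.
        if column in wanted:
            row[column] = value
    # Every row gets the same columns; specs not found on the page are None.
    return {column: row.get(column) for column in wanted}


# The "CPU" label is an assumption for illustration.
dell_page = {"Memory": "16 GB", "CPU": "Intel i7-13700H"}
dell_row = normalize_specs(dell_page, ["Processor", "RAM", "Battery"])
print(dell_row)
# {'Processor': 'Intel i7-13700H', 'RAM': '16 GB', 'Battery': None}
```

Keeping an empty cell for a missing spec, rather than dropping the column, makes gaps visible when the rows sit side by side.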

Required context

Tell Claude which products you want to compare, or open the product pages in separate browser tabs. Log in to Google Docs so Claude can draft the comparison there. Claude navigates between tabs on its own; you just need everything accessible in your browser.

If you're comparing several products, tell Claude upfront which specs matter most. Otherwise, it will pull everything it finds, which can make the table wider than you need.

3. What Claude creates

Claude extracts the specs from each tab, drafts a comparison doc that highlights which product wins each category, and gives a quick recommendation.

4 Laptops Compared

Comparison doc created

I found these products across your open tabs:

  • Dell XPS 15 (dell.com) — $1,499
  • MacBook Pro 14" (apple.com) — $1,999
  • Lenovo ThinkPad X1 Carbon (lenovo.com) — $1,649
  • HP Spectre x360 (hp.com) — $1,399

Spec Comparison

Here's the comparison based on the specs you care about:

Price
- Dell XPS 15: $1,499
- MacBook Pro 14": $1,999
- ThinkPad X1: $1,649
- HP Spectre: $1,399
- Winner: HP Spectre

Processor
- Dell XPS 15: Intel i7-13700H
- MacBook Pro 14": Apple M3 Pro
- ThinkPad X1: Intel i7-1365U
- HP Spectre: Intel i7-1360P
- Winner: MacBook (M3 Pro)

RAM
- Dell XPS 15: 16 GB
- MacBook Pro 14": 18 GB
- ThinkPad X1: 16 GB
- HP Spectre: 16 GB
- Winner: MacBook (18 GB)

Storage
- Dell XPS 15: 512 GB SSD
- MacBook Pro 14": 512 GB SSD
- ThinkPad X1: 512 GB SSD
- HP Spectre: 1 TB SSD
- Winner: HP Spectre (1 TB)

Screen
- Dell XPS 15: 15.6" OLED
- MacBook Pro 14": 14.2" Liquid Retina
- ThinkPad X1: 14" IPS
- HP Spectre: 13.5" OLED
- Winner: Dell (15.6" OLED)

Battery
- Dell XPS 15: 13 hours
- MacBook Pro 14": 17 hours
- ThinkPad X1: 15 hours
- HP Spectre: 12 hours
- Winner: MacBook (17 hrs)

Weight
- Dell XPS 15: 4.2 lbs
- MacBook Pro 14": 3.4 lbs
- ThinkPad X1: 2.48 lbs
- HP Spectre: 3.01 lbs
- Winner: ThinkPad (2.48 lbs)
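For the numeric categories above, picking a winner comes down to one rule per row: lower is better for price and weight, higher is better for the rest. A minimal sketch of that rule, using the figures from the comparison. The `winners` helper is hypothetical, 1 TB is assumed to be 1000 GB, and the screen row compares size only. Processor is left out because a model name can't be ranked as a single number.

```python
# Figures copied from the comparison; storage assumes 1 TB = 1000 GB.
SPECS = {
    "Price ($)": {"Dell": 1499, "MacBook": 1999, "ThinkPad": 1649, "HP": 1399},
    "RAM (GB)": {"Dell": 16, "MacBook": 18, "ThinkPad": 16, "HP": 16},
    "Storage (GB)": {"Dell": 512, "MacBook": 512, "ThinkPad": 512, "HP": 1000},
    "Screen (in)": {"Dell": 15.6, "MacBook": 14.2, "ThinkPad": 14.0, "HP": 13.5},
    "Battery (h)": {"Dell": 13, "MacBook": 17, "ThinkPad": 15, "HP": 12},
    "Weight (lbs)": {"Dell": 4.2, "MacBook": 3.4, "ThinkPad": 2.48, "HP": 3.01},
}

# Categories where the smallest value wins; all others favor the largest.
LOWER_IS_BETTER = {"Price ($)", "Weight (lbs)"}


def winners(category):
    """Hypothetical helper: return every product tied for the best value."""
    values = SPECS[category]
    pick = min if category in LOWER_IS_BETTER else max
    best = pick(values.values())
    return [name for name, value in values.items() if value == best]


for category in SPECS:
    print(f"{category}: {', '.join(winners(category))}")
```

Returning a list instead of a single name means a tie shows up as a tie rather than going to whichever product was listed first.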

Quick Notes

  • Lenovo listed battery as "up to 15 hours" and HP said "12 hrs mixed use"—I normalized both to comparable estimates
  • Dell's page said "Memory" instead of RAM; HP buried it in the "Tech Specs" accordion
  • The Intel laptops have upgradeable RAM (user-accessible slots); the MacBook's 18GB is soldered and fixed
  • The ThinkPad keyboard is consistently rated best-in-class if you type a lot—worth considering beyond just specs
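The battery note above shows that values need normalizing as well as labels. One possible way to do it, as a rough sketch rather than Claude's actual method: pull out the number of hours and remember whether the claim was a best case. The `parse_battery` helper and its pattern are hypothetical and assume English text that gives battery life in hours.

```python
import re

# Assumed pattern: a number followed by "hour", "hours", "hr", or "hrs".
HOURS = re.compile(r"(\d+(?:\.\d+)?)\s*(?:hours?|hrs?)\b", re.IGNORECASE)


def parse_battery(text):
    """Hypothetical helper: return (hours, is_best_case), or None if no match."""
    match = HOURS.search(text)
    if match is None:
        return None
    # "up to" marks a best-case figure, so flag it alongside the number.
    return float(match.group(1)), "up to" in text.lower()


print(parse_battery("up to 15 hours"))    # (15.0, True)
print(parse_battery("12 hrs mixed use"))  # (12.0, False)
```

Matching the units doesn't make the tests behind the numbers equivalent, so the best-case flag is worth keeping next to the value.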

I've created the comparison in a Google Doc with the winner in each row highlighted.

Bottom Line

The MacBook wins the most categories (processor, RAM, battery) but costs $350–600 more than the others.

  • If portability is your priority: The ThinkPad is the clear choice—it's nearly 1 lb lighter and $350 less than the MacBook.
  • If you want the best performance and battery regardless of price: The MacBook is hard to beat.

I can also pull real-world battery tests from reviews if you want—manufacturer claims are often optimistic.
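It's worth spot-checking the arithmetic in a summary like this before you buy. A minimal sketch that recomputes the price and weight gaps from the sample figures; the variable names are made up for illustration.

```python
# Prices (USD) and weights (lbs) copied from the sample comparison.
prices = {"Dell": 1499, "MacBook": 1999, "ThinkPad": 1649, "HP": 1399}
weights = {"MacBook": 3.4, "ThinkPad": 2.48}

# How much more the MacBook costs than each alternative.
price_gaps = {
    name: prices["MacBook"] - price
    for name, price in prices.items()
    if name != "MacBook"
}

# How much lighter the ThinkPad is, rounded to hide floating-point noise.
weight_gap = round(weights["MacBook"] - weights["ThinkPad"], 2)

print(price_gaps)  # {'Dell': 500, 'ThinkPad': 350, 'HP': 600}
print(weight_gap)  # 0.92
```

The gaps run from $350 to $600, and 0.92 lb matches "nearly 1 lb lighter."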

4. Follow-up prompts

Continue the conversation with Claude to refine, expand, or explore further.

Add another option

Expand your comparison as you find more candidates. Claude adds new products to the existing doc without starting over.

I just found one more laptop option. Can you add it to the doc and update the comparison?

Check reviews for the top pick

Before deciding, see what actual buyers say. Claude can scan reviews and summarize common praise and complaints.

The MacBook looks like it has the best specs, but what are people saying about it? Can you check reviews and tell me if there are any common complaints I should know about?

Find the best price

Once you've picked a winner, Claude can check multiple retailers to find the lowest current price.

I think I want the MacBook Pro. Can you check a few sites and find where it's cheapest right now?

5. Tricks, tips, and troubleshooting

Drag tabs into Claude's tab group

If you already have product pages open, you can drag those tabs into Claude's designated tab group. A banner highlights the group of tabs Claude is active in. Claude can read and work across all tabs in the group simultaneously, so you don't need to switch between them.

Whether Claude asks for permission before visiting new sites depends on your permission mode. You can grant site-level permissions for websites you trust so Claude can work on those domains without repeated approvals.

Save your comparison template as a skill

If you research products regularly, ask Claude to save your workflow as a skill. The next time you're comparing options, type "/" and select the skill, and Claude will follow the same directions. If you still have the classic side panel, click the shortcut icon below a previous prompt to save it as a shortcut instead.

6. Ready to try for yourself?

Claude in Chrome is available to all paid plan subscribers. Install the extension, describe the products you're comparing or open their pages, and ask Claude to build your comparison.