Competitive teardown and positioning gaps

Where you win, where you're exposed, what they shipped.

10 min · Product · Claude Cowork

Set up

Try a plugin

The Product Management plugin ships with /competitive-brief and other market-analysis skills as a starting point, already structured to build a matrix and score gaps. If your admin manages plugins and it's not available yet, skip this step. The prompt below works without it.

Product Management: Write feature specs, plan roadmaps, and synthesize user research faster. Keep stakeholders updated and stay ahead of the competitive landscape.
/competitive-brief: Create a competitive analysis brief for one or more competitors or a feature area.
/roadmap-update: Update, create, or reprioritize your product roadmap.

Connect your tools

Claude can do more when it works directly with your systems. You control permissions and access.

Add a connector for each tool you want Claude to use.

Set your working folder

Drag the files you'll use (your product overview doc, last quarter's positioning one-pager, any competitor screenshots or pricing PDFs you've already collected) into one folder on your machine, then point Claude at it. Claude reads from it and writes the matrix and gap brief back to it. If you refresh this every quarter, create a project from that folder so your competitor list, instructions, and memory stay attached.

Product / competitive / q2

File                                     Date            Size
our-product-overview.docx                Apr 4, 2026     96 KB
positioning-one-pager-q1.pdf             Jan 12, 2026    412 KB
acme-pricing-apr.png (optional)          Apr 18, 2026    388 KB
northwind-onboarding-01.png (optional)   Apr 18, 2026    356 KB

In Cowork’s chat bar: Product / competitive / q2

The prompt

Copy this into Claude

Build a competitive teardown of Acme and Northwind against us. Browse their product, docs, changelog, pricing page, and recent reviews, and produce a feature and positioning matrix. Call out where we clearly win, where we're exposed, and everything they shipped last quarter that we haven't answered.

Working folder: Product / competitive / q2
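
To make "where we clearly win" and "where we're exposed" concrete, here is a minimal sketch of one way to read a finished matrix. The feature names, the 0 to 2 scoring scale, the scores, and the classify helper are all hypothetical; they are not how /competitive-brief scores gaps, just one plausible rule.

```python
# Assumed scale: 0 = missing, 1 = partial, 2 = strong.
# Features and scores are made up for illustration, not research findings.
MATRIX = {
    "SSO": {"us": 2, "Acme": 1, "Northwind": 0},
    "Usage-based pricing": {"us": 0, "Acme": 2, "Northwind": 1},
    "Guided onboarding": {"us": 1, "Acme": 1, "Northwind": 0},
}


def classify(matrix):
    """Hypothetical helper: label each row against the strongest competitor."""
    verdicts = {}
    for feature, scores in matrix.items():
        ours = scores["us"]
        # Compare with the best rival score in the row, not the average.
        best_rival = max(s for name, s in scores.items() if name != "us")
        if ours > best_rival:
            verdicts[feature] = "win"
        elif ours < best_rival:
            verdicts[feature] = "exposed"
        else:
            verdicts[feature] = "parity"
    return verdicts


for feature, verdict in classify(MATRIX).items():
    print(f"{feature}: {verdict}")
```

Comparing against the strongest competitor keeps the rule strict: a row counts as a win only if you beat everyone in it, and a single stronger rival is enough to mark it exposed.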

Why this works

Prompt

Name the competitors, not the category. Two or three named products keep the research targeted and the matrix readable; "the market" turns into a survey nobody finishes.

Source

List the sources to browse. "Product, docs, changelog, pricing page, and recent reviews" sets the research scope so the teardown covers what they ship, what they charge, and what customers actually say.

Source

Use internal sources, not your website. "Our docs and Figma" means your column in the matrix reflects what you've actually built and designed, not what marketing says on the website.

Prompt

Ask what still needs a response. "Everything they shipped last quarter that we haven't answered" turns the changelog into a backlog conversation, separate from the evergreen positioning.
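
The "shipped last quarter that we haven't answered" request boils down to two filters: a date window and a check against what you already cover. A minimal sketch, assuming changelog entries have been collected as records; the entries, dates, field names, and the unanswered helper are hypothetical.

```python
from datetime import date

# Hypothetical competitor changelog entries, for illustration only.
SHIPPED = [
    {"who": "Acme", "feature": "Audit log export", "on": date(2026, 2, 10)},
    {"who": "Northwind", "feature": "SSO", "on": date(2026, 3, 5)},
    {"who": "Acme", "feature": "Dark mode", "on": date(2025, 11, 20)},
]

# Assumed: features we have built or designed, stored in lowercase.
OURS = {"sso"}


def unanswered(shipped, ours, start, end):
    """Hypothetical helper: entries in [start, end) that we do not cover."""
    return [
        entry
        for entry in shipped
        if start <= entry["on"] < end and entry["feature"].lower() not in ours
    ]


# Working in Q2, "last quarter" is January through March.
for entry in unanswered(SHIPPED, OURS, date(2026, 1, 1), date(2026, 4, 1)):
    print(f"{entry['who']}: {entry['feature']}")
```

Exact name matching is the weak point of this sketch: competitors rarely call a feature what you call it, so review the list by hand before it becomes backlog.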

Get a better draft

Practice

Add an example to match. Drop a past brief you like into the folder and Claude matches its structure and voice.

Practice

Ask it to flag uncertainty. Add "flag anything you're not confident about" so you know where to look first when you review the draft.

Make Claude work for you

A plugin skill is a starting point. Customize it with your own practices and expertise, or save what you've done as a skill of your own. A few minutes of conversation and it runs with your standards from then on.

Make what we've done in this task so far into a skill, or edit the /competitive-brief skill with my feedback.

Working folder: Product / competitive

Make it repeatable

Refresh it every quarter

Competitors keep shipping after you've looked. Ask Claude to set up a scheduled task, or open Scheduled in the sidebar. The task checks weekly, and when a new quarter folder appears, the customized skill re-browses the competitor set and rewrites the matrix.

Set up a scheduled task for every Monday at 9am: if a new quarter folder exists under Product/competitive, run /competitive-brief, write the matrix and gap brief there, and post a one-line summary of new exposed cells.

Working folder: Product / competitive

Scheduled task (Active): Quarterly competitive teardown

Runs /competitive-brief against the standing competitor set and writes the refreshed matrix and unanswered-ships list to the quarter's folder.

Every Monday at 9:00am
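
The weekly check depends on two definitions worth agreeing on: what makes a quarter folder "new", and what makes an exposed cell "new". A minimal sketch, assuming folders are named q1 to q4 and a folder is new until it holds a matrix file; the file name matrix.md and both helper functions are hypothetical, not how the scheduled task is implemented.

```python
import re
import tempfile
from pathlib import Path

QUARTER = re.compile(r"q[1-4]")  # assumed folder naming, as in q2
MATRIX_FILE = "matrix.md"        # hypothetical output file name


def pending_quarters(root):
    """Hypothetical helper: quarter folders that have no matrix yet."""
    return sorted(
        p.name
        for p in Path(root).iterdir()
        if p.is_dir()
        and QUARTER.fullmatch(p.name)
        and not (p / MATRIX_FILE).exists()
    )


def summarize(previous, current):
    """Hypothetical helper: one line listing cells exposed now but not before."""
    new = sorted(set(current) - set(previous))
    if not new:
        return "No new exposed cells."
    return f"{len(new)} new exposed: " + ", ".join(new)


# Demo in a throwaway folder: q2 already has a matrix, q3 does not.
with tempfile.TemporaryDirectory() as tmp:
    (Path(tmp) / "q2").mkdir()
    (Path(tmp) / "q2" / MATRIX_FILE).write_text("done")
    (Path(tmp) / "q3").mkdir()
    print(pending_quarters(tmp))

print(summarize(["Pricing"], ["Pricing", "Audit log export"]))
```

Under this definition the check is safe to repeat: once the matrix is written, later Mondays find nothing pending and skip the run.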

Share with your teammates

Your customized /competitive-brief now carries your competitor set, your matrix taxonomy, and your scoring language. Share it so PMs, marketers, and sellers all read the market against the same grid, and the "where are we exposed" conversation starts from one source of truth.

Going forward