Build the competitive comparison doc

Claude reads competitor materials against your positioning, writes a win/lose/draw verdict for each feature, and outputs a sales deck and an Excel matrix.

10 min · Marketing · Claude Cowork

Set up

Try a plugin

The Marketing plugin ships with /competitive-brief as a starting point, already structured to read a competitor's public materials against your positioning and write the comparison brief. If your admin manages plugins and it's not available yet, skip this step. The prompt below works without it.

Marketing: Skills to draft content, plan campaigns, hold brand voice, and report on performance
/competitive-brief: Read competitor materials against your positioning and write the comparison brief
/campaign-plan: Draft the campaign brief from a goal

Connect your tools

Claude can do more when it works directly with your systems instead of relying on files you copy over. You control permissions and access.

Add a connector for each tool you want Claude to use.

Google Drive: Your positioning doc, messaging framework, and the last comparison deck so the new one matches.
Slack: The #competitive channel where the question came in, and where the answer goes back.
HubSpot (optional): Win/loss notes and deal context so the comparison reflects what actually closes.

Set your working folder

Drag the files you'll use (the competitor's pricing page PDF, their datasheet, your positioning doc, last quarter's comparison deck) into one folder on your machine, then give Claude access to it in the Claude desktop app. Claude reads from it and writes the deck and the Excel matrix back to it. If you track this competitor every quarter, create a project from that folder so the sources and instructions stay attached.

Competitive / Acme
File                     Date            Size
acme-pricing-page.pdf    Apr 28, 2026    312 KB
acme-datasheet.pdf       Apr 28, 2026    1.1 MB
positioning-v7.docx      Apr 12, 2026    88 KB
comparison-Q1.pptx       Jan 30, 2026    2.3 MB

In Cowork’s chat bar: Competitive / Acme

The prompt

Copy this into Claude

Here's the competitor's site, pricing page, and recent announcements, plus our positioning doc. Build a structured comparison: where we win, where they win, and where it's a draw. Output a PowerPoint deck for sales and an Excel workbook with the feature-by-feature matrix.

Why this works

Prompt

Ask for a verdict, not a list. "Where we win, where they win, where it's a draw" forces a position on every row instead of a neutral feature dump.
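
If you want to check that a finished matrix really takes a position on every row, here is a minimal sketch. It is not part of the Claude workflow; the column names, the sample rows, and the missing_verdict helper are all hypothetical.

```python
# Assumption: column names and sample rows are hypothetical placeholders.
VERDICTS = {"win", "lose", "draw"}

matrix = [
    {"feature": "Feature A", "verdict": "Win"},
    {"feature": "Feature B", "verdict": "lose"},
    {"feature": "Feature C", "verdict": "both support it"},  # neutral, no position
]


def missing_verdict(rows):
    """Return the features whose verdict is not win, lose, or draw."""
    return [
        row["feature"]
        for row in rows
        # Ignore case and stray spaces; a missing cell counts as no verdict.
        if row.get("verdict", "").strip().lower() not in VERDICTS
    ]


print(missing_verdict(matrix))  # ['Feature C']
```

Any feature it returns is a row to send back for a verdict.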

Prompt

Name both output formats. The deck is what sales presents. The Excel matrix is what they filter when a prospect asks about one specific feature.
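
One way to picture the split is as two views of the same rows: grouped by verdict for the deck, filtered by feature for the matrix. This is a rough sketch with hypothetical rows and helper names, not how Claude builds either file.

```python
from collections import defaultdict

# Assumption: these rows and column names are made up for illustration.
rows = [
    {"feature": "Single sign-on", "verdict": "win"},
    {"feature": "Entry price", "verdict": "lose"},
    {"feature": "Audit logs", "verdict": "win"},
]


def deck_view(rows):
    """Group feature names by verdict, as a deck's sections might."""
    groups = defaultdict(list)
    for row in rows:
        groups[row["verdict"]].append(row["feature"])
    return dict(groups)


def matrix_view(rows, keyword):
    """Keep rows whose feature name contains the keyword, ignoring case."""
    return [row for row in rows if keyword.lower() in row["feature"].lower()]


print(deck_view(rows))
print(matrix_view(rows, "price"))
```

Because both views come from one set of rows, the slide and the spreadsheet give the same answer for the same feature.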

Source

Anchor to your positioning. Including your own positioning doc means the "where we win" rows use your language, not the competitor's framing.

Source

Use their public materials. Pricing pages and datasheets are what prospects see, so comparing against them keeps the deck defensible in front of a customer.

Get a better draft

Practice

Add the audience. Say "for an enterprise security buyer" or "for a mid-market ops lead" and the win/lose framing shifts to what that buyer cares about.
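
A simplified way to think about that shift: rank the same features by how much each buyer cares. The features, weights, and rank_for helper in this sketch are hypothetical, not data from any real comparison.

```python
# Assumption: features and weights are invented for illustration only.
features = ["Entry price", "Audit logs", "Setup time"]

priorities = {
    "enterprise security buyer": {"Audit logs": 3, "Setup time": 1},
    "mid-market ops lead": {"Setup time": 3, "Entry price": 2},
}


def rank_for(audience, features):
    """Order features by the audience's weight, highest first (unlisted = 0)."""
    weights = priorities[audience]
    return sorted(features, key=lambda name: weights.get(name, 0), reverse=True)


print(rank_for("enterprise security buyer", features))
# ['Audit logs', 'Setup time', 'Entry price']
print(rank_for("mid-market ops lead", features))
# ['Setup time', 'Entry price', 'Audit logs']
```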

Practice

Add your last deck as the template. Drop last quarter's comparison into the folder and Claude matches the slide structure and tone.

Make Claude work for you

Tell Claude your own rules for this task, such as your deck template and your matrix columns, then save what you've done as a skill of your own. It takes a few minutes of conversation, and the skill applies your standards from then on.

Make what we've done in this task so far into a skill called /competitor-comparison.

Review the skill, and save it if Claude hasn't already.

Make it repeatable

Run it on a schedule

Competitors ship and reprice without telling you. Ask Claude to set up a scheduled task, or open Scheduled in the sidebar to create one. On each run, /competitor-comparison re-reads their public pages, refreshes the matrix, and flags what changed since last time.

Set up a scheduled task for the 1st of each month: run /competitor-comparison against the competitor's public pages and the sources in this folder, refresh the Excel matrix, and draft a summary of what changed for me to post to #competitive.

Scheduled task (Active): Monthly competitor refresh

Runs /competitor-comparison against the competitor's public pages and the sources in this folder, refreshes the Excel matrix, and drafts a summary of what changed for you to post to #competitive.

Every 1st of the month

To use a folder on your computer during a scheduled task, keep your computer on and awake with the Claude desktop app open so Claude can access it.
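
Flagging what changed since last time can be thought of as comparing two snapshots of the matrix. A minimal sketch, assuming each snapshot maps a feature to its verdict; the sample data and the diff_matrix helper are hypothetical and don't describe how the skill works internally.

```python
# Assumption: both snapshots are made-up {feature: verdict} mappings.
last_month = {"Feature A": "win", "Feature B": "draw", "Feature C": "lose"}
this_month = {"Feature A": "win", "Feature B": "lose", "Feature D": "draw"}


def diff_matrix(old, new):
    """Report added rows, removed rows, and rows whose verdict flipped."""
    shared = sorted(old.keys() & new.keys())
    return {
        "added": sorted(new.keys() - old.keys()),
        "removed": sorted(old.keys() - new.keys()),
        # Each changed entry holds (previous verdict, current verdict).
        "changed": {f: (old[f], new[f]) for f in shared if old[f] != new[f]},
    }


print(diff_matrix(last_month, this_month))
```

The changed group is likely the part to lead with in #competitive, since a flipped verdict affects what sales says on the next call.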

Share with your teammates

Your /competitor-comparison skill now carries your positioning, your deck template, and your matrix columns. Share it so product marketing (PMM), sales enablement, and the field answer the same competitor question the same way.

Going forward