Contract redlining

A clause-by-clause green/yellow/red (G/Y/R) review, with redlines you can send back.

15 min | Legal | Claude Cowork

Set up

Try a plugin

The Commercial Legal plugin ships with /review and other commercial-contracting skills as a starting point, already structured to walk an agreement against your playbook, flag the deviations, and draft the redlines. It's one of twelve practice-area plugins for legal teams. If your admin manages plugins and it's not available yet, skip this step. The prompt below works without it.

Commercial Legal: Reviews vendor agreements, NDAs, and SaaS subscriptions against your sales-side or purchasing-side playbook, tracks renewals and cancel-by deadlines before they’re missed, routes escalations to the right approver, and translates reviews into summaries business stakeholders will actually read.

/review: Review a vendor agreement, NDA, or SaaS subscription against your playbook.
/escalation-flagger: Route a contract issue to the right approver per the escalation matrix in your practice profile, and draft the ask.
/cold-start-interview: Run the cold-start interview to learn your commercial contracts practice and write your team practice profile.
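
To picture what an escalation matrix encodes, here is a minimal sketch of one as a first-match lookup. It is not how /escalation-flagger works internally; the topics, value ceilings, approver titles, and the route function are all hypothetical.

```python
# Hypothetical matrix rows: (clause topic, contract value ceiling, approver).
# A ceiling of None means the row applies at any value.
ESCALATION_MATRIX = [
    ("liability", 250_000, "Senior counsel"),
    ("liability", None, "General counsel"),
    ("data protection", None, "Privacy lead"),
]
DEFAULT_APPROVER = "Contract owner"  # assumed fallback for unlisted topics


def route(topic: str, contract_value: int) -> str:
    """Return the approver from the first row that covers this issue."""
    for row_topic, ceiling, approver in ESCALATION_MATRIX:
        if row_topic == topic and (ceiling is None or contract_value <= ceiling):
            return approver
    return DEFAULT_APPROVER


print(route("liability", 400_000))  # General counsel
```

Row order matters with a first-match rule: for each topic, list the lowest ceiling first and the uncapped row last.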

Connect your tools

Claude is more powerful when it works directly with your systems. You control permissions and access.

Add a connector for each tool you want Claude to use.

Ironclad: Pull the counterparty draft and your playbook from the Ironclad workflow; the clause table and redline are written to your working folder.
Microsoft 365: Draft redlines as tracked changes in the Word file and save it to SharePoint.
iManage: Read the incoming draft, prior redlines, and your precedent library from the matter workspace.
NetDocuments: Read the incoming draft and your playbook from the matter workspace; the clause table is written to your working folder.
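
Inside a Word file, a tracked change is markup: deleted text sits in a w:del element and inserted text in a w:ins element. The sketch below turns an old and a new clause into one such paragraph using a word-level diff. It illustrates the format only and is not how the Microsoft 365 connector is built; the function names, author label, and sample clause are hypothetical.

```python
import difflib
import itertools
import re
import xml.etree.ElementTree as ET

W = "http://schemas.openxmlformats.org/wordprocessingml/2006/main"
XML_SPACE = "{http://www.w3.org/XML/1998/namespace}space"
ET.register_namespace("w", W)


def add_run(parent: ET.Element, text: str, tag: str) -> None:
    """Append a w:r run holding text in a w:t or w:delText element."""
    run = ET.SubElement(parent, f"{{{W}}}r")
    node = ET.SubElement(run, f"{{{W}}}{tag}", {XML_SPACE: "preserve"})
    node.text = text


def redline_paragraph(old: str, new: str, author: str) -> ET.Element:
    """Hypothetical helper: build a w:p with word-level tracked changes."""
    # Keep whitespace as its own token so the text rejoins exactly.
    a, b = re.findall(r"\S+|\s+", old), re.findall(r"\S+|\s+", new)
    para = ET.Element(f"{{{W}}}p")
    ids = itertools.count(1)  # revision ids, unique within this paragraph only

    def revision(kind: str) -> ET.Element:
        attrs = {f"{{{W}}}id": str(next(ids)), f"{{{W}}}author": author}
        return ET.SubElement(para, f"{{{W}}}{kind}", attrs)

    matcher = difflib.SequenceMatcher(None, a, b, autojunk=False)
    for op, i1, i2, j1, j2 in matcher.get_opcodes():
        if op == "equal":
            add_run(para, "".join(a[i1:i2]), "t")
            continue
        if i2 > i1:  # words removed from the counterparty text
            add_run(revision("del"), "".join(a[i1:i2]), "delText")
        if j2 > j1:  # words proposed in their place
            add_run(revision("ins"), "".join(b[j1:j2]), "t")
    return para


paragraph = redline_paragraph(
    "Liability is capped at fees paid in the prior 3 months.",
    "Liability is capped at fees paid in the prior 12 months.",
    author="Legal review",  # hypothetical author label
)
print(ET.tostring(paragraph, encoding="unicode"))
```

Diffing by word keeps the redline narrow: here only "3" is struck and "12" inserted, so opposing counsel sees the exact change instead of a replaced sentence. A full version would also carry over run formatting and keep revision ids unique across the whole document.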

Set the working folder

Put the incoming master services agreement (MSA) and your contract playbook in one folder on your machine. In the Claude desktop app, click + Add folder and select it. Save it as a project so your playbook, instructions, and memory stay attached and you don't have to re-upload them for the next contract. Claude reads from the folder and writes the clause table and redlined draft back to it.

Contracts / Acme-MSA
Acme-MSA-v3-counterparty.docx (Apr 24, 2026, 182 KB)
contract-playbook-2026.pdf (Jan 6, 2026, 412 KB)

In Cowork’s chat bar: Contracts / Acme-MSA

The prompt

Copy this into Claude

Review this MSA clause by clause against our contract playbook. For each clause, mark it green, yellow, or red against our standard, explain why in one or two sentences, and where it's yellow or red draft the redline and the rationale for opposing counsel.

Folder: Contracts / Acme-MSA
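
The prompt implies a shape for each row of the clause table: a rating, a short reason, and, for yellow or red only, a redline and a rationale. A minimal sketch of that shape follows, assuming green means the clause meets your standard, yellow means it falls within a fallback position, and red means it falls outside both. The field names and the 12-month and 6-month liability figures are hypothetical, not Claude's output format or any real playbook.

```python
from dataclasses import dataclass
from enum import Enum


class Rating(Enum):
    GREEN = "green"
    YELLOW = "yellow"
    RED = "red"


def rate_liability_cap(months: int, standard: int = 12, fallback: int = 6) -> Rating:
    """Rate a cap measured in months of fees, from the purchasing side.

    The 12 and 6 month defaults are hypothetical playbook positions.
    """
    if months >= standard:
        return Rating.GREEN
    if months >= fallback:
        return Rating.YELLOW
    return Rating.RED


@dataclass(frozen=True)
class ClauseReview:
    """One row of the clause table (hypothetical field names)."""
    clause: str
    rating: Rating
    reason: str
    redline: str = ""
    rationale: str = ""

    def __post_init__(self) -> None:
        # Yellow and red rows are incomplete without a fix and its justification.
        if self.rating is not Rating.GREEN and not (self.redline and self.rationale):
            raise ValueError(f"{self.clause}: redline and rationale are required")


row = ClauseReview(
    clause="Limitation of liability",
    rating=rate_liability_cap(3),
    reason="Cap is 3 months of fees, below the 6 month fallback.",
    redline="Replace '3 months' with '12 months'.",
    rationale="A 12 month cap matches one annual term of fees.",
)
print(row.rating.value)  # red
```

The thresholds come from the playbook, so the same clause can be green for one company and red for another.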

Why this works

Prompt: Compare against your own baseline. G/Y/R measures deviation from your playbook, not from a textbook standard.

Prompt: Ask for the fix and the reasoning. You get paste-ready language plus a rationale that holds up with opposing counsel.

Prompt: Save the detail for the problems. Standard clauses get one line; the detail goes where the risk is.

Source: Write results back to the same folder. The review and the redline land next to the original draft.

Get a better draft

Practice: Add an example to match. Drop an example you like into the folder and Claude matches your structure and voice.

Practice: Ask it to flag uncertainty. Add "flag anything you're not confident about" so you know where to look first when you review the draft.
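
One way to use those flags is to set your reading order: flagged clauses first, then by severity. This is a small sketch under that assumption; the Row fields and sample clauses are hypothetical.

```python
from typing import NamedTuple

SEVERITY = {"red": 0, "yellow": 1, "green": 2}  # lower sorts first


class Row(NamedTuple):
    """Hypothetical clause-table row with an uncertainty flag."""
    clause: str
    rating: str
    uncertain: bool


def reading_order(rows: list[Row]) -> list[str]:
    # False sorts before True, so "not uncertain" puts flagged rows on top.
    ranked = sorted(rows, key=lambda r: (not r.uncertain, SEVERITY[r.rating]))
    return [r.clause for r in ranked]


rows = [
    Row("Notices", "green", False),
    Row("Indemnity", "red", False),
    Row("Assignment", "green", True),
]
print(reading_order(rows))  # ['Assignment', 'Indemnity', 'Notices']
```

A flagged green comes ahead of a confident red because it is the row you would otherwise skim past.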

Make Claude work for you

A plugin skill is a starting point. Customize it with your own practices and expertise, or save what you've done as a skill of your own. A few minutes of conversation and it runs with your standards from then on.

Make what we've done in this task so far into a skill, or edit the /review skill with my feedback.

Folder: Contracts

Make it repeatable

Share it as an artifact

A review memo is stale the moment opposing counsel sends v4. Ask Claude to publish the clause table as an artifact so the deal team has one link to check. To refresh it, re-run the skill or put it on a schedule.

Publish that clause table as an artifact for the deal team. Re-run it against whatever the latest counterparty draft is in this folder, and keep a short "what changed since last turn" note at the top.

Folder: Contracts / Acme-MSA
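
The refresh has two parts: find the latest counterparty draft, then compare the new ratings with the previous ones. A minimal sketch, assuming drafts follow the naming of Acme-MSA-v3-counterparty.docx and each clause table reduces to a clause-to-rating mapping. The function names and sample ratings are hypothetical, and this is not how Claude builds the note.

```python
import re

# Assumed naming pattern, modeled on Acme-MSA-v3-counterparty.docx.
DRAFT_NAME = re.compile(r"-v(\d+)-counterparty\.docx$")


def latest_draft(filenames: list[str]) -> str:
    """Return the counterparty draft with the highest version number."""
    versions = {}
    for name in filenames:
        match = DRAFT_NAME.search(name)
        if match:
            versions[int(match.group(1))] = name  # int, so v10 beats v9
    if not versions:
        raise FileNotFoundError("no counterparty draft found")
    return versions[max(versions)]


def what_changed(previous: dict[str, str], current: dict[str, str]) -> list[str]:
    """List rating moves, new clauses, and removed clauses between two turns."""
    notes = []
    for clause, rating in current.items():
        if clause not in previous:
            notes.append(f"{clause}: new clause, rated {rating}")
        elif previous[clause] != rating:
            notes.append(f"{clause}: {previous[clause]} -> {rating}")
    notes.extend(f"{clause}: removed" for clause in previous if clause not in current)
    return notes


# Hypothetical ratings for two consecutive turns.
v3 = {"Liability cap": "red", "Governing law": "green", "Audit": "yellow"}
v4 = {"Liability cap": "yellow", "Governing law": "green", "Publicity": "red"}
print("\n".join(what_changed(v3, v4)))
```

Comparing ratings alone misses a clause that was reworded but kept its color, so a fuller note would compare the clause text as well.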

Run it on every new contract

When new paper arrives, the first-pass review should already be waiting. Ask Claude to set up a scheduled task, or open Scheduled in the sidebar, and set the customized skill to check the intake folder for new contracts every weekday morning.

Set up a scheduled task for weekdays at 9am: check Contracts/Intake for new files and run /review on each one, writing the clause table and redlined draft to a subfolder named for the counterparty.

Folder: Contracts

Scheduled task (Active): First-pass contract review

Each weekday at 9am, checks Contracts/Intake for new files, runs /review on each one, and writes the clause table and redlined draft to a counterparty subfolder.

Schedule: every weekday at 9am
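
Each run of the task amounts to a short loop over the intake folder. The sketch below shows that loop under several assumptions: contracts are .docx files, the counterparty name is the part of the filename before the first hyphen, output subfolders sit under Contracts, and a reviewed.json ledger records what has been handled. The review callback is a hypothetical stand-in for /review, and none of this is Claude's scheduler.

```python
import json
from pathlib import Path
from typing import Callable


def process_intake(contracts: Path, review: Callable[[Path, Path], None]) -> list[str]:
    """Review each unseen .docx in Intake and return the names handled.

    review(draft, out_dir) is a hypothetical stand-in for the /review skill.
    """
    ledger = contracts / "reviewed.json"  # assumed record of finished files
    seen = set(json.loads(ledger.read_text())) if ledger.exists() else set()
    handled = []
    for draft in sorted((contracts / "Intake").glob("*.docx")):
        if draft.name in seen:
            continue
        # Assumed convention: "Acme-MSA-v3-counterparty" -> "Acme".
        out_dir = contracts / draft.stem.split("-")[0]
        out_dir.mkdir(exist_ok=True)
        review(draft, out_dir)
        # Record the file only after review returns without raising.
        seen.add(draft.name)
        ledger.write_text(json.dumps(sorted(seen)))
        handled.append(draft.name)
    return handled
```

Updating the ledger after each file means a failed review is retried on the next run, while finished ones are not reviewed twice.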

Share with your teammates

Your customized /review now carries your playbook, your red-flag list, and your fallback positions. Share it so every reviewer on the team scores paper the same way, and the business sees a consistent first pass no matter who picks it up.

What changes for the contracts queue