Contract redlining and negotiation

Analyze agreements to spot the terms that affect your work, and get suggested redlines and negotiation points.

15 min · Legal · Claude
[Image: Contract redlining and negotiation result]

1. Describe the task

Claude understands contract terms and their business implications, so it can read a contract the way a legal team would. It can flag risks, suggest protective edits, and explain implications in plain English so you can negotiate with confidence.

Ask Claude to review your contract for terms that could surprise you later. Provide your business context and point out any parts of the contract you're worried about.

I'm reviewing a vendor services agreement for our marketing automation platform. We're a Series B startup with limited budget flexibility.

Create a redlined version that protects us from getting locked into something we can't get out of, ensures we keep ownership of our data and any work we pay for, and gives us flexibility to adjust or leave if things don't work out.

Create a new file that is an exact copy of the contract with track changes enabled. The redlines should show deletions (strikethrough red text) and insertions (underlined colored text). Use a script to create real comments or suggestions in the margins of the doc for each edit explaining the issue. Flag anything that could bite us later.
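To see what "real" tracked changes are under the hood, here is a minimal sketch, assuming the contract is a Word (.docx) file. Word stores a deletion as a w:del element and an insertion as a w:ins element, then draws the strikethrough, underline, and color itself when it displays them. The sketch uses a word-level diff to produce that markup for one paragraph. The function names, author, date, and clause wording are hypothetical, and the script Claude writes for your file may look different.

```python
import difflib
import itertools
import re
from xml.sax.saxutils import escape, quoteattr


def run(text, tag="w:t"):
    """Wrap text in a Word run; deleted text uses w:delText instead of w:t."""
    return f'<w:r><{tag} xml:space="preserve">{escape(text)}</{tag}></w:r>'


def redline_paragraph(old, new, author="Reviewer", date="2025-01-01T00:00:00Z"):
    """Hypothetical helper: return a w:p element with tracked changes."""
    # Keep each word's trailing whitespace so the text rejoins exactly.
    a = re.findall(r"\S+\s*|\s+", old)
    b = re.findall(r"\S+\s*|\s+", new)
    ids = itertools.count(1)  # each revision gets its own w:id
    stamp = f"w:author={quoteattr(author)} w:date={quoteattr(date)}"

    parts = []
    matcher = difflib.SequenceMatcher(None, a, b, autojunk=False)
    for op, i1, i2, j1, j2 in matcher.get_opcodes():
        if op == "equal":
            parts.append(run("".join(a[i1:i2])))
            continue
        if op in ("delete", "replace"):
            removed = run("".join(a[i1:i2]), "w:delText")
            parts.append(f'<w:del w:id="{next(ids)}" {stamp}>{removed}</w:del>')
        if op in ("insert", "replace"):
            added = run("".join(b[j1:j2]))
            parts.append(f'<w:ins w:id="{next(ids)}" {stamp}>{added}</w:ins>')
    return "<w:p>" + "".join(parts) + "</w:p>"


# Hypothetical clause wording, for illustration only.
xml = redline_paragraph(
    "This Agreement renews automatically for two years.",
    "This Agreement renews only with written consent.",
)
print(xml)
```

Because the edits are revision elements rather than red or underlined formatting, the other side can accept or reject each one.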

2. Give Claude context

Share your business context and the contract to review, so Claude can identify what matters most for your situation.

Required context

Enable the Google Drive integration, click the (+) button in the chat bar to browse through your Drive files, and select the contract that needs redlining.

Alternatively, paste the Google Doc link in your prompt or drag and drop the file into the chat box area.

Vendor Contract (DOC)

3. What Claude creates

Claude creates a redlined contract with tracked changes and margin comments explaining each edit, much as a legal team would mark up the document with both what to change and why it matters.

I'll review this vendor agreement through your Series B startup lens, focusing on flexibility and protection. Let me create a fully redlined version.

[View your redlined contract]

I've made 19 strategic edits to protect your interests:

Major Wins:

  • Removed the auto-renewal clause that would have locked you in for 2 more years
  • Capped liability at 12 months of fees (was unlimited)
  • Added your right to export data in usable formats
  • Ensured you own all custom work you're paying for

Flexibility Added:

  • Monthly scaling rights instead of annual lock-in
  • 30-day termination for convenience with pro-rated refund
  • Quarterly performance reviews with exit rights if SLAs aren't met
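Two of these edits, the 12-month liability cap and the 30-day termination with a pro-rated refund, are easier to weigh once you put numbers on them. Here is a small sketch, assuming fees are prepaid for the year and the refund is pro-rated by day. The fee, dates, and function name are hypothetical, and your contract's own definitions would govern the real calculation.

```python
from datetime import date, timedelta
from decimal import ROUND_HALF_UP, Decimal


def prorated_refund(prepaid, term_start, term_end, notice_date, notice_days=30):
    """Hypothetical helper: refund for unused days after the notice period.

    Assumption: term_end is the first day no longer covered by the term.
    """
    service_ends = notice_date + timedelta(days=notice_days)
    term_days = (term_end - term_start).days
    unused_days = max(0, (term_end - service_ends).days)
    refund = prepaid * unused_days / term_days
    return refund.quantize(Decimal("0.01"), rounding=ROUND_HALF_UP)


monthly_fee = Decimal("10000")    # hypothetical fee
liability_cap = monthly_fee * 12  # "12 months of fees"

# Notice on April 11 ends service on May 11, leaving 235 of 365 days unused.
refund = prorated_refund(
    prepaid=monthly_fee * 12,
    term_start=date(2025, 1, 1),
    term_end=date(2026, 1, 1),
    notice_date=date(2025, 4, 11),
)
print(liability_cap, refund)  # 120000 77260.27
```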

4. Follow-up prompts

Continue the conversation with Claude to refine, expand, or explore further.

Turn redlines into negotiation strategy

Ask Claude to turn your marked-up contract into a plan for the negotiation conversation.

Based on the edits, create a negotiation email that's collaborative but clear about our requirements. Prioritize the edits by what matters most, explain why we need each change, and suggest compromise language where we have flexibility.

Adapt the format for easier comparison

Ask Claude to create a comparison table so you can see all proposed changes in one view.

Create a comparison table showing their original terms, our requested changes, and business impact for each item. Organize by priority so I know what to push hardest on and where we can be flexible.
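One possible shape for that table is sketched here as a CSV you can open in a spreadsheet. The original terms and requested changes come from the sample redline in this guide; the priority tiers, business impact wording, and all code names are assumptions for illustration.

```python
import csv
import io
from dataclasses import astuple, dataclass

# Assumed tiers: a lower rank means push harder.
RANK = {"Must-have": 0, "Important": 1, "Flexible": 2}


@dataclass
class Change:
    """Hypothetical record for one row of the comparison table."""
    priority: str
    original: str
    requested: str
    impact: str


def comparison_csv(changes):
    """Return CSV text with the highest-priority changes first."""
    buffer = io.StringIO()
    writer = csv.writer(buffer, lineterminator="\n")
    writer.writerow(["Priority", "Their term", "Our change", "Business impact"])
    for change in sorted(changes, key=lambda c: RANK[c.priority]):
        writer.writerow(astuple(change))
    return buffer.getvalue()


# Priorities and impact wording are illustrative assumptions.
table = comparison_csv([
    Change("Flexible", "Annual lock-in", "Monthly scaling rights",
           "Spend can track usage"),
    Change("Must-have", "Auto-renews for 2 years", "Remove auto-renewal",
           "Avoids an unplanned commitment"),
    Change("Important", "Unlimited liability", "Cap at 12 months of fees",
           "Bounds worst-case exposure"),
])
print(table)
```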

5. Tricks, tips, and troubleshooting

Request actual redlined documents with tracked changes

If Claude summarizes edits instead of marking them in the document itself, ask explicitly for "a redlined Word document with tracked changes and margin comments." Claude can write a script that inserts tracked changes and comments directly into the file. The result is an editable document where you can see exact language changes, accept or reject suggested edits, and share markup with your team.
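A .docx file is a ZIP archive of XML parts, so a script like this only has to rewrite a few of them. Here is a minimal sketch, assuming each clause sits in a single unformatted run and the file has no comments yet. The function names, relationship ID, author, date, and sample clause are hypothetical, not the script Claude will necessarily write.

```python
import io
import zipfile
from xml.sax.saxutils import escape

BASE = "http://schemas.openxmlformats.org"
W = f"{BASE}/wordprocessingml/2006/main"
REL = f"{BASE}/officeDocument/2006/relationships"
MIME = "application/vnd.openxmlformats-officedocument.wordprocessingml"
STAMP = 'w:author="Reviewer" w:date="2025-01-01T00:00:00Z"'  # hypothetical


def pack(parts):
    """Zip a dict of part name -> content into .docx bytes."""
    buffer = io.BytesIO()
    with zipfile.ZipFile(buffer, "w", zipfile.ZIP_DEFLATED) as archive:
        for name, data in parts.items():
            archive.writestr(name, data)
    return buffer.getvalue()


def redline_docx(source, edits):
    """Hypothetical helper: apply (old, new, note) edits with comments."""
    with zipfile.ZipFile(io.BytesIO(source)) as archive:
        parts = {name: archive.read(name) for name in archive.namelist()}
    body = parts["word/document.xml"].decode("utf-8")
    comments = []
    for n, (old, new, note) in enumerate(edits):
        cid = 3 * n  # reserve separate IDs for comment, deletion, insertion
        plain = f"<w:r><w:t>{escape(old)}</w:t></w:r>"  # assumes a single run
        if body.count(plain) != 1:
            raise ValueError(f"expected exactly one match for: {old}")
        body = body.replace(plain, (
            f'<w:commentRangeStart w:id="{cid}"/>'
            f'<w:del w:id="{cid + 1}" {STAMP}><w:r>'
            f"<w:delText>{escape(old)}</w:delText></w:r></w:del>"
            f'<w:ins w:id="{cid + 2}" {STAMP}><w:r>'
            f"<w:t>{escape(new)}</w:t></w:r></w:ins>"
            f'<w:commentRangeEnd w:id="{cid}"/>'
            f'<w:r><w:commentReference w:id="{cid}"/></w:r>'))
        comments.append(f'<w:comment w:id="{cid}" {STAMP}><w:p><w:r>'
                        f"<w:t>{escape(note)}</w:t></w:r></w:p></w:comment>")
    parts["word/document.xml"] = body
    parts["word/comments.xml"] = (
        f'<w:comments xmlns:w="{W}">{"".join(comments)}</w:comments>')

    # Register the new comments part so Word knows to load it.
    link = (f'<Relationship Id="rIdRedline" Type="{REL}/comments" '
            'Target="comments.xml"/></Relationships>')
    rels = "word/_rels/document.xml.rels"
    parts[rels] = parts[rels].replace(b"</Relationships>", link.encode())
    override = ('<Override PartName="/word/comments.xml" '
                f'ContentType="{MIME}.comments+xml"/></Types>')
    types = "[Content_Types].xml"
    parts[types] = parts[types].replace(b"</Types>", override.encode())
    return pack(parts)


# A tiny stand-in contract with one hypothetical clause.
rels_open = f'<Relationships xmlns="{BASE}/package/2006/relationships">'
sample = pack({
    "[Content_Types].xml": (
        f'<Types xmlns="{BASE}/package/2006/content-types">'
        '<Default Extension="rels" ContentType="application/'
        'vnd.openxmlformats-package.relationships+xml"/>'
        '<Override PartName="/word/document.xml" '
        f'ContentType="{MIME}.document.main+xml"/></Types>'),
    "_rels/.rels": (
        f'{rels_open}<Relationship Id="rId1" Type="{REL}/officeDocument" '
        'Target="word/document.xml"/></Relationships>'),
    "word/_rels/document.xml.rels": f"{rels_open}</Relationships>",
    "word/document.xml": (
        f'<w:document xmlns:w="{W}"><w:body><w:p>'
        "<w:r><w:t>Liability is unlimited.</w:t></w:r>"
        "</w:p></w:body></w:document>"),
})
redlined = redline_docx(sample, [(
    "Liability is unlimited.",
    "Liability is capped at 12 months of fees.",
    "Unlimited liability is a risk on a limited budget.")])
```

Real contracts often split a sentence across several formatted runs, so a fuller script would parse the XML and preserve each run's formatting instead of matching strings. Raising an error on a missing match keeps an edit from being dropped silently.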

Improve recommendations with more context

Claude can give more relevant advice when you describe your situation in detail. For contract negotiations, explain what makes you valuable to the vendor, whether the deal is urgent, and what other options you have. The more specific you are, the more Claude's recommendations fit your circumstances instead of reading like generic guidance.

Use Projects for consistency

Projects let you upload relevant context and set instructions that Claude follows in every chat within the project. Upload your contract standards, deal-breakers, and review criteria once, and Claude applies them to every future contract review in the project without you having to re-explain them. You can also set instructions like "always flag unlimited liability clauses" or "prioritize payment terms in your analysis." This works for any recurring workflow where you want Claude to apply consistent standards, follow specific approaches, or remember important context.

6. Ready to try for yourself?

Upload a contract and Claude breaks down what matters, spots issues, and helps you decide what to push back on before you sign. Legal complexity becomes a set of clear business decisions you can make with confidence.