Contract to ledger extraction

ASC 606 fields pulled from the contract, exceptions flagged before they hit the general ledger (GL).

10 min · Finance · Claude Cowork

Set up

Try a plugin

The Finance plugin ships with /journal-entry and seven other close-week skills as a starting point, already set up to read source documents and produce a structured accounting record. If your admin manages plugins and this one isn't available yet, skip this step. The prompt below works without it.

Finance: Streamline finance and accounting workflows, from journal entries and reconciliation to financial statements and variance analysis. Speed up audit prep and month-end close, and keep your books clean.
/journal-entry: Prepare journal entries with proper debits, credits, and supporting documentation for month-end close.
/close-management: Manage the month-end close process with task sequencing, dependencies, and status tracking.

Connect your tools

Claude is more powerful when it works directly with your systems. You control permissions and access. Learn about tool access.

Add a connector for each tool you want Claude to use.

Ironclad
Read executed contracts straight from the contract lifecycle management (CLM) system, including amendments and order forms.
NetSuite
Populate the rev-rec schedule and check what's already been booked for the customer.
Salesforce (optional)
Cross-check deal terms against what the opportunity record says was sold.
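
The Salesforce cross-check amounts to a field-by-field comparison between what was signed and what was sold. A minimal sketch, assuming both records have already been read into dictionaries; the cross_check helper, the field names, and the values are hypothetical, not Ironclad or Salesforce schema.

```python
from decimal import Decimal


def cross_check(contract: dict, opportunity: dict, fields: list[str]) -> list[str]:
    """Hypothetical helper: one message per field that is missing or differs."""
    mismatches = []
    for name in fields:
        signed, sold = contract.get(name), opportunity.get(name)
        # A term absent from the contract is reported even if the CRM lacks it too.
        if signed is None or signed != sold:
            mismatches.append(f"{name}: contract={signed}, opportunity={sold}")
    return mismatches


# Assumed field names and made-up values, for illustration only.
contract = {"term_months": 36, "total_value": Decimal("120000"), "billing": "annual"}
opportunity = {"term_months": 24, "total_value": Decimal("120000"), "billing": "annual"}

print(cross_check(contract, opportunity, ["term_months", "total_value", "billing"]))
# ['term_months: contract=36, opportunity=24']
```

The sketch only reports the difference. Deciding which record is right stays with you.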

Set your working folder

Drag the files you'll use (the executed PDFs, your rev-rec intake template, your accounting policy memo) into one folder and point Claude at it. Claude reads each contract and writes the populated intake sheet and the exception list back to it. Create a project from your rev-rec folder so the policy, the field list, and the standard-deal patterns stay attached.

Revenue / Intake / 2026-W17
Northwind-MSA-executed.pdf     Apr 24, 2026   1.1 MB
Helio-order-form-3.pdf         Apr 25, 2026   340 KB
revrec-intake-template.xlsx    Jan 6, 2026    22 KB
asc606-policy.md               Nov 4, 2025    18 KB
In Cowork’s chat bar: Revenue / Intake / 2026-W17
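
The folder needs three kinds of input: contracts, the template, and the policy memo. A minimal sketch of checking for them before you run the prompt, assuming every PDF in the folder is an executed contract; the file names come from the listing above, and the preflight helper is hypothetical.

```python
# File names taken from the example folder; yours may differ.
REQUIRED = {"revrec-intake-template.xlsx", "asc606-policy.md"}


def preflight(names: list[str]) -> tuple[list[str], list[str]]:
    """Hypothetical helper: return (contract files, problems found)."""
    present = set(names)
    problems = [f"missing {name}" for name in sorted(REQUIRED - present)]
    # Assumption: any PDF in the folder is an executed contract.
    contracts = sorted(name for name in present if name.lower().endswith(".pdf"))
    if not contracts:
        problems.append("no contract PDFs")
    return contracts, problems


folder = [
    "Northwind-MSA-executed.pdf",
    "Helio-order-form-3.pdf",
    "revrec-intake-template.xlsx",
    "asc606-policy.md",
]
print(preflight(folder))
# (['Helio-order-form-3.pdf', 'Northwind-MSA-executed.pdf'], [])
```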

The prompt

Copy this into Claude

Extract the ASC 606 fields (performance obligations, standalone selling price, contract term, billing schedule, variable consideration) from every executed contract into the rev-rec intake sheet, and flag any that don't match a standard pattern for my review before booking.

Working folder: Revenue / Intake / 2026-W17
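
The five fields named in the prompt could be modeled as one record per contract. A minimal sketch, not how Claude stores the extraction; the class names, types, and sample values are assumptions, and your intake template defines the real columns.

```python
from dataclasses import dataclass, field
from decimal import Decimal
from typing import Optional


@dataclass
class Obligation:
    """Hypothetical: one performance obligation and its standalone selling price."""
    description: str
    ssp: Optional[Decimal] = None  # None when no price was found


@dataclass
class IntakeRow:
    """Hypothetical: one contract's entry in the intake sheet."""
    source_file: str
    obligations: list[Obligation]
    term_months: Optional[int] = None
    billing_schedule: Optional[str] = None
    # Empty list is assumed to mean "no variable terms found".
    variable_consideration: list[str] = field(default_factory=list)

    def missing_fields(self) -> list[str]:
        """List the values the extraction left empty."""
        missing = []
        if not self.obligations:
            missing.append("performance obligations")
        missing += [f"SSP for {o.description}" for o in self.obligations if o.ssp is None]
        if self.term_months is None:
            missing.append("contract term")
        if self.billing_schedule is None:
            missing.append("billing schedule")
        return missing


# Made-up values for illustration only.
row = IntakeRow(
    source_file="example-contract.pdf",
    obligations=[Obligation("subscription", Decimal("90000")), Obligation("onboarding")],
    term_months=24,
    billing_schedule="annual",
)
print(row.missing_fields())
# ['SSP for onboarding']
```

SSP sits on each obligation rather than on the contract because ASC 606 determines it per distinct good or service. An empty value is kept empty so it surfaces for review instead of being guessed.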

Why this works

Prompt

List the exact fields you need. Naming the ASC 606 inputs means the intake sheet comes back with the columns your policy uses, not generic contract metadata.

Prompt

Ask it to flag the exceptions. That keeps the accounting judgment with you: standard deals flow through, and nonstandard ones stop at your desk.

Prompt

Process the whole batch at once. Claude works through every contract in one pass, so the intake sheet covers the week rather than a single PDF.

Source

Put your definitions in the folder. "Standard pattern" means whatever your asc606-policy memo says it means.
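
Taken together, these points describe a routing step: compare every contract in the batch to your definition of standard and split the results. A minimal sketch, assuming the memo's rules can be written as allowed values; the POLICY contents, helper names, and sample rows are hypothetical, and a real memo will need more judgment than a lookup.

```python
# Assumption: placeholder rules standing in for your asc606-policy memo.
POLICY = {"term_months": {12, 24, 36}, "billing": {"annual", "quarterly"}}


def exceptions_for(row: dict) -> list[str]:
    """Hypothetical helper: reasons this contract is not a standard deal."""
    reasons = [
        f"nonstandard {name}: {row.get(name)}"
        for name, allowed in POLICY.items()
        if row.get(name) not in allowed
    ]
    # Assumed rule: any variable consideration goes to a person.
    if row.get("variable_consideration"):
        reasons.append("has variable consideration")
    return reasons


def route(batch: list[dict]) -> tuple[list[str], dict[str, list[str]]]:
    """Split the batch into standard files and flagged files with reasons."""
    standard, flagged = [], {}
    for row in batch:
        reasons = exceptions_for(row)
        if reasons:
            flagged[row["file"]] = reasons
        else:
            standard.append(row["file"])
    return standard, flagged


# Made-up rows for illustration only.
batch = [
    {"file": "a.pdf", "term_months": 12, "billing": "annual"},
    {"file": "b.pdf", "term_months": 18, "billing": "annual",
     "variable_consideration": ["usage overage"]},
]
standard, flagged = route(batch)
print(standard)  # ['a.pdf']
print(flagged)   # {'b.pdf': ['nonstandard term_months: 18', 'has variable consideration']}
```

A missing value fails the lookup, so an incomplete extraction lands in the exception list too.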

Get a better draft

Practice

Ask for the clause reference. Add "cite the section number for each extracted field" so the audit trail is one click from the value.

Practice

Add a filled example sheet. With a completed example in the folder, Claude has your column order, naming, and dropdown values to match.
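
Both practices produce output you can check mechanically: every value carries a clause, and every row fits the example sheet. A minimal sketch, using CSV as a stand-in for the .xlsx template; the column names, dropdown options, and to_sheet helper are hypothetical.

```python
import csv
import io

# Assumptions: column order and dropdown values copied from a filled example sheet.
HEADER = ["Contract", "Term (months)", "Term clause", "Billing", "Billing clause"]
BILLING_OPTIONS = {"Annual", "Quarterly", "Monthly"}


def to_sheet(rows: list[dict]) -> str:
    """Hypothetical helper: validate rows and write them in template order."""
    out = io.StringIO()
    # DictWriter emits columns in HEADER order and rejects unknown column names.
    writer = csv.DictWriter(out, fieldnames=HEADER, lineterminator="\n")
    writer.writeheader()
    for row in rows:
        if row.get("Billing") not in BILLING_OPTIONS:
            raise ValueError(f"not a dropdown value: {row.get('Billing')!r}")
        uncited = [c for c in HEADER if c.endswith(" clause") and not row.get(c)]
        if uncited:
            raise ValueError(f"missing citation: {uncited}")
        writer.writerow(row)
    return out.getvalue()


# Made-up row; key order here does not matter.
rows = [{"Billing": "Annual", "Billing clause": "5.2", "Contract": "a.pdf",
         "Term (months)": 24, "Term clause": "3.1"}]
print(to_sheet(rows), end="")
# Contract,Term (months),Term clause,Billing,Billing clause
# a.pdf,24,3.1,Annual,5.2
```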

Make Claude work for you

A plugin skill is a starting point. Customize it with your own practices and expertise, or save what you've done as a skill of your own. A few minutes of conversation and it runs with your standards from then on.

Make what we've done in this task so far into a skill, or edit the /journal-entry skill with my feedback.

Working folder: Revenue / Intake

Make it repeatable

Run it when contracts close

Signed contracts come in all week. Ask Claude to set up a scheduled task, or open Scheduled in the sidebar. On each run, the customized skill checks the executed-contracts folder and processes new arrivals into intake.

Set up a scheduled task for every weekday at 5pm: run the contract-to-ledger skill on any executed contract added to Revenue/Intake since the last run, append to the intake sheet, and post the exception list to #revenue-ops.

Revenue / Intake
Scheduled taskActive
Contract intake to rev-rec

Daily at 5pm, extracts ASC 606 fields from any new executed contracts, appends to the intake sheet, and posts exceptions to #revenue-ops.

Every Weekdays at 5:00pmOpen in Claude
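
"Since the last run" matters on a weekday schedule, because a contract that lands on a weekend still has to be picked up. A minimal sketch of that window logic, not how Scheduled works internally; the file names and dates come from the example folder, while the times of day and both helpers are hypothetical.

```python
from datetime import datetime, timedelta


def next_run(after: datetime) -> datetime:
    """Hypothetical helper: first weekday 5pm strictly after the given time."""
    candidate = after.replace(hour=17, minute=0, second=0, microsecond=0)
    while candidate <= after or candidate.weekday() >= 5:  # 5 = Sat, 6 = Sun
        candidate += timedelta(days=1)
    return candidate


def new_arrivals(added: dict[str, datetime], last_run: datetime, now: datetime) -> list[str]:
    """Hypothetical helper: files added after last_run, up to and including now."""
    return sorted(name for name, when in added.items() if last_run < when <= now)


# Times of day are assumptions; time zones are ignored for brevity.
added = {
    "Northwind-MSA-executed.pdf": datetime(2026, 4, 24, 10, 30),  # Friday morning
    "Helio-order-form-3.pdf": datetime(2026, 4, 25, 9, 0),        # Saturday
}
last_run = datetime(2026, 4, 24, 17, 0)  # Friday's run
now = next_run(last_run)

print(now)                                 # 2026-04-27 17:00:00
print(new_arrivals(added, last_run, now))  # ['Helio-order-form-3.pdf']
```

The window excludes its start and includes its end, so a file falls into exactly one run and is not appended twice.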

Share with your teammates

Your customized skill now carries your field list, your policy memo, and your definition of a standard deal. Share it so every revenue accountant runs the same extraction and the exception queue is one list, not five inboxes.

What changes for revenue accounting