Create a company newsletter

Stay informed with a publication-style digest that synthesizes company news from all your channels.

10 min · Claude

1. Describe the task

Claude can read across your company channels, identify what matters to you, and package it into a publication-style digest. You get curated company intelligence delivered in a format you'll actually want to read.

Tell Claude which week to summarize and point it to the channels or topics that matter most. Ask for an interactive publication with visualizations that highlight key numbers and trends.

Create a weekly digest for Oct 14-20 for my company.

Pull information from relevant channels in my Slack, such as #company-announcements, #product-updates, #leadership, and any other channels where major decisions happened.

Include data visualizations where useful. Use a dense but readable layout. Pack information efficiently and use sophisticated typography and spacing.

Go for a British newspaper aesthetic: no gradients, shadows, rounded corners, or bright colors. Print-like typography with tight leading. Include institutional publishing elements: standfirsts, pull quotes with left borders, desk attributions, and sourced charts using Chart.js. This should look hand-crafted by an editorial designer. Include substantive developments formatted like a real publication I'd read on Sunday evening.

2. Give Claude context

To create your digest, Claude needs access to your workspaces. Once connected, it can read across your channels and identify which updates are important enough to include.

For a more complete view, connect any other sources that hold company information you want covered.

Required context

In Settings > Connectors, enable the Slack connector along with the Google Drive and Gmail integrations.

Google Drive documents, combined with Gmail and Slack discussions, give Claude both formal and informal information for more complete coverage.

3. What Claude creates

Claude reads across all your channels, filters for important discussions, and organizes updates into topic-based sections. You get a clear summary of the week's events without piecing it together from scattered messages.

Here's your digest for October 14-20:

View your interactive HTML artifact

The publication includes:

  • Lead story at top with three-tier headline structure and key metrics
  • Section navigation (Briefing, Product, Customers, Company, Outlook)
  • Feature request trends chart comparing Q3 to Q4 (interactive Chart.js bar chart)
  • Customer feedback volume over time (line chart showing requests, positive feedback, issues)
  • Article summaries with desk attribution and read times
  • Metric cards showing revenue closed, pipeline status, key numbers
  • Deal activity cards organized by outcome (closed, pipeline, lost)

You can share the artifact link, convert to PDF for printing, or ask me to post a condensed version to Slack.
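The metric cards and deal activity cards in a digest like this can come from a single pass over the same deal records. Here is a minimal sketch of that idea, useful if you want to check the totals yourself. The record fields, account names, values, and the summarizeDeals helper are all hypothetical; the artifact Claude generates may be structured differently.

```javascript
// Hypothetical deal records: names, fields, and values are placeholders, not real data.
const deals = [
  { account: "Example A", outcome: "closed", value: 40000 },
  { account: "Example B", outcome: "pipeline", value: 25000 },
  { account: "Example C", outcome: "closed", value: 15000 },
  { account: "Example D", outcome: "lost", value: 10000 },
];

// Hypothetical helper: groups deals by outcome and totals the values for metric cards.
function summarizeDeals(records) {
  const groups = { closed: [], pipeline: [], lost: [] };
  for (const deal of records) {
    // Reject unknown outcomes so no deal silently drops out of the digest.
    if (!Array.isArray(groups[deal.outcome])) {
      throw new Error(`Unknown outcome: ${deal.outcome}`);
    }
    groups[deal.outcome].push(deal);
  }
  const total = (list) => list.reduce((sum, deal) => sum + deal.value, 0);
  return {
    groups,
    metrics: {
      revenueClosed: total(groups.closed),
      pipelineValue: total(groups.pipeline),
    },
  };
}

const summary = summarizeDeals(deals);
console.log(summary.metrics.revenueClosed); // prints 55000
```

Deriving both kinds of card from one list keeps the headline numbers consistent with the individual deals.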

4. Follow-up prompts

Continue the conversation with Claude to refine, expand, or explore further.

Expand coverage and depth

Add more pages to mimic a full publication. Tell Claude to include more channels in its search and create a corresponding section for each.

Turn this artifact into a complete online publication with clickable sections and full articles. Give each department its own section with more in-depth analysis, charts, pull quotes, and context.

Add visualizations

Include charts, tables, or other visual elements to make new data and trends immediately visible.

Add Chart.js visualizations: customer sentiment (positive vs issues, 4-week trend), engineering velocity (features shipped per week), pipeline breakdown by stage with values. Use line charts for trends, bar charts for comparisons.
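The rule at the end of that prompt (lines for trends, bars for comparisons) maps directly onto the type field of a Chart.js configuration. A minimal sketch, assuming Chart.js 3 or later, where the title is set under options.plugins: the chartConfig helper, the stage names, and every number below are hypothetical placeholders, not output from Claude.

```javascript
// Hypothetical helper: builds a Chart.js config, choosing the chart type from its purpose.
function chartConfig(purpose, title, labels, series) {
  return {
    type: purpose === "trend" ? "line" : "bar",
    data: {
      labels,
      // Each key in `series` becomes one dataset.
      datasets: Object.entries(series).map(([label, data]) => ({ label, data })),
    },
    options: {
      plugins: { title: { display: true, text: title } }, // assumes Chart.js 3+
      scales: { y: { beginAtZero: true } },
    },
  };
}

// Placeholder numbers for illustration only.
const sentiment = chartConfig(
  "trend",
  "Customer sentiment",
  ["Week 1", "Week 2", "Week 3", "Week 4"],
  { Positive: [12, 15, 14, 18], Issues: [7, 6, 8, 5] }
);

// Placeholder stage names and values.
const pipeline = chartConfig(
  "comparison",
  "Pipeline by stage",
  ["Qualified", "Proposal", "Negotiation"],
  { Value: [90000, 60000, 30000] }
);

console.log(sentiment.type, pipeline.type); // prints "line bar"
```

On a page that loads Chart.js, each object can be rendered with new Chart(canvas, config), where canvas is the canvas element that should hold the chart.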

5. Tricks, tips, and troubleshooting

Use prompting techniques to trigger specific designs

The prompt includes phrases like "Print-like typography" and "institutional publishing elements." These descriptions steer Claude toward layouts and formatting that resemble digital publications and online news sites. Without them, Claude may default to more basic formatting.
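To see why these phrases matter, it helps to picture the style rules they could translate into. The sketch below shows one plausible reading of the design language in the prompt. The class names, fonts, colors, measurements, and the toCss helper are assumptions for illustration; Claude's actual choices will vary.

```javascript
// Hypothetical selectors and values: one possible reading of the prompt's design phrases.
const rules = {
  // "Print-like typography with tight leading", no bright colors
  body: { "font-family": "Georgia, serif", "line-height": "1.3", color: "#1a1a1a" },
  // "No gradients, shadows, rounded corners"
  ".card": { "background-image": "none", "box-shadow": "none", "border-radius": "0" },
  // "Standfirsts": the short summary set below a headline
  ".standfirst": { "font-size": "1.15em", "font-style": "italic" },
  // "Pull quotes with left borders"
  ".pull-quote": { "border-left": "3px solid #1a1a1a", "padding-left": "1em" },
  // "Desk attributions"
  ".desk": { "font-variant": "small-caps", "letter-spacing": "0.05em" },
};

// Hypothetical helper: serializes the rules into stylesheet text.
function toCss(ruleSet) {
  return Object.entries(ruleSet)
    .map(([selector, declarations]) => {
      const lines = Object.entries(declarations).map(
        ([property, value]) => `  ${property}: ${value};`
      );
      return `${selector} {\n${lines.join("\n")}\n}`;
    })
    .join("\n\n");
}

const css = toCss(rules);
console.log(css);
```

Concrete phrases such as "left borders" point to a specific rule, while a vague request such as "make it look nice" leaves every one of these choices open.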

Share the artifact

After Claude creates an artifact, share it with a link. People you invite need a Claude account. If someone requests changes, you can ask Claude to update the artifact.

Tune preferences over time and create skills

As you learn which formatting you prefer and which channels are the best sources, give Claude feedback and ask it to create a Skill. Learn more about how to create a custom skill using Claude.

6. Ready to try for yourself?

Connect your company tools and get a readable digest, so you spend minutes on curated reading instead of hours catching up across channels and platforms.