Create a custom webpage

Build a portfolio site to showcase your work and learn how to deploy it live without writing a line of code.

15 min · Personal · Claude

1. Describe the task

Claude's vision and coding abilities work together to turn your descriptions and images into working web interfaces. Given your resume and past projects, Claude can create a portfolio that reflects both your professional story and your preferred design style.

Ask Claude to build your portfolio site from your uploaded resume and project files. Describe your design preferences, and mention that you will need guidance on deploying the site once it is built.

Help me create a professional portfolio HTML page to showcase my professional career and accomplishments. I've uploaded my resume, project descriptions, and some design inspiration files. Use those to understand my background and aesthetic preferences.

For the design direction, I want something sophisticated and editorial—think high-end creative agency, not corporate template. Avoid generic layouts, AI-looking gradients, or too much symmetry. The sites I admire (in the uploads) have an organic, hand-crafted quality with unexpected details.

After you create it, walk me through publishing it live on the internet. Assume I've never deployed a website—I need exact steps that don't require any coding knowledge.

2. Give Claude context

Give Claude information about your professional background and design preferences so it can create a site that authentically represents your work.

Required context

Upload files that capture your professional story, like your resume, past projects, and other achievements you want to highlight.

Also include any files that convey your aesthetic preferences. Screenshots of portfolios you admire or even UI code snippets from designs you like help Claude understand your aesthetic direction.

Resume (PDF)
Project descriptions: 3-5 detailed examples of your best work (PDF)
Design inspiration: screenshots of portfolios you admire (PNG)

3. What Claude creates

Claude builds a complete portfolio page as an HTML artifact. The artifact includes your professional information, project showcases, and design choices that match your aesthetic preferences.

I've created your portfolio site. The design pulls from the editorial, hand-crafted aesthetic in your inspiration files—I avoided symmetrical layouts and corporate templates in favor of something that feels more organic. The tape effects you mentioned appear on project cards, and I added subtle scroll animations that activate as you move through the page.

Your resume information structures the About section, while your project descriptions each get their own showcase area with space for images and details. The typography uses a serif-sans pairing that matches the sophisticated tone you wanted, and the color palette comes from analyzing your design references. View your portfolio webpage

You can open this in any browser to see how it looks. If you want to adjust colors, change project order, or modify any of the text, let me know what you'd like different.
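
You don't need to read or write code to follow this guide, but it can help to see how uploaded content might map onto a page. The sketch below turns an About blurb and a list of projects into HTML, one card per project. It is an illustration, not the code Claude will produce: the function names, the title and summary fields, and the CSS class names are all hypothetical.

```javascript
// Escape special characters so text like "R&D" displays literally in HTML.
function escapeHtml(text) {
  const entities = { "&": "&amp;", "<": "&lt;", ">": "&gt;", '"': "&quot;", "'": "&#39;" };
  return String(text).replace(/[&<>"']/g, (ch) => entities[ch]);
}

// Assumption: hypothetical class names that a stylesheet would use to
// offset cards by different amounts, which breaks up strict symmetry.
const OFFSETS = ["offset-a", "offset-b", "offset-c"];

// Assumption: each project is an object with "title" and "summary" fields.
function renderPortfolio(about, projects) {
  const cards = projects.map((project, i) => {
    // Cycle through the offset classes so neighboring cards differ.
    const offset = OFFSETS[i % OFFSETS.length];
    return (
      `<article class="project-card ${offset}">` +
      `<h3>${escapeHtml(project.title)}</h3>` +
      `<p>${escapeHtml(project.summary)}</p>` +
      `</article>`
    );
  });
  return [
    `<section id="about"><h2>About</h2><p>${escapeHtml(about)}</p></section>`,
    `<section id="projects"><h2>Projects</h2>${cards.join("")}</section>`,
  ].join("\n");
}

// Placeholder content standing in for a resume and a project description.
console.log(
  renderPortfolio("Product designer.", [
    { title: "Infrastructure Monitoring Dashboard", summary: "Placeholder summary." },
  ])
);
```

Keeping content separate from layout in this way means that changing the project order only requires reordering the list.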

4. Follow-up prompts

Continue the conversation with Claude to refine, expand, or explore further.

Deploy your site live

Claude can connect to Netlify and deploy your artifact's code as a live website, with no coding required on your end. Claude can also explain how to update the site later.

Using the code from my portfolio artifact, I want to create a real site. Use my Netlify connector to create a new site project and deploy this as a live website. Give me the URL once it's live, and explain how I can update the site later if I want to make changes.

Build interactive effects

Add polish with animations and interactions. Claude can write the HTML, CSS, and JavaScript for hover effects, scroll animations, and other elements that respond to visitors' actions.

Add hover effects on the project cards—maybe a subtle shift or border change. When I scroll to a section, have the heading fade in slightly. Nothing flashy, just refined interactions that show attention to detail.
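
One common way to build these effects is a CSS transition for the hover state plus the browser's IntersectionObserver API for the fade-in. The minimal sketch below shows that approach; Claude's actual output may differ. The selectors ("project-card", "section h2"), the class names, the function names, and the timing values are assumptions for illustration.

```javascript
// Assumption: class names, distances, and durations are illustrative.
const EFFECT_CSS = `
.project-card {
  border: 1px solid transparent;
  transition: transform 200ms ease, border-color 200ms ease;
}
.project-card:hover { transform: translateY(-3px); border-color: currentColor; }
.fade-target { opacity: 0; }
.fade-target.is-visible { opacity: 1; transition: opacity 600ms ease; }
@media (prefers-reduced-motion: reduce) {
  .project-card, .fade-target.is-visible { transition: none; }
}
`;

// Observer callback: reveal each element that has entered the viewport,
// then stop observing it so the fade happens only once.
function revealVisible(entries, observer) {
  for (const entry of entries) {
    if (!entry.isIntersecting) continue;
    entry.target.classList.add("is-visible");
    observer.unobserve(entry.target);
  }
}

function installEffects(doc) {
  // Add the styles to the page.
  const style = doc.createElement("style");
  style.textContent = EFFECT_CSS;
  doc.head.appendChild(style);

  // Assumption: section headings are h2 elements inside section elements.
  const observer = new IntersectionObserver(revealVisible, { threshold: 0.5 });
  doc.querySelectorAll("section h2").forEach((heading) => {
    heading.classList.add("fade-target");
    observer.observe(heading);
  });
}

// Run only in a browser; load this script at the end of the page body.
if (typeof document !== "undefined") installEffects(document);
```

Because the script itself hides the headings, they stay visible if JavaScript fails to load. The reduced-motion rule turns off the transitions for visitors who have asked their system to limit animation.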

Expand one project into a detailed case study

Go deeper on your most important project by documenting its full design process.

Take the Infrastructure Monitoring Dashboard project and expand it into a full case study page. Include the problem, research phase, design process, iterations, challenges we faced, how we solved them, and measurable impact. Add sections for wireframes, user feedback, and lessons learned.

5. Tricks, tips, and troubleshooting

Improve the design of your outputs

Claude sometimes defaults to purely functional design choices, such as standard fonts, default colors, and merely adequate spacing. For more distinctive results, try different prompting techniques. Reference quality benchmarks ("top-tier consulting report," "premium SaaS product"), frame Claude as a domain expert ("approach this as a senior designer would"), or ask Claude to grade and refine its own output against high standards. You can also tell Claude what not to do ("avoid generic corporate blue," "don't use default typography"). Reaching your final result can take iteration: after the first output, assess what's missing and prompt for improvements.

Use Skills for consistent design standards

Create a Skill that packages your visual references, successful examples, and specific design preferences so Claude can apply your standards without you re-explaining them every time. Ask Claude to help create a content design Skill that bundles your formatting preferences, aesthetic direction, and quality standards into a reusable workflow. Learn more about creating Skills.
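
To show what "bundling" preferences might look like, the sketch below assembles the preferences from this guide's example prompts into a single instructions file. It assumes a SKILL.md layout with a short name and description header followed by written instructions; check the Skills documentation for the current format. The function name, the skill name, and the section headings are hypothetical.

```javascript
// Assumption: a skill file starts with YAML front matter holding "name" and
// "description", followed by free-form Markdown instructions.
function buildSkillFile({ name, description, prefer, avoid }) {
  const bullets = (items) => items.map((item) => `- ${item}`);
  return [
    "---",
    `name: ${name}`,
    // JSON.stringify quotes the text so colons and quotes stay valid YAML.
    `description: ${JSON.stringify(description)}`,
    "---",
    "",
    "## Prefer",
    ...bullets(prefer),
    "",
    "## Avoid",
    ...bullets(avoid),
    "",
  ].join("\n");
}

// Hypothetical skill name; preferences come from the example prompts.
console.log(
  buildSkillFile({
    name: "portfolio-design",
    description: "Apply my design standards when building web pages.",
    prefer: ["Sophisticated, editorial tone", "Organic, hand-crafted details"],
    avoid: ["Generic layouts", "AI-looking gradients", "Too much symmetry"],
  })
);
```

Listing what to avoid alongside what to prefer follows the same idea as telling Claude what not to do in a prompt.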

6. Ready to try for yourself?

Work with Claude to build a portfolio page that represents your work, then learn to deploy it live, all without writing code.