Create a daily travel itinerary

Create a customized travel itinerary with Claude, tailored to your preferences and the activities you want to do.

15 min · Personal · Claude

1. Describe the task

Claude builds an itinerary designed for day-to-day use while traveling. It is formatted for mobile and includes realistic timing, navigation tips, addresses that work with map apps, and alternatives for when your first choice is full. You get a document you can use on the move while deciding what to do next.

Tell Claude your destination, trip length, and interests. Go beyond generic categories and name the particular experiences, neighborhoods, or styles you care about. Ask Claude to search the web for current recommendations. Include the practical details that affect scheduling, such as your travel pace, group size, and budget. Request realistic timing built around actual distances and how you'll move through the day.

Create a 5-day trip itinerary for my visit to Lisbon in early June.

I want authentic neighborhood restaurants where locals eat, Manueline and Pombaline architecture at the actual monuments, genuine fado experiences, to walk 8-10 miles daily instead of using transit, and to visit only truly exceptional museums like Gulbenkian while skipping generic collections.

Research current recommendations and build a realistic 5-day itinerary with actual walking times, meal schedules, and weather considerations.

Create a Word document designed for mobile use: day-by-day timing, addresses, alternatives when places are full, daily budget estimates, and neighborhood context. Include small thumbnail photos (160x120px) at key locations paired with clickable links to real photo galleries so I can preview places visually and browse full image sets.

Design this document like something a top-tier travel agency produces Think high-end travel magazine meets bespoke concierge service, not generic travel guide. Use a sophisticated color system, elegant typography, and organized text that feels expensive. Make every design choice serve both aesthetics and utility.

2. Give Claude context

Enable web search so Claude has the tools it needs to research and build your itinerary accurately.

Required context

Make sure Web search is enabled. This lets Claude find current travel information, reviews, and operating hours. If you have the new Claude experience, there's no web search toggle. Claude searches the web when it helps.

3. What Claude creates

Claude searches the web for current recommendations, then filters the results through your criteria. Instead of producing a comprehensive list of attractions, it identifies the architecture styles, food experiences, and museums you actually care about. It then builds a day-by-day itinerary with realistic timing, actual walking distances, and backup options, all in an editable format you can update as plans change.

I've researched current Lisbon recommendations through the lens of your specific interests and created a 5-day itinerary that respects how solo travelers actually move through a city.

The itinerary balances your obsession with Manueline and Pombaline architecture with authentic fado experiences at venues where locals actually go.

Each day includes realistic walking times, meal timing that matches Portuguese culture, built-in flexibility for when you're tired, and backup options for weather.

The document is designed for mobile use—clear visual hierarchy with color-coded sections and generous white space for easy scanning while you're actually navigating the city.

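
If you want to sanity-check a day's walking estimate against the 8-10 mile target, the arithmetic is simple. This is a minimal sketch, not how Claude computes timing: it takes straight-line (haversine) distances between stops and scales them up. The detour factor, walking pace, coordinates, and function names are all illustrative assumptions.

```python
from math import asin, cos, radians, sin, sqrt

EARTH_RADIUS_MILES = 3958.8
DETOUR_FACTOR = 1.3  # assumption: streets run ~30% longer than a straight line
PACE_MPH = 2.5       # assumption: a relaxed sightseeing pace


def straight_line_miles(a, b):
    """Haversine distance between two (latitude, longitude) pairs."""
    lat1, lon1, lat2, lon2 = map(radians, (*a, *b))
    h = (sin((lat2 - lat1) / 2) ** 2
         + cos(lat1) * cos(lat2) * sin((lon2 - lon1) / 2) ** 2)
    return 2 * EARTH_RADIUS_MILES * asin(sqrt(h))


def check_day(stops, low=8.0, high=10.0):
    """Hypothetical helper: return (miles, minutes, whether miles is in range)."""
    # Sum each consecutive leg, scaled by the assumed detour factor.
    miles = sum(straight_line_miles(a, b) * DETOUR_FACTOR
                for a, b in zip(stops, stops[1:]))
    minutes = miles / PACE_MPH * 60
    return miles, minutes, low <= miles <= high


# Placeholder coordinates for an out-and-back day, not real venues.
day = [(38.70, -9.14), (38.75, -9.14), (38.70, -9.14)]
miles, minutes, in_range = check_day(day)
print(f"{miles:.1f} mi, {minutes:.0f} min, in range: {in_range}")
# prints "9.0 mi, 216 min, in range: True"
```

The estimate ignores hills, so treat it as a rough check and confirm individual legs in a map app.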

4. Follow-up prompts

Continue the conversation with Claude to refine, expand, or explore further.

Elevate the design

For a more distinctive result, give specific aesthetic instructions and ask Claude to push beyond its default styling.

The color scheme feels generic. Choose something unique and aesthetically beautiful—design this like you're a creative director at a top branding agency—every choice should be intentional and elevated. Tighten the formatting to reduce white space and pack in more detail without losing readability.

Research local context

Understand customs, etiquette, and practical details before you arrive. Use Research, which searches across multiple sources, to get a complete report.

Research practical local knowledge for Lisbon. What should I know about tipping culture, restaurant etiquette, how transit actually works, common tourist mistakes to avoid, and any customs I should respect? I want the full picture from multiple sources, not just one travel blog's take.

Build it into your actual schedule

Turn itinerary ideas into calendar events with realistic timing. Claude can create event entries directly in your calendar.

Add all activities from my itinerary to my Google Calendar with location details and event notes.
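
To see what an itinerary entry needs in order to become a calendar event, here is a minimal sketch that writes activities as an iCalendar (.ics) file, a format Google Calendar can import. This is not how Claude creates events. The function names, field names, date, and address are hypothetical, and the fixed UTC+1 offset assumes Lisbon summer time.

```python
from datetime import datetime, timedelta, timezone
from uuid import uuid4

LISBON_SUMMER = timezone(timedelta(hours=1))  # assumption: a June trip, UTC+1


def escape(text):
    """Escape characters that are special in iCalendar text values."""
    # Backslash goes first so the later escapes are not doubled.
    for raw, safe in (("\\", "\\\\"), (";", "\\;"), (",", "\\,"), ("\n", "\\n")):
        text = text.replace(raw, safe)
    return text


def utc_stamp(moment):
    """Format a timezone-aware datetime as an iCalendar UTC timestamp."""
    return moment.astimezone(timezone.utc).strftime("%Y%m%dT%H%M%SZ")


def to_ics(activities):
    """Hypothetical helper: one VEVENT per activity (long lines are not folded)."""
    lines = ["BEGIN:VCALENDAR", "VERSION:2.0", "PRODID:-//example//itinerary//EN"]
    for item in activities:
        end = item["start"] + timedelta(minutes=item["minutes"])
        lines += [
            "BEGIN:VEVENT",
            f"UID:{uuid4()}",
            f"DTSTAMP:{utc_stamp(datetime.now(timezone.utc))}",
            f"DTSTART:{utc_stamp(item['start'])}",
            f"DTEND:{utc_stamp(end)}",
            f"SUMMARY:{escape(item['title'])}",
            f"LOCATION:{escape(item['address'])}",
            f"DESCRIPTION:{escape(item['notes'])}",
            "END:VEVENT",
        ]
    lines.append("END:VCALENDAR")
    return "\r\n".join(lines) + "\r\n"  # iCalendar uses CRLF line endings


# Placeholder date, address, and notes.
ics = to_ics([{
    "title": "Gulbenkian",
    "start": datetime(2025, 6, 3, 10, 0, tzinfo=LISBON_SUMMER),
    "minutes": 120,
    "address": "Example Street 1, Lisbon",
    "notes": "Check opening hours first",
}])
print(ics)
```

Storing times in UTC lets the calendar app show them correctly in whichever time zone your device is using.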

5. Tricks, tips, and troubleshooting

Ask Claude to cite sources

Tell Claude: "Include sources for your recommendations—which blogs, reviews, or websites you're pulling from." This helps you verify recommendations and find more details later.

Add features and elevate design quality

To add photos, tell Claude: "Include small thumbnail images at key locations with links to photo galleries." To trigger premium design, use phrasing like "Design this like something a high-end travel agency" or "Make this look like a magazine itinerary." This triggers Claude to use sophisticated typography, professional color systems, and polished layout instead of default formatting.

Send to travel companions

Claude creates shareable artifacts and files that open directly in your workspaces, such as Google Drive. Share the itinerary with your group and collect their input. You can then edit the file directly or return to your chat with Claude to do more research or make changes.

6. Ready to try for yourself?

Tell Claude where you're going and what matters to you. It researches current recommendations and builds an itinerary that fits how you actually travel.