Create a process flowchart

Turn written procedures into visual flowcharts that make complex processes easier to follow and share.

15 min · Claude

1. Describe the task

Work with Claude to transform dense process documentation into flowing visual diagrams that show how your system actually works. Through conversation, you'll map out decision points, alternative paths, and volume distributions, ending with a clear visualization your team can use in real time.

I'm uploading our enterprise software implementation playbook: 42 pages of customer onboarding procedures that nobody can navigate in real time. We have a few different paths based on data quality, integration capability, resources, and deployment readiness.

Can you help me visualize this so we can see the whole system in one view and understand how customer volume distributes across the different paths.

Create a Sankey flow diagram with organic curved paths. Make it screenshot-worthy with professional, bold typography and a natural color palette. Enable interactive zoom and pan with smooth Bezier curves. Apply Tufte-level information design.
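If you're curious what "smooth Bezier curves" means in a Sankey diagram, here is a minimal sketch of one common way to draw a band, assuming a left-to-right SVG layout. It is not the code Claude will generate for you. The function name sankey_band, the curvature parameter, and the coordinates are all hypothetical.

```python
def sankey_band(x0, y0, x1, y1, width, curvature=0.5):
    """Return SVG path data for one flow band (hypothetical helper).

    (x0, y0) is the band's top edge at the source, (x1, y1) at the target.
    """
    # Control points share the y of their endpoint, so the curve leaves
    # and arrives horizontally. curvature=0.5 is an assumed default.
    cx0 = x0 + (x1 - x0) * curvature
    cx1 = x1 - (x1 - x0) * curvature
    return (
        f"M{x0:g},{y0:g} "
        # Top edge: cubic Bezier from source to target.
        f"C{cx0:g},{y0:g} {cx1:g},{y1:g} {x1:g},{y1:g} "
        # Drop down by the band width at the target.
        f"L{x1:g},{y1 + width:g} "
        # Bottom edge: the same curve shifted down, traced back to the source.
        f"C{cx1:g},{y1 + width:g} {cx0:g},{y0 + width:g} {x0:g},{y0 + width:g} Z"
    )


# Illustrative coordinates only.
print(sankey_band(0, 0, 200, 100, 40))
# M0,0 C100,0 100,100 200,100 L200,140 C100,140 100,40 0,40 Z
```

The returned string can go in the d attribute of an SVG path element and be filled with the path's color.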

2. Give Claude context

Provide your process document so Claude can identify the structure, decision points, and flow logic of your procedure and map them out visually.

Required context

Upload your procedure document as a file. Click the (+) button in the chat bar to browse your files, or drag and drop them into the chat box.

Procedure document (PDF)

3. What Claude creates

Claude analyzes your process documentation and turns it into an interactive Sankey flow diagram that shows each implementation path and how customer volume is distributed across them. Each implementation phase becomes a clickable card that reveals the detailed documentation behind it.

Done! I've created a flowchart of your customer onboarding process. Let me show you what I've mapped out.

Here's what the visualization shows:

The Flow Structure

I've used flowing bands where the width shows you volume—so you can immediately see that most customers (62%) take the primary path, while smaller percentages take the alternatives:

  • Primary Path (sage green, 62%) — Widest band, most common route
  • Alternative Path (terracotta, 23%) — Medium band for data prep
  • Enhanced Path (plum, 12%) — Narrower band for premium service
  • Exit Path (red, 3%) — Thin band showing where customers drop off

Interactive Phase Cards

Click any phase card to see detailed documentation including:

  • Full process overview and qualification criteria
  • Key activities and deliverables
  • Common issues and success factors
  • Timeline and resource requirements

Next steps: Review the flow with your team and let me know if any decision points need adjustment or if there are edge cases I should add.
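The "width shows volume" idea in this response is simple proportional scaling. Here is a minimal sketch using the four path shares from the example; the 400-pixel diagram height and the stack_bands helper are assumptions for illustration, not part of Claude's artifact.

```python
# Path names and shares come from the example response.
PATHS = [
    ("Primary Path", 62),
    ("Alternative Path", 23),
    ("Enhanced Path", 12),
    ("Exit Path", 3),
]


def stack_bands(paths, total_height):
    """Return (name, top, width) for bands stacked with no gaps (hypothetical helper)."""
    total = sum(share for _, share in paths)
    bands = []
    top = 0.0
    for name, share in paths:
        # Each band gets the same fraction of the height as of the volume.
        width = total_height * share / total
        bands.append((name, top, width))
        top += width
    return bands


# 400 px is an assumed height.
for name, top, width in stack_bands(PATHS, 400):
    print(f"{name}: top={top:g}, width={width:g}")
# Primary Path: top=0, width=248
# Alternative Path: top=248, width=92
# Enhanced Path: top=340, width=48
# Exit Path: top=388, width=12
```

Because the shares are divided by their sum, raw customer counts would work as input just as well as percentages.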

4. Follow-up prompts

Continue the conversation with Claude to refine, expand, or explore further.

Export to other formats and platforms

Using connectors like Mermaid Chart, Claude can convert artifact diagrams to editable formats, generate shareable links, and provide portable code for cross-platform embedding and team collaboration.

Can you convert this artifact flowchart to Mermaid.js format using the Mermaid Chart connector? I'd like an editable playground link to share with my team and the raw Mermaid code so we can embed it in our docs or export to other platforms.
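To give a sense of what raw Mermaid code for this flow might look like, here is a minimal sketch that writes the four example paths as source,target,value rows. It assumes a Mermaid version that accepts the sankey-beta keyword, and it does not use the Mermaid Chart connector. The "New customers" node and the to_mermaid_sankey helper are hypothetical.

```python
import csv
import io

# Shares come from the example; "New customers" is a hypothetical source node.
LINKS = [
    ("New customers", "Primary Path", 62),
    ("New customers", "Alternative Path", 23),
    ("New customers", "Enhanced Path", 12),
    ("New customers", "Exit Path", 3),
]


def to_mermaid_sankey(links):
    """Render (source, target, value) rows as Mermaid Sankey text (hypothetical helper)."""
    buffer = io.StringIO()
    # csv.writer wraps any name containing a comma in double quotes.
    csv.writer(buffer, lineterminator="\n").writerows(links)
    # Assumption: your Mermaid version supports the "sankey-beta" keyword.
    return "sankey-beta\n\n" + buffer.getvalue()


print(to_mermaid_sankey(LINKS))
```

Since the output is plain text, it can be pasted into docs that render Mermaid and reviewed like any other text change.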

Add detail to specific sections

Claude can expand on specific parts of the diagram while keeping other sections at their current level of detail, providing deeper understanding where you need it.

The implementation phase has a lot more steps than shown. Can you expand that section to include: technical discovery call, sandbox setup, data mapping session, initial configuration, testing phase, and training? Keep the other sections at their current level of detail.
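One way to picture this request is as a single phase opening into a group of sub-steps while its neighbors stay as single boxes. The sketch below expresses that as a Mermaid flowchart subgraph rather than a Sankey diagram, and assumes the six steps run in the order listed. The "Sales handoff" and "Go-live" phases and the expand_phase helper are hypothetical.

```python
# "Sales handoff" and "Go-live" are hypothetical neighboring phases.
PHASES = ["Sales handoff", "Implementation", "Go-live"]
# Steps come from the prompt; running them in sequence is an assumption.
STEPS = [
    "Technical discovery call",
    "Sandbox setup",
    "Data mapping session",
    "Initial configuration",
    "Testing phase",
    "Training",
]


def expand_phase(phases, target, steps):
    """Return Mermaid text with only `target` expanded (hypothetical helper)."""
    lines = ["flowchart TD"]
    for i, phase in enumerate(phases):
        if phase == target:
            # The expanded phase becomes a subgraph holding a chain of steps.
            lines.append(f"  subgraph p{i} [{phase}]")
            lines += [f'    p{i}s{j}["{step}"]' for j, step in enumerate(steps)]
            lines += [f"    p{i}s{j} --> p{i}s{j + 1}" for j in range(len(steps) - 1)]
            lines.append("  end")
        else:
            # Every other phase stays a single node.
            lines.append(f'  p{i}["{phase}"]')
    # Phase-to-phase edges use the same ids whether or not a phase is expanded.
    lines += [f"  p{i} --> p{i + 1}" for i in range(len(phases) - 1)]
    return "\n".join(lines)


print(expand_phase(PHASES, "Implementation", STEPS))
```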

Adjust the visual style

Claude can reorganize flow direction and apply color coding systems to separate different owners or stages in your diagram.

Can you reorganize this to flow left-to-right instead of top-to-bottom? Also use colors to distinguish different team owners—sales in blue, customer success in green, implementation in orange.
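If you keep a Mermaid flowchart copy of the diagram, both changes are small text edits: the direction keyword and one style class per team. Here is a minimal sketch; the hex codes, the step-to-owner assignments, and the styled_flowchart helper are assumptions for illustration.

```python
# Blue, green, and orange follow the prompt; the exact hex codes are assumed.
OWNER_COLORS = {
    "sales": "#3b82f6",
    "success": "#22c55e",
    "implementation": "#f97316",
}

# Hypothetical steps and owners.
STEPS = [
    ("Sales handoff", "sales"),
    ("Sandbox setup", "implementation"),
    ("Training", "success"),
]


def styled_flowchart(steps, direction="LR"):
    """Return Mermaid text colored by owner (hypothetical helper)."""
    # LR lays the chart out left-to-right; TD lays it out top-to-bottom.
    lines = [f"flowchart {direction}"]
    # The ::: suffix attaches the owner's style class to the node.
    lines += [f'  n{i}["{label}"]:::{owner}' for i, (label, owner) in enumerate(steps)]
    lines += [f"  n{i} --> n{i + 1}" for i in range(len(steps) - 1)]
    # One classDef per owner keeps each color defined in a single place.
    lines += [f"  classDef {owner} fill:{color}" for owner, color in OWNER_COLORS.items()]
    return "\n".join(lines)


print(styled_flowchart(STEPS))
```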

5. Tricks, tips, and troubleshooting

Extract structure from messy documentation

Your process document doesn't need perfect formatting. Claude identifies decision points, parallel workflows, and conditional logic from narrative descriptions, bullet lists, scattered emails, or step-by-step instructions. Upload what you have, and Claude can map the underlying process structure. From there, keep working with Claude to refine the map as needed.

Make edits as the process evolves

Set up a dedicated Project for process mapping, then upload your process documents and flowchart standards to Project Knowledge. When procedures change, start a new conversation in that Project and describe the updates. Claude maintains context on existing diagrams and your conventions, so it can update specific sections while keeping the rest consistent. Your flowcharts become living documentation that evolves with your organization instead of static snapshots you rebuild from scratch each time something changes.

6. Ready to try for yourself?

Upload any procedure document and see how quickly text-based processes become clear visual workflows your whole team can follow.