Create a sales proposal presentation

Create a polished client proposal deck with professional layouts, data visualizations, and cohesive design, then refine it through feedback until it matches your standards.

15 min · Sales · Claude

1. Describe the task

Claude can build complete presentation decks with thoughtful slide layouts, clean data visualizations, and consistent typography. Describe your proposal content and design preferences, and Claude creates a professional deck. Treat that first version as a draft rather than the finished deliverable, and plan to revise it a few times.

The conversation can continue as long as the work requires, so you can reference earlier decisions, reuse approaches that worked, and maintain consistency across rounds of feedback without starting over or re-explaining context.

I'm putting together a proposal deck for Midwest Regional Health, a healthcare network we've been in conversations with about our patient engagement platform.

Search my Google Drive for documents with "Midwest Regional" in the title. There should be discovery call notes, their RFP, and a competitive analysis we did. Also pull our standard pricing sheet.

Pull the relevant information to build out these slides: Make sure to include executive summary, their challenges, our solution and how it addresses their specific situation, implementation approach, pricing, case study (find a similar healthcare client we can reference), timeline and next steps. Keep the deck to about seven slides.

Design direction: Clean and professional, but not sterile. I want something modern and approachable while still appropriate for hospital executives. Use premium typography (not default fonts) and our brand colors from the logo I'm uploading. Make sure text is conservatively sized so nothing gets cut off, and verify that no elements overlap.

2. Give Claude context

Connect Claude to your files and provide brand assets so the proposal pulls from your actual client materials and reflects your visual identity.

Required context

Enable the Google Drive integration so Claude can search for and pull from your discovery notes, RFPs, competitive analysis, and past proposals. Upload your company logo so Claude can extract your brand colors and apply them consistently. If you have a past deck with the look you want, share it as a style reference, since showing works better than describing.

Past proposal slides (PPTX)
Discovery call notes (DOC)
Company logo (JPEG)

Optional context

For more complex, multi-step tasks, raise the effort level in the model menu, or turn on thinking if your model has that toggle. Either setting gives Claude more room to plan sophisticated layouts and a narrative structure that carries across the slides.

3. What Claude creates

Claude searches your connected files, synthesizes the relevant information, and delivers a complete proposal deck with professional layouts and consistent design, ready for refinement based on your feedback.

I found several relevant documents in your Drive: the Midwest Regional discovery call notes from October, their RFP response, your competitive analysis, and your standard pricing sheet. I've synthesized these into a proposal deck.

Sales Proposal – Midwest Regional Health (7 slides)

The design uses your brand's navy blue as the primary color with a warm teal accent. I've kept text conservatively sized throughout for projector readability and verified that no elements overlap.

Here's how I structured the content from your documents:

  • Executive summary pulls from your RFP response's recommendation section
  • Challenges slide uses the three pain points from your discovery notes: fragmented patient communication, 23% no-show rate, and staff burnout from manual outreach
  • Case study features Northern Health Partners (34% improvement in appointment adherence), the closest match to their situation from your past work

Let me know what's working and what you'd like adjusted.

4. Follow-up prompts

Continue the conversation with Claude to refine, expand, or explore further.

Tighten the slide your client reads first

Pricing is where hospital executives slow down, so give that slide its own pass.

The pricing slide is too dense. Split the implementation fee and the annual subscription into separate line items, and move the support details into a smaller note at the bottom. Keep the layout consistent with the rest of the deck.

Reframe the story around their goals

Their RFP already names what they care about, so borrow its language.

Rewrite the executive summary to lead with the three challenges from the discovery notes, then show how we address each one. Use the same terms their RFP uses for their goals, and keep it to four bullet points.

5. Tricks, tips, and troubleshooting

Reference earlier decisions as you iterate

The conversation holds context across many rounds of feedback. You can say "use the same layout approach as the challenges slide" or "go back to the color we used before" without re-explaining. This keeps iterations faster and more consistent.

Higher effort helps when synthesizing multiple sources

When Claude needs to pull from discovery notes, RFPs, and past proposals to build a cohesive narrative, a higher effort level gives it time to plan how the pieces fit together. The model also reasons through visual hierarchy and slide structure more carefully, so you spend less time fixing layouts and formatting. For decks with data visualizations or complex information, the difference in polish is noticeable.

Check the numbers before you present

Claude pulls figures from several documents at once, so a pricing line or a case study stat can come from an older version of a file. Before the deck goes to the client, verify the pricing slide and any quoted results, like the 34% improvement in appointment adherence, against the source documents in your Drive.
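
If you want a quick first pass, a short script can flag dollar amounts and percentages on a slide that do not appear in your current source documents. This is a minimal sketch, assuming you have copied the slide text and the source text into plain strings. The helper names (`figures`, `unverified`) and the dollar amounts are hypothetical and only for illustration; the 34% figure comes from the case study above.

```python
import re

# Matches dollar amounts such as $48,000 or $99.50, and percentages such as 34%.
FIGURE = re.compile(r"\$\d+(?:,\d{3})*(?:\.\d+)?|\d+(?:\.\d+)?%")


def figures(text):
    """Hypothetical helper: return the set of figures found in the text."""
    return set(FIGURE.findall(text))


def unverified(slide_text, sources):
    """Hypothetical helper: list slide figures that appear in no source."""
    known = set()
    for source in sources:
        known |= figures(source)
    return sorted(figures(slide_text) - known)


# Assumption: the dollar amounts below are made-up placeholders.
slide = "34% improvement in appointment adherence. Annual subscription: $48,000."
current_sources = [
    "Northern Health Partners: 34% improvement in appointment adherence.",
    "Annual subscription: $52,000.",
]

print(unverified(slide, current_sources))  # ['$48,000']
```

A figure that passes this check only appears somewhere in the sources, not necessarily next to the same label, so still read the pricing slide against the pricing sheet line by line.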

6. Ready to try for yourself?

Connect your Drive, point Claude to your client materials, and describe the deck you need. Claude synthesizes the content and handles the design, and you shape the deck through feedback until it meets your standards and is ready to present.