Create a volunteer management system

Create comprehensive volunteer documentation, including role descriptions, onboarding processes, communication templates, and tracking tools, to professionalize volunteer management and scale your program.

15 min · Operations · Claude

1. Describe the task

Claude can process complex information about your program and synthesize it into a detailed volunteer management system. Instead of piecing documents together over weeks, you can build a complete system in hours.

I run a nonprofit that provides tutoring and reading programs to elementary students in underserved communities. We currently have 45 volunteers, but our systems are fragmented: role descriptions are outdated, onboarding is inconsistent, and we track volunteers in scattered spreadsheets.

I need a complete volunteer program infrastructure that includes:

Role descriptions for:

  • Reading Tutors (work one-on-one with students weekly)
  • Reading Buddies (lead small group reading circles)
  • Event Coordinators (organize book fairs and literacy events)
  • Administrative Volunteers (data entry, scheduling, communications support)

Onboarding system including:

  • Welcome packet with program overview
  • Step-by-step onboarding process document
  • Training requirements and timelines
  • Background check procedures
  • Volunteer handbook with policies

Communication templates for:

  • Initial welcome email
  • Training reminders
  • Monthly volunteer newsletters
  • Recognition and appreciation messages
  • Check-in and feedback requests

Tracking system:

  • Volunteer database with contact info, roles, hours, certifications
  • Hours tracking and reporting
  • Training completion tracker
  • Impact metrics (students served, hours contributed)

Our volunteers range from college students to retirees. Most commit 2-4 hours per week. We require background checks for all roles and role-specific training. We serve 200 students across 3 schools.

Create professional, comprehensive documents that make our volunteer program feel organized and legitimate. Use clear formatting, maintain a warm but professional tone, and include practical guidance that both volunteers and staff can follow easily. Make these documents detailed enough to use immediately without extensive revision.

2. Give Claude context

To create volunteer infrastructure that matches your organization's specific needs and brand, provide context about your program structure and existing materials.

Required context

Provide Claude with any relevant information:

  • Organization name, mission, and program overview
  • Specific volunteer roles and responsibilities
  • Current volunteer numbers and student/client populations served
  • Training requirements and background check policies
  • Any existing branding, logos, or style guides (if available)
  • Communication preferences and organizational culture
  • Current background check providers

Foundation Organizational Overview (PDF)
Volunteer Program Handbook and Role Descriptions (PDF)

3. What Claude creates

Claude creates a complete volunteer program infrastructure with 4 core deliverables.

I've created a comprehensive volunteer program infrastructure with 4 core deliverables:

This document includes detailed descriptions for all four volunteer positions—Reading Tutors, Reading Buddies, Event Coordinators, and Administrative Volunteers. Each role includes purpose, key responsibilities, time commitment, qualifications, training requirements, and benefits. The descriptions are specific enough to set clear expectations while remaining welcoming to diverse applicants.

Complete Onboarding Guide
The onboarding guide provides a step-by-step process from initial inquiry through first assignment. It includes welcome materials, the full 4-week onboarding timeline with phase-by-phase activities, background check procedures, training modules, and a 15-page volunteer handbook covering policies, procedures, safety protocols, and program information.

Communication Templates
This template library includes 12 ready-to-use email and message templates covering welcome sequences, training reminders, monthly newsletters, check-in requests, appreciation messages, event invitations, and emergency communications. Each template includes customization guidance and suggested sending schedules.

Volunteer Tracking System
The Excel workbook provides a professional database system with five interconnected tabs: Volunteer Directory (contact info and roles), Hours Tracking (monthly logs with auto-calculations), Training Tracker (certification status with conditional formatting), Impact Dashboard (summary metrics and charts), and Reference Data (dropdown lists and lookup tables). The system includes formulas for automatic totals, visual indicators for status, and filtered views for easy reporting.

Together, these documents create a professional volunteer management system that scales with your program growth.
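To see how the interconnected tabs of a tracking workbook might feed one another, here is a minimal Python sketch rather than the workbook's actual Excel formulas. The volunteer IDs, training names, sample rows, and function names are hypothetical placeholders, and it assumes each role has a fixed set of required trainings.

```python
from collections import defaultdict

# Reference Data (assumption: hypothetical requirements per role).
REQUIRED_TRAINING = {
    "Reading Tutor": {"background_check", "tutor_training"},
    "Reading Buddy": {"background_check", "group_training"},
}

# Volunteer Directory: volunteer ID -> role (made-up sample rows).
directory = {"V01": "Reading Tutor", "V02": "Reading Buddy"}

# Hours Tracking: (volunteer ID, month, hours), made-up sample rows.
hours_log = [
    ("V01", "January", 8.0),
    ("V01", "February", 10.0),
    ("V02", "January", 12.0),
]

# Training Tracker: volunteer ID -> completed items (made-up sample rows).
completed = {
    "V01": {"background_check", "tutor_training"},
    "V02": {"background_check"},
}


def total_hours(log):
    """Sum logged hours per volunteer across all months."""
    totals = defaultdict(float)
    for volunteer_id, _month, hours in log:
        totals[volunteer_id] += hours
    return dict(totals)


def missing_training(volunteer_id):
    """Return the items required for this volunteer's role but not yet done."""
    required = REQUIRED_TRAINING[directory[volunteer_id]]
    return required - completed.get(volunteer_id, set())


def dashboard():
    """Roll the other tabs up into Impact Dashboard style summary metrics."""
    return {
        "volunteers": len(directory),
        "total_hours": sum(total_hours(hours_log).values()),
        "fully_trained": sum(1 for v in directory if not missing_training(v)),
    }


print(dashboard())  # {'volunteers': 2, 'total_hours': 30.0, 'fully_trained': 1}
```

In this sketch a shared volunteer ID links the tabs, so the dashboard computes its figures from the other tabs instead of storing its own copies.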

4. Follow-up prompts

Continue the conversation with Claude to refine, expand, or explore further.

Customize for Additional Roles

Add specialized volunteer positions to your program

Add role descriptions for two new positions: Curriculum Developer (volunteers who create lesson plans and reading activities) and Family Engagement Coordinator (volunteers who lead parent workshops and family literacy events). Use the same detailed format as the existing roles.

Build Program Evaluation

Measure volunteer program effectiveness

Create an evaluation system for our volunteer program, including quarterly volunteer satisfaction surveys, an annual program impact assessment, a volunteer retention metrics tracker, and a program improvement planning template. Include specific questions and analysis frameworks.

Generate Volunteer Recruitment Materials

Create materials to attract quality volunteers

Design volunteer recruitment materials including a one-page program overview flyer, social media post templates with different angles (student impact, volunteer experience, community benefit), a volunteer interest form, and talking points for recruitment presentations. Make them compelling and specific about impact.

5. Tricks, tips, and troubleshooting

Maintaining consistency across documents

These materials reference each other: the onboarding guide mentions roles from the role descriptions document, the templates use language from the handbook, and the tracking system uses the defined roles. When you update one document, review the related materials to keep them aligned. When policies change, you can ask Claude to "update the training timeline in the onboarding guide to reflect the new 6-week schedule."
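One way to spot leftovers after a change like that is to scan each document for timelines that no longer match. This is a minimal sketch, assuming the documents are available as plain text and timelines are written as "N-week"; the document names, sample sentences, and function name are hypothetical.

```python
import re

# Assumption: hypothetical document names and made-up sample text.
documents = {
    "onboarding_guide": "Volunteers complete the 6-week onboarding timeline.",
    "welcome_email": "Your 4-week onboarding starts Monday.",
    "handbook": "All roles require a background check.",
}


def stale_timelines(docs, current_weeks):
    """Map each document to any 'N-week' values that differ from current_weeks."""
    pattern = re.compile(r"(\d+)-week")
    stale = {}
    for name, text in docs.items():
        found = {int(n) for n in pattern.findall(text)}
        outdated = sorted(found - {current_weeks})
        if outdated:
            stale[name] = outdated
    return stale


print(stale_timelines(documents, 6))  # {'welcome_email': [4]}
```

The scan also flags unrelated durations, such as a 2-week notice policy, so treat its output as a list to review.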

Training staff to use the system

These documents are detailed enough that staff new to volunteer management can implement them. The onboarding guide walks through processes step-by-step, templates include customization instructions, and the Excel system uses clear labels and notes. Consider creating a simple "How to Use This System" overview document that orients staff to which materials to use when.

Scaling for program growth

Start with the core infrastructure for your current volunteer roles and numbers. As your program expands, ask Claude to "add materials for [new role]" or "expand the tracking system to include [new metric]." Building incrementally, with Claude keeping the materials consistent, is faster than creating everything at once or hiring consultants for each expansion phase.

6. Ready to try for yourself?

Transform your volunteer program from scattered systems to professional infrastructure. Claude creates the comprehensive, interconnected materials that make volunteer management scalable and effective.