Create brand assets

Generate professional business cards, flyers, and marketing materials that match your exact branding guidelines—ready to print or edit.

15 min · Marketing · Claude

1. Describe the task

Because Claude can read images, process design references, and write code, it can quickly generate visual materials that capture your preferred style across formats. It can turn ideas, handwritten sketches, or brand documents into custom assets and QR codes that are ready to edit or print.

Tell Claude what materials you need and upload your branding guidelines so it can match your visual identity.

I need two things for my coffee shop, Morning Ritual:

  1. Business card (3.5" × 2") with:
  • My contact info: 125 Hudson Street, New York, NY 10013, morningritualnyc.com
  • QR code to my website (make this with rounded corners instead of blocky squares—more organic and unique)
  • Print specs: 32pt cardstock, soft-touch coating, with bleeds and crop marks
  1. Matching flyer (18" × 24") that I can:
  • Edit in the future if needed
  • Print professionally for our storefront

Match my branding guidelines document I've uploaded. Follow the typography, colors, and spacing exactly. The design should feel dawn-inspired with soft watercolor circles, paper grain, and organic dispersion with a premium, hand-crafted feel. Make sure no elements overlap or run off the page. Evaluate and grade your work to make sure all these standards are met. If there is room for improvement in your designs, iterate until you've reached success.
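One way to picture the rounded QR code in this request is to draw each dark module as a rounded square instead of a sharp one. This is a minimal sketch, not the code Claude will necessarily write: it assumes a QR library has already encoded the URL into a true/false grid, and the function names, module size, and corner radius are hypothetical. The colors are the brown and cream from this example's palette.

```python
def in_finder(row, col, n):
    """True for cells inside the three 7x7 finder patterns of a QR code."""
    return ((row < 7 and col < 7)
            or (row < 7 and col >= n - 7)
            or (row >= n - 7 and col < 7))


def rounded_qr_svg(matrix, module=10, radius=3.5, quiet=4,
                   dark="#5F4738", light="#F9F7F3"):
    """Hypothetical helper: render a boolean QR grid as SVG with rounded modules."""
    n = len(matrix)
    size = (n + 2 * quiet) * module  # quiet = blank border, measured in modules
    parts = [
        f'<svg xmlns="http://www.w3.org/2000/svg" viewBox="0 0 {size} {size}">',
        f'<rect width="{size}" height="{size}" fill="{light}"/>',
    ]
    for row, cells in enumerate(matrix):
        for col, is_dark in enumerate(cells):
            if not is_dark:
                continue
            # Assumption: leave finder patterns square so scanners locate the code easily.
            rx = 0 if in_finder(row, col, n) else radius
            x, y = (col + quiet) * module, (row + quiet) * module
            parts.append(
                f'<rect x="{x}" y="{y}" width="{module}" height="{module}" '
                f'rx="{rx}" fill="{dark}"/>'
            )
    parts.append("</svg>")
    return "\n".join(parts)


# Placeholder 21x21 checkerboard: NOT a scannable code, it only exercises the drawing.
placeholder = [[(r + c) % 2 == 0 for c in range(21)] for r in range(21)]
svg = rounded_qr_svg(placeholder)
```

Stylized modules can make a code harder to read, so scan a printed proof with a few phones before ordering the full run.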

2. Give Claude context

Your brand guidelines document gives Claude the specific details it needs to maintain visual consistency. These can include your typography choices (fonts, sizes, weights), color palette (hex codes and when to use each color), spacing rules (margins, padding, hierarchy), and aesthetic direction (mood, style, design principles).
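To see how concrete those four categories can get, here is a rough sketch of a guide written as structured data, with a quick completeness check. The hex codes and aesthetic terms come from this Morning Ritual example; the font names, sizes, weights, color usage notes, spacing values, and function name are placeholders, so substitute your own.

```python
import re

BRAND = {
    # Hypothetical fonts, sizes, and weights.
    "typography": {
        "heading": {"font": "Example Serif", "size_pt": 18, "weight": 600},
        "body": {"font": "Example Sans", "size_pt": 9, "weight": 400},
    },
    # Hex codes are from the example; the "use" notes are assumptions.
    "colors": {
        "dark_brown": {"hex": "#5F4738", "use": "headings"},
        "light_brown": {"hex": "#8B7355", "use": "secondary text"},
        "cream": {"hex": "#F9F7F3", "use": "backgrounds"},
    },
    # Hypothetical spacing values, in inches.
    "spacing": {"margin_in": 0.125, "padding_in": 0.1},
    "aesthetic": ["dawn-inspired", "soft watercolor circles", "paper grain"],
}

REQUIRED = ("typography", "colors", "spacing", "aesthetic")


def check_guide(guide):
    """Hypothetical helper: list missing sections and malformed hex codes."""
    problems = [f"missing section: {key}" for key in REQUIRED if not guide.get(key)]
    for name, color in guide.get("colors", {}).items():
        if not re.fullmatch(r"#[0-9A-Fa-f]{6}", color["hex"]):
            problems.append(f"bad hex code: {name}")
    return problems


print(check_guide(BRAND))  # prints []
```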

Required context

Upload your brand or style guidelines so Claude can match your exact visual identity—typography, colors, spacing, and overall aesthetic. In this case, the style guide is uploaded as a PDF.

Style guide (PDF)

3. What Claude creates

Claude generates files that match your branding guidelines—ready to send to the printer or edit yourself.

I'll create your Morning Ritual materials following your branding guidelines.

Your deliverables:

  1. Business Card PDF – morning_ritual_business_card.pdf Print-ready 3.5" × 2" with 1/8" bleeds, crop marks, watercolor-style dispersed background circles (inspired by painterly aesthetics), paper grain texture, layered typography with letterpress-style depth, and an elegant QR code with rounded corners. Specs included for 32pt cardstock with soft-touch coating.

  2. QR Code – morning_ritual_qr.png High-resolution QR code with rounded corners for organic, elegant appearance. Link to your website.

  3. Promotional Flyer PDF – morning_ritual_poster.pdf Print-ready 18" × 24" with watercolor-inspired dispersed circles, paper grain texture, layered typography with depth, brand values, and complete contact details. CMYK color, 300 DPI, ready for professional printing.

All materials feature painterly watercolor aesthetics with soft dispersed circles, paper grain texture for tactile feel, and layered typography that creates letterpress-style depth. Warm browns (#5F4738, #8B7355), cream backgrounds (#F9F7F3), terracotta and beige accents. No overlapping elements, proper spacing throughout, print-ready specifications included.
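If you want to sanity-check the files before sending them to a printer, the arithmetic behind these specs is simple: bleed is added on both sides of each trim dimension, and crop marks line up with the trim edges. This sketch assumes the card's 1/8" bleed also applies to the flyer and the flyer's 300 DPI also applies to the card; the mark offset, mark length, and function names are likewise assumptions, so confirm them against your printer's template.

```python
def canvas_pixels(trim_w, trim_h, bleed=0.125, dpi=300):
    """Hypothetical helper: pixel size of the artwork, bleed included (inputs in inches)."""
    return round((trim_w + 2 * bleed) * dpi), round((trim_h + 2 * bleed) * dpi)


def crop_marks(trim_w, trim_h, offset=0.125, length=0.25):
    """Hypothetical helper: two line segments per corner, origin at the trim's lower left.

    Assumption: marks start at the bleed edge (offset) and run 0.25" outward.
    """
    marks = []
    for x, sx in ((0, -1), (trim_w, 1)):
        for y, sy in ((0, -1), (trim_h, 1)):
            # Horizontal mark, aligned with the top or bottom trim edge.
            marks.append(((x + sx * offset, y), (x + sx * (offset + length), y)))
            # Vertical mark, aligned with the left or right trim edge.
            marks.append(((x, y + sy * offset), (x, y + sy * (offset + length))))
    return marks


print(canvas_pixels(3.5, 2))    # prints (1125, 675)
print(canvas_pixels(18, 24))    # prints (5475, 7275)
print(len(crop_marks(3.5, 2)))  # prints 8
```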

4. Follow-up prompts

Continue the conversation with Claude to refine, expand, or explore further.

Create a brand document for future work

After your design collaboration, ask Claude to create a reference document from the insights shared throughout the chat. This turns your conversation into reusable knowledge you can provide whenever you work with Claude in the future.

Based on our conversation and the materials you just created, write a comprehensive brand guidelines document that captures: color palette with exact hex codes and usage rules, typography specifications (fonts, sizes, weights, spacing), the watercolor and letterpress aesthetic principles, paper grain texture approach, and how to maintain this handcrafted quality. Save this so future conversations can reference it instead of the original files.

Extend your brand to digital

Ask Claude to digitize your existing print materials and create new digital content to build an online presence.

Create an HTML page that matches the aesthetic of these print materials—same watercolor circles, paper grain texture effect, layered typography. Include: hero section with the logo, menu with prices, location and hours, and the same elegant feel as the cards. Then walk me through how to deploy it on Netlify or GitHub Pages.
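For a sense of how the print textures might translate to the web, this sketch builds a hero background from two standard SVG filters: a Gaussian blur for the watercolor circles and fractal noise for the paper grain. It is one possible approach, not what Claude will necessarily return; the function name, circle count, radii, opacities, and filter settings are all assumptions to tune by eye.

```python
import random


def watercolor_background(width=1200, height=600, count=12, seed=7):
    """Hypothetical helper: cream SVG with blurred circles and a grain overlay."""
    rng = random.Random(seed)  # fixed seed keeps the layout the same on every run
    palette = ["#8B7355", "#5F4738"]
    # Assumed radius range and opacity for the circles.
    circles = "\n  ".join(
        f'<circle cx="{rng.randint(0, width)}" cy="{rng.randint(0, height)}" '
        f'r="{rng.randint(40, 160)}" fill="{rng.choice(palette)}" '
        f'opacity="0.15" filter="url(#soft)"/>'
        for _ in range(count)
    )
    # "soft" blurs circle edges; "grain" generates desaturated noise (assumed settings).
    return f"""<svg xmlns="http://www.w3.org/2000/svg" viewBox="0 0 {width} {height}"
     preserveAspectRatio="xMidYMid slice">
  <defs>
    <filter id="soft" x="-50%" y="-50%" width="200%" height="200%">
      <feGaussianBlur stdDeviation="18"/>
    </filter>
    <filter id="grain">
      <feTurbulence type="fractalNoise" baseFrequency="0.8" numOctaves="3"/>
      <feColorMatrix type="saturate" values="0"/>
    </filter>
  </defs>
  <rect width="100%" height="100%" fill="#F9F7F3"/>
  {circles}
  <rect width="100%" height="100%" filter="url(#grain)" opacity="0.08"/>
</svg>"""


# The SVG fills the hero section and the heading sits on top of it.
page = f"""<!DOCTYPE html>
<html lang="en">
<head>
<meta charset="utf-8">
<title>Morning Ritual</title>
<style>
  .hero {{ position: relative; height: 60vh; display: grid; place-items: center; }}
  .hero svg {{ position: absolute; inset: 0; width: 100%; height: 100%; }}
  .hero h1 {{ position: relative; color: #5F4738; }}
</style>
</head>
<body>
<section class="hero">{watercolor_background()}<h1>Morning Ritual</h1></section>
</body>
</html>"""

print(page)
```

Saving the output as index.html gives you a single static file, which is the kind of page Netlify and GitHub Pages can host.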

5. Tricks, tips, and troubleshooting

Prevent layout issues upfront

Include audit instructions in your initial prompt: "Make sure no elements overlap, nothing extends past the bleed area, all text stays within safe margins, and the QR code has clear space around it." This prompts Claude to review its work thoroughly on the first attempt, reducing the need for revisions.
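Each of those audit instructions can be reduced to a bounding-box check. This is a minimal sketch, assuming every element is approximated by a rectangle in inches; the class, element positions, 1/8" safe margin, and 0.1" QR clearance are hypothetical values for illustration.

```python
from dataclasses import dataclass, replace
from itertools import combinations


@dataclass(frozen=True)
class Box:
    """Hypothetical bounding box; kind is "background", "text", or "qr"."""
    name: str
    kind: str
    x: float
    y: float
    w: float
    h: float

    def grow(self, d):
        return replace(self, x=self.x - d, y=self.y - d, w=self.w + 2 * d, h=self.h + 2 * d)

    def overlaps(self, o):
        return (self.x < o.x + o.w and o.x < self.x + self.w
                and self.y < o.y + o.h and o.y < self.y + self.h)

    def inside(self, o):
        return (self.x >= o.x and self.y >= o.y
                and self.x + self.w <= o.x + o.w and self.y + self.h <= o.y + o.h)


def audit(elements, trim, bleed=0.125, safe=0.125, qr_clear=0.1):
    """Return a list of layout problems (safe and qr_clear defaults are assumptions)."""
    problems = []
    for e in elements:
        if not e.inside(trim.grow(bleed)):
            problems.append(f"{e.name} extends past the bleed")
        if e.kind == "text" and not e.inside(trim.grow(-safe)):
            problems.append(f"{e.name} is outside the safe margin")
    # Backgrounds sit behind everything, so they are exempt from overlap checks.
    foreground = [e for e in elements if e.kind != "background"]
    for a, b in combinations(foreground, 2):
        if a.overlaps(b):
            problems.append(f"{a.name} overlaps {b.name}")
    for qr in (e for e in foreground if e.kind == "qr"):
        for e in foreground:
            if e is not qr and qr.grow(qr_clear).overlaps(e):
                problems.append(f"{e.name} is inside the QR clear space")
    return problems


card = Box("card", "background", 0, 0, 3.5, 2)
layout = [  # hypothetical positions
    Box("wash", "background", -0.125, -0.125, 3.75, 2.25),
    Box("name", "text", 0.25, 1.2, 1.8, 0.5),
    Box("address", "text", 0.25, 0.3, 2.0, 0.4),
    Box("qr", "qr", 2.3, 0.3, 0.9, 0.9),
]
print(audit(layout, card))  # prints ['address is inside the QR clear space']
```

Here nothing overlaps outright, but the address ends 0.05" from the QR code, which is the kind of near miss that is easy to overlook by eye.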

Use reference files to bypass lengthy prompts

Upload brand styling documents and screenshots of designs you want to match rather than describing them in words. Tell Claude "match this visual approach" and it quickly interprets the aesthetic—typography style, color relationships, spacing rhythm, overall mood. Visual examples capture subtle qualities that are difficult to articulate in text.

Create a Skill for consistent quality

After refining these materials to your satisfaction, turn the workflow into a reusable Skill. Have a conversation with Claude about creating a Skill that captures your specific branding approach, then upload your style guidelines and reference documents to it. Future design requests then apply this expertise automatically, so you don't have to explain it again.
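As a rough idea of what that Skill might contain, this sketch assumes the layout of a folder holding a SKILL.md file (a name and description in YAML frontmatter, followed by instructions) plus a subfolder for reference files. The Skill name, wording, subfolder name, and function name are hypothetical; check the current Skills documentation for the exact requirements.

```python
import tempfile
from pathlib import Path

# Hypothetical name, description, and instructions.
SKILL_MD = """---
name: morning-ritual-brand
description: Apply Morning Ritual branding to print and web design requests.
---

# Morning Ritual brand

- Follow the style guide in references/ for typography, colors, and spacing.
- Use soft watercolor circles, paper grain, and layered typography.
- Before delivering, check overlaps, bleed, safe margins, and QR clear space.
"""


def scaffold_skill(parent):
    """Hypothetical helper: create the Skill folder and return its path."""
    root = Path(parent) / "morning-ritual-brand"
    # Assumed location for the style guide PDF and other reference documents.
    (root / "references").mkdir(parents=True, exist_ok=True)
    (root / "SKILL.md").write_text(SKILL_MD, encoding="utf-8")
    return root


skill_dir = scaffold_skill(tempfile.mkdtemp())
print(sorted(p.name for p in skill_dir.iterdir()))  # prints ['SKILL.md', 'references']
```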

6. Ready to try for yourself?

Bring your ideas to Claude and create brand materials you can edit or send to production.