Create custom course materials

Transform handwritten equations and notes into formatted LaTeX documents without manual typesetting.

10 min · Education · Claude

1. Describe the task

Claude can read images of handwritten work and translate the mathematical notation into LaTeX, so you can focus on refining your pedagogy instead of wrestling with typesetting commands and box formatting.
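
To make that translation concrete, here is a minimal sketch of how a few handwritten lines of integration by parts might look once typeset. The worked problem is a hypothetical one chosen for illustration, and Claude's actual markup may differ.

```latex
\documentclass{article}
\usepackage{amsmath} % provides the align* environment

\begin{document}

% Hypothetical handwritten note: integrate x e^x by parts
Let $u = x$ and $dv = e^{x}\,dx$, so $du = dx$ and $v = e^{x}$.

% Each & marks the alignment point, so the equals signs line up vertically
\begin{align*}
  \int x e^{x}\,dx &= uv - \int v\,du \\
                   &= x e^{x} - \int e^{x}\,dx \\
                   &= (x - 1)e^{x} + C
\end{align*}

\end{document}
```

Details such as the thin space (\,) before dx and the aligned equals signs are the kind of typesetting work you would otherwise do by hand.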

Describe the course materials you want Claude to create from your handwritten notes and course objectives. For example:

I'm a math professor converting my handwritten integration notes into professional course materials. I have:

  • Handwritten notes with equations
  • A typed outline of topics

Craft a professional-looking LaTeX document, resembling a published textbook page with colored boxes and precise equations, then convert it to PDF.

2. Give Claude context

To begin, give Claude the source material it needs to create your course content.

Required context

Upload photos of handwritten notes or equations or any relevant existing course materials.

Click the (+) button in the chat bar to browse and upload your files, or drag and drop them into the chat box.

  • Handwritten notes (JPEG)
  • Class syllabus (PDF)

3. What Claude creates

Claude generates a complete LaTeX document and a print-ready PDF, with professional typography, colored boxes, and typeset formulas that you can hand to students. A sample response:

I've created your professional calculus textbook chapter on Integration Techniques with the visual design you requested.

Documents Created:

  1. LaTeX Source Code
    View calculus-integration-chapter.tex Complete LaTeX document with all the packages configured for colored boxes, professional fonts, and mathematical notation. You can edit this directly or use it as a template for additional chapters.
  2. Compiled PDF
    View calculus-integration-chapter.pdf 6-page professional textbook showing the final formatted result with all visual elements rendered.

The document compiles cleanly and matches the visual quality of published calculus textbooks. All your whiteboard content has been converted to proper LaTeX with the colored boxes and professional design you wanted.
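
The generated source is not reproduced on this page, so the following is only a rough sketch of how such a chapter file could be organized. The document class, package choices, colors, section title, and label name are all assumptions rather than the contents of the actual file.

```latex
\documentclass[11pt]{report}      % assumed class; provides \chapter
\usepackage[T1]{fontenc}
\usepackage{lmodern}              % assumed font choice
\usepackage[margin=1in]{geometry}
\usepackage{amsmath}              % provides \eqref
\usepackage{tcolorbox}            % colored boxes

\begin{document}

\chapter{Integration Techniques}
\section{Substitution} % hypothetical first section

% A light blue box with a darker frame sets the rule apart from the text
\begin{tcolorbox}[colback=blue!5, colframe=blue!60!black,
                  title=Substitution rule]
If $u = g(x)$ is differentiable and $f$ is continuous on the range of $g$, then
\begin{equation}\label{eq:substitution}
  \int f(g(x))\,g'(x)\,dx = \int f(u)\,du.
\end{equation}
\end{tcolorbox}

Applying \eqref{eq:substitution} with $u = x^{2}$ and $du = 2x\,dx$ gives
\[
  \int 2x\cos(x^{2})\,dx = \int \cos u\,du = \sin(x^{2}) + C.
\]

\end{document}
```

If you edit the source and rebuild it yourself, run pdflatex calculus-integration-chapter.tex twice: the first pass records labels and the second resolves references to them.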

4. Follow-up prompts

Continue the conversation with Claude to refine, expand, or explore further.

Enhance visual design

Go beyond the basics with design elements such as margin notes, visual hierarchy, and call-out boxes. Claude applies design thinking to make the content more functional and engaging.

Add margin notes with key insights, a visual table of contents at the chapter start, and use different shading for 'Quick Check' boxes where students can test understanding before moving forward.
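
The three elements in that prompt could be built along the lines of this sketch. The insight command, the quickcheck environment, the colors, and the margin sizes are hypothetical, and the chapter contents box is assembled by hand from cross-references rather than generated by a dedicated package.

```latex
\documentclass[11pt]{report}
% Assumed layout: a wide right margin leaves room for margin notes
\usepackage[left=1in, right=2.5in, top=1in, bottom=1in,
            marginparwidth=1.75in, marginparsep=0.25in]{geometry}
\usepackage{tcolorbox}

% Hypothetical helper: a small, left-aligned margin note
\newcommand{\insight}[1]{%
  \marginpar{\raggedright\small\textbf{Key insight.} #1}}

% Hypothetical environment: warm shading distinguishes self-test boxes
\newtcolorbox{quickcheck}{colback=yellow!10, colframe=orange!70!black,
  fonttitle=\bfseries, title=Quick Check}

\begin{document}

\chapter{Integration Techniques}

% Hand-built contents box: numbers and pages come from the section labels
\begin{tcolorbox}[colback=blue!5, colframe=blue!60!black,
                  title=In this chapter]
\ref{sec:parts}\quad Integration by Parts \dotfill \pageref{sec:parts}
\end{tcolorbox}

\section{Integration by Parts}\label{sec:parts}

Integration by parts reverses the product rule.%
\insight{Pick $u$ so that differentiating it makes it simpler.}

\begin{quickcheck}
For $\int x\cos x\,dx$, which factor would you choose as $u$, and why?
\end{quickcheck}

\end{document}
```

Margin notes made with \marginpar belong in the running text; they cannot be placed inside a box such as quickcheck.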

Generate matching problem sets

Create practice materials that complement your chapter. Claude generates exercises organized by difficulty, with scaffolding or solution templates suited to each level.

Create a separate homework assignment document with 15 integration by parts problems organized by difficulty. Include worked solution templates showing the u and dv selection, but leave the actual integration steps blank for students to complete.
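
One way such a template might be written is sketched here with three sample problems instead of 15. The ibpproblem and answerblank commands, the difficulty labels, and the problems themselves are hypothetical.

```latex
\documentclass{article}
\usepackage[margin=1in]{geometry}
\usepackage{enumitem} % [resume] continues numbering across lists

% Hypothetical helper: an underlined gap for students to fill in
\newcommand{\answerblank}{\underline{\hspace{3cm}}}

% Hypothetical template. Arguments: integrand, u, and dv (without the dx)
\newcommand{\ibpproblem}[3]{%
  \item $\displaystyle\int #1\,dx$
  \par\medskip
  \begin{tabular}{ll}
    $u = #2$            & $dv = #3\,dx$      \\[1.5ex] % given
    $du =$ \answerblank & $v =$ \answerblank           % left blank
  \end{tabular}
  \par\vspace{3.5cm}% working space for the integration steps
}

\begin{document}

\section*{Basic}
\begin{enumerate}
  \ibpproblem{x\sin x}{x}{\sin x}
\end{enumerate}

\section*{Intermediate}
\begin{enumerate}[resume]
  \ibpproblem{x\ln x}{\ln x}{x}
\end{enumerate}

\section*{Challenging}
\begin{enumerate}[resume]
  % Needs two rounds of parts, then solving for the original integral
  \ibpproblem{e^{x}\sin x}{\sin x}{e^{x}}
\end{enumerate}

\end{document}
```

Because the layout lives in one command, each extra problem takes a single line, and changing the working space updates the whole assignment.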

5. Tricks, tips, and troubleshooting

Specify visual elements explicitly

For a polished, publisher-quality look, tell Claude to use the tcolorbox package for colored theorem and example boxes instead of LaTeX's plain framed boxes. The package gives you control over colors, borders, rounded corners, and spacing, which makes materials look professionally typeset.
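
As a minimal comparison, this sketch sets a plain framed box next to numbered tcolorbox theorem and example boxes. The environment names, label prefixes, colors, and dimensions are assumptions to adjust to taste.

```latex
\documentclass{article}
\usepackage{tcolorbox}
\tcbuselibrary{theorems} % provides \newtcbtheorem

% Hypothetical theorem box: blue, rounded corners, numbered within sections
\newtcbtheorem[number within=section]{theorembox}{Theorem}{%
  colback=blue!5, colframe=blue!60!black, fonttitle=\bfseries,
  arc=3mm,                        % corner radius
  boxrule=0.8pt,                  % border thickness
  left=4mm, right=4mm,            % inner padding
  before skip=12pt, after skip=12pt}{thm}

% Hypothetical example box: green, square corners, shares the theorem counter
\newtcbtheorem[use counter from=theorembox]{examplebox}{Example}{%
  colback=green!5, colframe=green!40!black, fonttitle=\bfseries,
  sharp corners}{ex}

\begin{document}

\section{Integration by Parts}

% Standard LaTeX frame, shown for comparison
\noindent\fbox{\parbox{0.9\linewidth}{$\int u\,dv = uv - \int v\,du$}}

% Arguments are the title and the label; the full label becomes thm:parts
\begin{theorembox}{Integration by Parts}{parts}
\[ \int u\,dv = uv - \int v\,du \]
\end{theorembox}

\begin{examplebox}{Natural logarithm}{log}
Apply Theorem~\ref{thm:parts} with $u = \ln x$ and $dv = dx$:
\[ \int \ln x\,dx = x\ln x - \int 1\,dx = x\ln x - x + C \]
\end{examplebox}

\end{document}
```

Naming options like these in your prompt (corner radius, border thickness, shared numbering) leaves less for Claude to guess.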

Frame the request around a design standard

Name the quality level you want to avoid default-looking output. Instead of "create a LaTeX document," say "design this like a premium calculus textbook from a major publisher" or "match the visual sophistication of Stewart's Calculus."

Use projects for consistency across chapters

If you're converting multiple chapters, create a Project that maintains context across conversations. Claude remembers your visual preferences, theorem numbering scheme, color choices, and formatting standards.
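
One optional complement, sketched here as a suggestion rather than a required step, is to keep those standards in a small style file that every chapter loads. The file name coursestyle.sty, the color name and value, and the numbering scheme are all hypothetical.

```latex
% Writes the hypothetical style file on first compile (if it does not
% already exist), so this example runs as a single document
\begin{filecontents*}{coursestyle.sty}
\NeedsTeXFormat{LaTeX2e}
\ProvidesPackage{coursestyle}
\RequirePackage{tcolorbox}
\tcbuselibrary{theorems}
% Assumed course color, defined once for all chapters
\definecolor{courseprimary}{HTML}{1F4E79}
% Assumed numbering scheme: Theorem <chapter>.<n>
\newtcbtheorem[number within=chapter]{theorem}{Theorem}{%
  colback=courseprimary!5, colframe=courseprimary,
  fonttitle=\bfseries}{thm}
\end{filecontents*}

\documentclass{report}    % the style file expects a class with chapters
\usepackage{coursestyle}  % the only styling line each chapter needs

\begin{document}

\chapter{Integration Techniques}

\begin{theorem}{Fundamental Theorem of Calculus}{ftc}
If $f$ is continuous on $[a, b]$ and $F' = f$ there, then
\[ \int_{a}^{b} f(x)\,dx = F(b) - F(a). \]
\end{theorem}

\end{document}
```

Adding a file like this to the Project gives Claude a concrete reference for your conventions, and editing it restyles every chapter on the next compile.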

6. Ready to try for yourself?

Use Claude to turn your handwritten notes and whiteboard lectures into professional, textbook-quality materials that are accessible to every student.