Create digital recipe cards

Turn handwritten family recipes into digitally formatted recipes to save and share.

15 min · Personal · Claude

1. Describe the task

Claude's vision capabilities let it read images such as photos, screenshots, diagrams, and handwritten notes. Upload your recipe and Claude extracts the text, adds helpful context about ingredients or techniques, and creates a digital recipe card you can use and share.

Ask Claude to create a clean, typed version of the recipe, or request a formatted card that preserves the recipe's vintage character while making it readable. For example:

Read this recipe and turn it into something I can share with family. Decode the handwriting, convert vague measurements into precise amounts, and write clear steps.

Create an interactive recipe artifact (for digital sharing). Include:

  • A serving size adjuster that dynamically scales ingredient amounts
  • A small, elegantly integrated "Explore the Tradition" box with buttons that fetch cultural facts when clicked
  • The original handwritten recipe displayed at the end in a museum-quality frame
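Converting vague measurements into precise amounts means choosing a convention for each term, so it's worth checking which values end up on your card. Here is a minimal sketch of the idea, not how Claude does it internally. The names `VAGUE_UNITS_IN_TSP` and `to_teaspoons` are hypothetical, and the values (a pinch as 1/16 teaspoon, a dash as 1/8 teaspoon) are assumed kitchen conventions rather than fixed standards.

```python
from fractions import Fraction
from typing import Optional

# Assumption: hypothetical lookup table of vague terms, in teaspoons.
# The values are rough kitchen conventions, not fixed standards.
VAGUE_UNITS_IN_TSP = {
    "pinch": Fraction(1, 16),
    "dash": Fraction(1, 8),
}


def to_teaspoons(count: int, unit: str) -> Optional[Fraction]:
    """Hypothetical helper: return teaspoons, or None for an unknown term."""
    per_unit = VAGUE_UNITS_IN_TSP.get(unit.lower())
    if per_unit is None:
        return None  # Flag the term for a person instead of guessing.
    return count * per_unit


print(to_teaspoons(2, "pinch"))    # 1/8
print(to_teaspoons(1, "handful"))  # None
```

A term like "handful" depends on whose hand and which ingredient, so the sketch leaves it unresolved. That is the kind of amount to confirm with a relative who has made the dish.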

2. Give Claude context

Provide the recipe so Claude can read the handwriting, interpret abbreviations, and work out the structure, even when the card is faded or damaged.

Required context

Upload a photo or file of your recipe card.
Click the (+) button in the chat bar to browse your files, or drag and drop them into the chat box. Claude supports various upload formats.

Recipe image (JPEG)

3. What Claude creates

Claude delivers a recipe artifact with an interactive serving size adjuster, clear instructions, and cooking insights that honor the original while making it practical to cook from and share. A sample response:

Perfect! I've created your family recipe in two complete formats:

What you're getting:

  1. Interactive HTML artifact — Share this link with family or view on any device. Includes:
  • Complete recipe with scaled ingredient measurements
  • Serving size adjuster that automatically recalculates quantities
  • "Explore the Tradition" section with cultural context about the dish
  • Your original handwritten recipe displayed at the bottom in a museum-quality presentation

The artifact preserves the recipe's character while making it fully usable for modern cooking.
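The arithmetic behind a serving size adjuster is a single ratio: each amount is multiplied by the target servings divided by the original servings. The sketch below shows that step so you can spot-check the artifact's numbers. It assumes a made-up four-serving recipe, the helpers `scale` and `as_mixed_number` are hypothetical, and the HTML artifact itself would run its own code in the browser.

```python
from fractions import Fraction


def scale(amount: Fraction, base_servings: int, target_servings: int) -> Fraction:
    """Hypothetical helper: amount * target_servings / base_servings."""
    if base_servings <= 0 or target_servings <= 0:
        raise ValueError("servings must be positive")
    return amount * Fraction(target_servings, base_servings)


def as_mixed_number(amount: Fraction) -> str:
    """Hypothetical helper: format 9/4 as '2 1/4', the way a recipe card would."""
    whole, remainder = divmod(amount.numerator, amount.denominator)
    if remainder == 0:
        return str(whole)
    part = f"{remainder}/{amount.denominator}"
    return part if whole == 0 else f"{whole} {part}"


# Assumption: made-up ingredients and amounts for a four-serving recipe.
recipe = [
    ("rice", Fraction(3, 2), "cup"),
    ("olive oil", Fraction(2), "tbsp"),
    ("salt", Fraction(1, 2), "tsp"),
]

# Scale from four servings to six.
for name, amount, unit in recipe:
    print(as_mixed_number(scale(amount, 4, 6)), unit, name)
# 2 1/4 cup rice
# 3 tbsp olive oil
# 3/4 tsp salt
```

Exact fractions keep the results in the form measuring cups use (2 1/4 rather than 2.25). The ratio applies to ingredient amounts only; cooking times and pan sizes generally don't scale the same way.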

4. Follow-up prompts

Continue the conversation with Claude to refine, expand, or explore further.

Request culinary deep dives

Turn any recipe into a cooking lesson. Claude can explain the reasoning and science behind each step so you understand what's actually happening in the pan.

Give me a more detailed walkthrough of the entire recipe. Explain the technique behind the sofrito base—why does the order of adding vegetables matter? What's happening chemically when I brown the rice first?

Quickly create shopping lists

With Claude for iOS, you can add to-do or shopping items directly to an existing list in your Reminders app. Claude can pull specific pieces out of longer content and reorganize them for a different purpose, like turning a recipe into a shopping list saved to your phone.

I'm making this recipe this week. Create a shopping list with all the ingredients I need, organized by store section, and add the items to my grocery list in my Reminders app. Then, add a reminder to go to the grocery store after work.
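Organizing a list by store section amounts to sorting each ingredient into a category and dropping repeats. A minimal sketch of that reorganizing step follows, assuming a made-up `STORE_SECTIONS` table and a hypothetical `group_by_section` helper. It only illustrates the grouping and does not write to Reminders.

```python
from collections import defaultdict

# Assumption: hypothetical mapping; real store layouts differ.
STORE_SECTIONS = {
    "onion": "Produce",
    "garlic": "Produce",
    "rice": "Pantry",
    "olive oil": "Pantry",
}


def group_by_section(ingredients: list) -> dict:
    """Hypothetical helper: group ingredients by section, skipping duplicates."""
    grouped = defaultdict(list)
    for item in ingredients:
        # Anything missing from the table goes under "Other" so it isn't lost.
        section = STORE_SECTIONS.get(item.lower(), "Other")
        if item not in grouped[section]:
            grouped[section].append(item)
    return dict(grouped)


# Assumption: made-up ingredient list, with "onion" appearing twice.
items = ["onion", "rice", "garlic", "olive oil", "saffron", "onion"]
for section, names in group_by_section(items).items():
    print(f"{section}: {', '.join(names)}")
# Produce: onion, garlic
# Pantry: rice, olive oil
# Other: saffron
```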

Create a complete recipe collection

Build a family cookbook from multiple recipes, with matching structure, tone, and level of detail. Claude can take documents in different formats and apply the same design and layout across all of them so they look like they belong together.

I'm uploading five more family recipes. Format them to match this first one exactly—same layout, typography, color palette—so they feel like a cohesive collection. Create a table of contents page too.

5. Tricks, tips, and troubleshooting

Learn more about the recipe

Missing ingredients or steps? Enable Web Search and tell Claude to look online: "The ingredient list is water-damaged. Search the web for traditional recipes and intelligently fill gaps based on what's visible and authentic preparation methods." If you have the new Claude experience, there's no web search toggle; Claude searches the web when it helps.

For a deeper investigation, enable Research from the (+) menu in the chat bar. It pulls from the web and all relevant connected tools and delivers comprehensive answers with citations. Most reports finish in 5 to 15 minutes, and a complex investigation can take up to 45 minutes, with Claude working in the background as it searches.

Use Research when you want the full context around a recipe. Claude can pull from culinary databases, historical sources, and your own saved recipes across connected tools, then synthesize everything into a cited report.

Raise the visual quality to match your taste

Claude's default output can look generic. For a more distinctive design, guide it toward your quality bar. For example, try referencing the standard you're aiming for ("make this look like work from a top design agency"), framing the task through an expert's perspective ("approach this as an experienced designer would"), or asking Claude to grade its output against quality criteria. Getting to your preferred design can take a few rounds: when something feels basic, pinpoint what's missing and ask for targeted improvements.

Process batches of recipes with consistent formatting

When you need Claude to format multiple items the same way, you can upload them together and specify "use the same template, typography, and color scheme across all of these." Claude will apply consistent formatting. This works for recipe cards, product sheets, team profiles, or any collection where visual consistency matters.
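"Use the same template" means the layout is defined once and only the content changes from card to card. The sketch below shows that separation, assuming a deliberately bare HTML layout. The `CARD` template, the `card` class name, the `render_card` helper, and the recipes are all hypothetical, and a card Claude produces would likely be more elaborate.

```python
from html import escape
from string import Template

# Assumption: hypothetical layout shared by every card in the batch.
CARD = Template('<article class="card"><h2>$title</h2><ul>$items</ul></article>')


def render_card(title: str, ingredients: list) -> str:
    """Hypothetical helper: fill the shared template with one recipe."""
    # escape() keeps characters such as "&" from being read as markup.
    items = "".join(f"<li>{escape(item)}</li>" for item in ingredients)
    return CARD.substitute(title=escape(title), items=items)


# Assumption: made-up recipes standing in for your uploads.
batch = {
    "Rice & Beans": ["rice", "beans"],
    "Flan": ["eggs", "milk", "sugar"],
}

# Every recipe passes through the same template, so the cards match.
cards = [render_card(title, items) for title, items in batch.items()]
print("\n".join(cards))
```

Because every card shares the `card` class, one stylesheet rule could set the typography and color scheme for the whole collection.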

Vary the format to suit your purpose

Claude can create the same content in multiple formats depending on how you'll use it. For digital sharing, request an HTML artifact and send the link to others; whether and how you can share it depends on your Claude plan. Request a PDF when you need something to print or download.

6. Ready to try for yourself?

Work with Claude to transform handwritten family recipes into beautifully formatted versions to share, print, frame, or use for cooking.