Create health and exercise notes

Research specific exercises and save organized notes directly to your Notes app.

15 min · Personal · Claude

1. Describe the task

Claude on your desktop can research exercises for a specific need (physical therapy, general fitness, injury recovery, or flexibility) and save a structured routine directly to your Notes app. Instead of piecing together advice from multiple websites, you get one organized program you can reference during workouts.

Tell Claude what you're working on, any limitations or goals, and what format would help you follow through.

I've been dealing with knee pain, and my doctor recommended I strengthen the muscles around it. I'd like to research appropriate exercises and create a routine I can do on my own.

Save this to my Notes app as "Knee Strengthening Routine" so I can pull it up on my phone while I'm exercising. I want to show it to my physical therapist next week to make sure I'm on the right track.

Format for Apple Notes on my phone. Use HTML <br> tags in order to create natural line breaks. Use abbreviations and keep it scannable - clear headers, quick reference info only, cut verbose explanations. Optimize for mobile, not desktop.

2. Give Claude context

Claude can search the web for current exercise information and physical therapy best practices, then save the routine directly to your Notes app, where iCloud syncs it to your other Apple devices.

Required context

The Notes connector is a desktop extension: it runs in the Claude desktop app on a Mac and lets Claude read and write notes in the Apple Notes app on your computer. If Notes syncs over iCloud, the routine shows up on your iPhone too.

Connect your Notes app in Settings > Connectors > Browse connectors > Desktop extensions so Claude can save content directly, with no downloading or manual copying required.

Read and Write Apple Notes
A desktop extension for the Claude app on a Mac. Enable it under Desktop extensions once the app is installed.

Optional context

Turn on Web Search so Claude can look up recent information online.

3. What Claude creates

Claude searches for current exercise information and physical therapy best practices, then structures its findings into a clear routine saved directly to your Notes app. You can open it on any synced device during workouts or healthcare appointments.

I've researched knee-strengthening exercises from physical therapy sources and created a complete routine for you.

Research Summary

Based on current PT guidance for medial knee pain, I found exercises targeting the quadriceps, hamstrings, and hip stabilizers—all crucial for knee support. These are specifically chosen to be low-impact and safe for people with existing knee discomfort when done with proper form.

✓ Saved to Apple Notes as "Knee Strengthening Routine"

Your routine is ready to pull up on your phone. It includes 6 low-impact exercises targeting quads, hamstrings, and supporting muscles, with a warm-up and cool-down. Everything's abbreviated and formatted for quick reference while you're exercising.

The routine starts conservatively (3× weekly) with built-in progression for weeks 3-5+. I included a checkbox for your PT appointment date so you can fill that in.

4. Follow-up prompts

Continue the conversation with Claude to refine, expand, or explore further.

Create a progress tracker

Build a spreadsheet to log workouts and track improvement over time. Claude can create a structured log with dates, exercises, reps, pain levels, and notes, making it easy to spot patterns and share progress with your PT.

Create an Excel spreadsheet to track this routine. Include columns for date, each exercise with sets/reps, pain level before and after (1-10 scale), notes about how it felt, and any modifications I made. Add a summary sheet that calculates weekly totals and shows progress trends over time.
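
If you're curious what the summary sheet would calculate, here is a minimal sketch of one way to do it. It uses plain Python rather than Excel formulas, and it assumes one log entry per workout, weeks that run Monday to Sunday, and "weekly total" meaning sets × reps summed across all exercises. The field names, exercise names, and numbers are hypothetical placeholders, not real data or a recommended routine.

```python
from collections import defaultdict
from datetime import date
from statistics import mean

# Hypothetical log: one entry per workout. All names and values are placeholders.
# "exercises" maps an exercise name to (sets, reps); pain uses the 1-10 scale.
log = [
    {"date": date(2025, 3, 3), "pain_before": 4, "pain_after": 5,
     "exercises": {"Exercise A": (2, 10), "Exercise B": (2, 8)}},
    {"date": date(2025, 3, 5), "pain_before": 4, "pain_after": 4,
     "exercises": {"Exercise A": (2, 10), "Exercise B": (2, 8)}},
    {"date": date(2025, 3, 10), "pain_before": 3, "pain_after": 2,
     "exercises": {"Exercise A": (3, 10), "Exercise B": (3, 8)}},
]


def weekly_summary(entries):
    """Group workouts by ISO week and compute totals for each week."""
    weeks = defaultdict(list)
    for entry in entries:
        # Assumption: ISO weeks (Monday to Sunday) define the weekly buckets.
        iso_year, iso_week, _ = entry["date"].isocalendar()
        weeks[(iso_year, iso_week)].append(entry)

    summary = {}
    for key in sorted(weeks):
        sessions = weeks[key]
        summary[key] = {
            "sessions": len(sessions),
            # Assumption: weekly volume is sets x reps over every exercise.
            "total_reps": sum(
                sets * reps
                for session in sessions
                for sets, reps in session["exercises"].values()
            ),
            # Positive means pain was higher after exercising than before.
            "avg_pain_change": mean(
                s["pain_after"] - s["pain_before"] for s in sessions
            ),
        }
    return summary


summary = weekly_summary(log)
for (year, week), stats in summary.items():
    print(f"{year}-W{week:02d}: sessions {stats['sessions']}, "
          f"reps {stats['total_reps']}, "
          f"avg pain change {stats['avg_pain_change']:+.1f}")
```

Putting total reps next to the average pain change lets you and your PT see whether pain is shifting as the workload grows, which neither number shows on its own.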

Learn the science behind it

Understand what's actually happening in your knee and why it hurts. Claude can research the biomechanics, explain which structures are involved in your injury, and show how each exercise targets specific problems.

Explain the anatomy of patellar tendinitis—what structures are damaged, why do they get inflamed, and what's the mechanical problem causing pain? Then show me how each exercise in this routine addresses a specific part of the issue. I want to understand what I'm fixing, not just follow instructions.

Adapt the routine as you improve

Modify exercises when they become too easy or your situation changes. Claude can progress the difficulty, swap exercises that aren't working, or scale back if you're experiencing setbacks.

These exercises are getting easier—I can do the full sets without much effort now. Progress this routine to the next level: harder variations, more resistance, or additional exercises that build on what I've mastered. Keep it appropriate for continuing knee rehab.

5. Tricks, tips, and troubleshooting

Formatting for Notes

Keep in mind that the Notes app needs a different structure than a normal file output. When creating content for Apple Notes, ask Claude to use HTML <br> tags for spacing between lines and sections, abbreviate to keep entries brief, and prioritize quick-reference information so the note is easy to read on a phone.
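
To see what that kind of note looks like under the hood, here is a minimal sketch that builds a note body with one <br> between lines and two between sections. It assumes the note body is treated as HTML, so characters such as & are escaped. The helper function, uppercase headers, and entries are hypothetical placeholders for illustration; this is not how the Notes connector itself is implemented, and it does not save anything to Notes.

```python
from html import escape


def to_note_body(title, sections):
    """Hypothetical helper: join short lines into one <br>-separated string."""
    lines = [escape(title)]
    for header, items in sections.items():
        lines.append("")  # An empty entry produces <br><br> between sections.
        # Uppercase before escaping so entities like &amp; stay intact.
        lines.append(escape(header.upper()))
        # Assumption: the body is read as HTML, so special characters are escaped.
        lines.extend(escape(item) for item in items)
    return "<br>".join(lines)


# Placeholder content in abbreviated form, not a recommended routine.
routine = {
    "Warm-up": ["Easy movement, 5 min"],
    "Exercises": ["Ex. A: 2x10", "Ex. B: 2x8"],
    "Cool-down": ["Stretch quads & hams"],
}

body = to_note_body("Knee Strengthening Routine", routine)
print(body)
```

Ordinary line breaks in HTML text collapse into spaces when rendered, which is why explicit <br> tags keep each entry on its own line.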

Always consult healthcare providers first

Claude researches exercise information from reputable sources, but its research doesn't replace medical advice. Before starting any routine, especially for injury recovery or pain management, show it to your doctor or physical therapist. They can confirm the exercises are appropriate for your specific condition, suggest modifications based on their assessment, and warn you about movements to avoid. Treat Claude's research as a starting point for discussion with your healthcare team.

6. Ready to try for yourself?

Whether you're recovering from injury, building strength, or just trying to move better, Claude helps you research and structure exercise advice into organized routines you'll actually use.