Create interactive PDF forms

Turn static forms into professional, interactive documents that people fill out right in their PDF reader.

15 min · Claude

1. Describe the task

Claude can design and build interactive forms with clickable links, drop-downs, checkboxes, and multi-page layouts for you, handling the technical details while you focus on what information you need to collect.

Tell Claude what kind of form you need to create. Describe the information you want to gather, who will fill it out, and any specific fields or sections it should include.

I'm organizing a three-day conference in June (Innovation Summit 2025) and need a professional registration form that attendees can fill out digitally.

Create an interactive PDF registration form with these sections:

  • Attendee Information: Full name, email (required fields), company/organization and job title (optional)
  • Registration Details: Dropdown for ticket type: Full Conference Pass ($899), Single Day Pass ($349), Virtual Access ($199), Student Pass ($99); Dietary preferences with checkboxes: Vegetarian, Vegan, Gluten-Free, Other; Text field for additional dietary requirements
  • Session Interests: Checkboxes for conference tracks (AI & Machine Learning, Sustainability, Leadership, Product Innovation, Design & UX, Data Science)
  • Communication Preferences: Checkbox for event updates, checkbox for sharing info with sponsors

Use a professional color scheme with a branded header. The event is "2025 Innovation Summit" at San Francisco Convention Center, June 15-17. Include contact info: events@innovationsummit.com.

2. Give Claude context

Given reference files or examples, Claude can match your style or design preferences, making your PDF feel cohesive with the rest of your event materials.

Required context

Upload relevant brand materials and style preferences so Claude can match your colors, text, and layout.

Event_Branding_Guidelines (PDF)
Event_Branding_Flyer (PDF)

Optional context

Raise the effort level in the model menu, or turn on thinking if your model has that toggle, to give Claude more time to think through the task and produce high-quality files.

3. What Claude creates

Claude creates an interactive PDF with all your specified form fields and information, ready to distribute. Recipients can open it in any PDF reader to fill in their information and send it back.

I'll create a professional event registration form with all the sections and fields you specified. This will be an interactive PDF that attendees can fill out digitally in any PDF reader.

Your registration form is ready. It includes:

  • A branded header with event details and location
  • All requested form fields with appropriate input types (text fields, dropdowns, checkboxes)
  • Clear section organization with "Attendee Information," "Registration Details," "Session Interests," and "Communication Preferences"
  • Required field indicators
  • Professional styling with a cohesive color palette
  • Contact information in the footer

The form is fully interactive. When people open this PDF, they can click into any field to type, select from dropdowns, or check boxes. Their responses save with the PDF when they complete it.
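
If you're curious what makes a PDF fillable, here is a minimal sketch that writes one by hand using only Python's standard library. It shows the three field types the form uses: a required text field, a dropdown, and a checkbox. This illustrates the PDF AcroForm structure and is not necessarily how Claude builds your file. The function name, field names (full_name, ticket_type, diet_vegan), coordinates, and font are all assumptions.

```python
def build_form_pdf() -> bytes:
    """Return a one-page PDF with a text field, a dropdown, and a checkbox."""

    def stream(entries: bytes, data: bytes) -> bytes:
        # A PDF stream object must declare the byte length of its data.
        return b"<< %s /Length %d >>\nstream\n%s\nendstream" % (entries, len(data), data)

    # Static labels. Coordinates are hypothetical (points, origin at bottom-left).
    labels = (
        b"BT /Helv 12 Tf 72 706 Td (Full name *) Tj ET\n"
        b"BT /Helv 12 Tf 72 666 Td (Ticket type) Tj ET\n"
        b"BT /Helv 12 Tf 72 625 Td (Vegan) Tj ET"
    )
    widget = b"/Type /Annot /Subtype /Widget /P 3 0 R /F 4"
    box = b"/Type /XObject /Subtype /Form /BBox [0 0 14 14]"

    # Field names below are hypothetical. List position + 1 is the object number.
    objects = [
        # 1: catalog; /AcroForm lists the fields and default text appearance
        b"<< /Type /Catalog /Pages 2 0 R /AcroForm << /Fields [6 0 R 7 0 R 8 0 R]"
        b" /NeedAppearances true /DA (/Helv 12 Tf 0 g)"
        b" /DR << /Font << /Helv 5 0 R >> >> >> >>",
        # 2-3: page tree and page; /Tabs /R requests row tab order
        b"<< /Type /Pages /Kids [3 0 R] /Count 1 >>",
        b"<< /Type /Page /Parent 2 0 R /MediaBox [0 0 612 792] /Contents 4 0 R"
        b" /Resources << /Font << /Helv 5 0 R >> >>"
        b" /Annots [6 0 R 7 0 R 8 0 R] /Tabs /R >>",
        # 4-5: page content and font
        stream(b"", labels),
        b"<< /Type /Font /Subtype /Type1 /BaseFont /Helvetica >>",
        # 6: text field (/Tx); /Ff 2 sets the Required flag
        b"<< " + widget + b" /FT /Tx /T (full_name) /Ff 2"
        b" /Rect [180 700 480 720] /MK << /BC [0] >> >>",
        # 7: choice field (/Ch); /Ff 131072 sets the Combo (dropdown) flag
        b"<< " + widget + b" /FT /Ch /T (ticket_type) /Ff 131072"
        b" /Opt [(Full Conference Pass ($899)) (Single Day Pass ($349))"
        b" (Virtual Access ($199)) (Student Pass ($99))]"
        b" /Rect [180 660 480 680] /MK << /BC [0] >> >>",
        # 8: checkbox (/Btn) that starts unchecked and has on/off appearances
        b"<< " + widget + b" /FT /Btn /T (diet_vegan) /V /Off /AS /Off"
        b" /Rect [180 622 194 636] /AP << /N << /Yes 9 0 R /Off 10 0 R >> >> >>",
        # 9-10: a box with an X (checked) and an empty box (unchecked)
        stream(box, b"0.5 0.5 13 13 re S 3 3 m 11 11 l 3 11 m 11 3 l S"),
        stream(box, b"0.5 0.5 13 13 re S"),
    ]

    out = bytearray(b"%PDF-1.7\n")
    offsets = []
    for number, body in enumerate(objects, start=1):
        offsets.append(len(out))
        out += b"%d 0 obj\n%s\nendobj\n" % (number, body)

    # The cross-reference table records each object's byte offset.
    xref_start = len(out)
    out += b"xref\n0 %d\n0000000000 65535 f \n" % (len(objects) + 1)
    for offset in offsets:
        out += b"%010d 00000 n \n" % offset
    out += b"trailer\n<< /Size %d /Root 1 0 R >>\nstartxref\n%d\n%%%%EOF\n" % (
        len(objects) + 1,
        xref_start,
    )
    return bytes(out)
```

Write the returned bytes to a .pdf file and open it in a PDF reader to try the fields. The labels are ordinary page content, while each field is a separate object layered on top, which is why a form can look right in a preview and still need testing.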

4. Follow-up prompts

Continue the conversation with Claude to refine, expand, or explore further.

Personalize the design

Specify any design or formatting changes you’d like Claude to make to the form.

I've uploaded our company logo and brand colors. Can you update the PDF to include both? Keep the current layout but match our style guide.

Collect and organize responses

Upload the completed forms and ask Claude to create a spreadsheet for a quick overview of responses and cumulative totals.

Extract all the data from my completed registration forms and create an Excel spreadsheet with one row per attendee and columns for all form fields. Include a summary tab showing response distributions and totals.
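
The aggregation this prompt asks for can be sketched as follows, assuming each completed form has already been read into a dictionary of field values. The sketch produces CSV text and a summary dictionary instead of an Excel workbook so it needs no extra libraries. The field names, helper names, and sample attendees are hypothetical; the prices come from the example registration prompt.

```python
import csv
import io
from collections import Counter

# Hypothetical field names; match them to the names in your own form.
FIELDS = ["full_name", "email", "ticket_type", "diet_vegan"]
CHECKBOXES = ["diet_vegan"]
PRICES = {
    "Full Conference Pass": 899,
    "Single Day Pass": 349,
    "Virtual Access": 199,
    "Student Pass": 99,
}


def attendee_csv(responses: list[dict]) -> str:
    """One row per attendee, one column per field; blanks for missing values."""
    buffer = io.StringIO()
    writer = csv.DictWriter(
        buffer, fieldnames=FIELDS, restval="", extrasaction="ignore", lineterminator="\n"
    )
    writer.writeheader()
    writer.writerows(responses)
    return buffer.getvalue()


def summarize(responses: list[dict]) -> dict:
    """Response distributions and totals for a summary tab."""
    tickets = Counter(r.get("ticket_type") or "(blank)" for r in responses)
    # Assumption: an unchecked box is either absent or stored as "Off".
    checked = {
        name: sum(r.get(name, "Off") != "Off" for r in responses) for name in CHECKBOXES
    }
    revenue = sum(PRICES.get(ticket, 0) * count for ticket, count in tickets.items())
    return {
        "total": len(responses),
        "tickets": dict(tickets),
        "checked": checked,
        "revenue": revenue,
    }


# Hypothetical sample responses.
sample = [
    {"full_name": "Ana", "email": "ana@example.com",
     "ticket_type": "Full Conference Pass", "diet_vegan": "Yes"},
    {"full_name": "Ben", "email": "ben@example.com",
     "ticket_type": "Student Pass", "diet_vegan": "Off"},
    {"full_name": "Chi", "email": "chi@example.com",
     "ticket_type": "Full Conference Pass"},
]
print(attendee_csv(sample))
print(summarize(sample)["revenue"])  # 2 * 899 + 99 = 1897
```

Counting blank answers as their own category keeps the ticket counts adding up to the number of attendees, so incomplete forms are easy to spot.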

Tailor for different audiences

Adapt the form to your needs: translate for global audiences, customize for different user groups, or modify for specific events.

Create a Spanish version of this registration form, translating all labels and dropdown options while keeping the same structure and design.
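
One way to translate a form without changing its structure is to separate what people see from what the form stores. PDF dropdowns allow each option to be an [export value, display text] pair. The minimal sketch here builds that option list per language; the export keys, helper names, and Spanish wording are assumptions for illustration.

```python
# Hypothetical export keys, shared by every language version of the form.
LABELS = {
    "en": {
        "full": "Full Conference Pass ($899)",
        "day": "Single Day Pass ($349)",
        "virtual": "Virtual Access ($199)",
        "student": "Student Pass ($99)",
    },
    # Assumed Spanish wording; have a fluent speaker review real translations.
    "es": {
        "full": "Pase completo ($899)",
        "day": "Pase de un día ($349)",
        "virtual": "Acceso virtual ($199)",
        "student": "Pase de estudiante ($99)",
    },
}


def pdf_text(text: str) -> str:
    """Encode text as a UTF-16BE hex string with a byte order mark (FEFF)."""
    return "<FEFF" + text.encode("utf-16-be").hex().upper() + ">"


def opt_array(language: str) -> str:
    """Build a dropdown's /Opt array of [export value, display text] pairs."""
    pairs = (
        f"[({key}) {pdf_text(label)}]" for key, label in LABELS[language].items()
    )
    return "[" + " ".join(pairs) + "]"


print(pdf_text("í"))  # <FEFF00ED>
print(opt_array("es"))
```

Because both versions store the same export keys, English and Spanish responses can go into one spreadsheet without any translation step.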

5. Tricks, tips, and troubleshooting

Convert your existing static forms

Upload your existing forms and have Claude add interactive elements to them in a batch.

Start with your default model. For simple forms, lower the effort level for faster answers. For complex layouts or unique design elements, raise it. You can change the effort level in the model menu, next to the send button. To learn more, see Choosing a Claude model for work.

Download and test before distributing

The preview in chat shows the visual design, but you need to download the PDF to test interactivity. Click into fields, try the dropdowns, and check the tab order to make sure everything works before sharing.
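
For longer forms, part of this check can be scripted. The minimal sketch here compares a form's fields against what you asked for, assuming a PDF library has already given you a mapping from field name to that field's PDF entries (/FT for type, /Ff for flags). The expected field names, the helper name, and the sample input are hypothetical.

```python
REQUIRED = 1 << 1  # bit 2 of /Ff marks a field as required

# Hypothetical spec: field name -> (PDF field type, is required)
EXPECTED = {
    "full_name": ("/Tx", True),     # text
    "email": ("/Tx", True),         # text
    "ticket_type": ("/Ch", False),  # choice (dropdown)
    "diet_vegan": ("/Btn", False),  # button (checkbox)
}


def audit_fields(found: dict) -> list[str]:
    """Return one message per missing field, wrong type, or wrong required flag."""
    problems = []
    for name, (field_type, required) in EXPECTED.items():
        field = found.get(name)
        if field is None:
            problems.append(f"{name}: missing")
            continue
        if field.get("/FT") != field_type:
            problems.append(f"{name}: expected type {field_type}")
        if bool(field.get("/Ff", 0) & REQUIRED) != required:
            problems.append(f"{name}: required should be {required}")
    return problems


# Hypothetical input: email is not flagged required and diet_vegan is absent.
found_fields = {
    "full_name": {"/FT": "/Tx", "/Ff": 2},
    "email": {"/FT": "/Tx"},
    "ticket_type": {"/FT": "/Ch", "/Ff": 131072},
}
for problem in audit_fields(found_fields):
    print(problem)
```

A script like this only confirms that fields exist and are configured as expected. Layout and tab order still need a hands-on pass in a PDF reader.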

6. Ready to try for yourself?

Whether you need event registration, client intake, feedback surveys, or application forms, Claude can design professional interactive PDFs tailored to your exact requirements.