Create sales reports

Pull metrics from your CRM, analyze trends, and generate polished reports with data visualizations and strategic insights, all without formatting data by hand.

15 min · Sales · Claude.ai

1. Describe the task

Claude can pull live data from your CRM and combine it with your business context, so you can generate a full report in minutes.

Connect your CRM and tell Claude what timeframe, metrics, and segments you want analyzed. Describe your audience and any specific questions the report should answer.

I need a Q4 sales report for our exec team meeting next week. Pull October through December from HubSpot.

Show me:

  • Total revenue vs Q3—how much did we grow, and was it from more deals or bigger deals?
  • Break it down by segment: Enterprise, Mid-Market, and SMB. For each one, show revenue, number of deals, and win rate
  • How long are sales cycles taking now compared to Q3?
  • Current pipeline value and health
  • Top 3 reps by revenue with their numbers
  • What's actually working and what needs to change

Create this as a professional document with clean serif fonts, information dense with tight spacing, proper text hierarchy, and embedded charts PNGs that seamlessly integrate into the layout as opposed to looking pasted in. Use proper business style. Opt out of using your default styles.
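To see what the first two requests in this prompt involve, here is a minimal sketch of one way to split revenue growth into "more deals" versus "bigger deals" and to summarize each segment. The Deal record, the helper names, and all amounts are hypothetical, and win rate is assumed to mean won deals divided by all closed deals. Claude's own calculation may differ.

```python
from dataclasses import dataclass


@dataclass(frozen=True)
class Deal:
    """Hypothetical closed-deal record; not a HubSpot schema."""
    segment: str
    amount: int
    won: bool


def growth_split(prev, curr):
    """Split the revenue change into a deal-count effect and a deal-size effect."""
    prev_won = [d.amount for d in prev if d.won]
    curr_won = [d.amount for d in curr if d.won]
    n0, n1 = len(prev_won), len(curr_won)
    avg0, avg1 = sum(prev_won) / n0, sum(curr_won) / n1
    more_deals = (n1 - n0) * avg0      # extra deals priced at the old average
    bigger_deals = (avg1 - avg0) * n1  # change in average applied to all new deals
    return more_deals, bigger_deals


def segment_summary(deals):
    """Return revenue, won-deal count, and win rate for each segment."""
    summary = {}
    for segment in sorted({d.segment for d in deals}):
        closed = [d for d in deals if d.segment == segment]
        won = [d for d in closed if d.won]
        summary[segment] = {
            "revenue": sum(d.amount for d in won),
            "deals": len(won),
            "win_rate": len(won) / len(closed),  # assumed definition
        }
    return summary


# Illustrative placeholder data only.
q3 = [Deal("Enterprise", 100_000, True), Deal("SMB", 20_000, True),
      Deal("SMB", 10_000, False)]
q4 = [Deal("Enterprise", 180_000, True), Deal("Mid-Market", 60_000, True),
      Deal("SMB", 30_000, True), Deal("SMB", 25_000, False)]

print(growth_split(q3, q4))        # (60000.0, 90000.0)
print(segment_summary(q4)["SMB"])  # {'revenue': 30000, 'deals': 1, 'win_rate': 0.5}
```

The two effects always sum to the total revenue change (150,000 here). This split credits the overlap between count and size to "bigger deals", so name the convention you want in your prompt if it matters to your team.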

2. Give Claude context

Link your CRM with a connector so Claude can pull current sales data directly. This removes manual exports and keeps the report on your latest metrics.

Required context

In Settings > Capabilities, find and enable your HubSpot connector. Once connected, Claude can read sales data and pull metrics on demand, with no file exports or manual copying. Add any context your CRM doesn't capture, such as your quarterly sales goals, so Claude can tailor the analysis to your business.

  • HubSpot (connector)
  • Q4 Sales Goals document (file)

3. What Claude creates

Claude analyzes your sales performance data to create a document with an executive summary, data tables showing key metrics with visual indicators, segment-by-segment breakdowns, trend analysis, and actionable recommendations.

I pulled your Q4 data from HubSpot and created a professional sales report. Here's what stands out:

The numbers:

  • Revenue: $2.8M (up 18% from Q3)
  • 47 deals closed, $59,500 average value
  • Enterprise drove 62% of revenue—that's where the momentum is
  • Sales cycles got 8 days faster
  • SMB win rates dropped from 24% to 19%—this needs attention

What's in the report:

  • Executive summary with the key takeaways
  • Revenue trend chart showing the month-by-month climb
  • Segment comparison bar chart (Enterprise, Mid-Market, SMB)
  • Metrics table showing Q4 vs Q3 with color coding
  • Analysis of what's working and what's not
  • Top 3 rep performance
  • Specific recommendations for Q1

The report is professionally designed and ready to download and edit. You can share it directly or ask me to adjust the visualizations or analysis.
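Before sharing a report like this one, it is worth checking that the headline figures agree with each other. The sketch below uses only the numbers in the sample response; the variable names are illustrative, and the Q3 and Enterprise dollar amounts are derived estimates rather than values from the report.

```python
# Figures quoted in the sample response.
deals_closed = 47
average_value = 59_500
growth_vs_q3 = 0.18
enterprise_share = 0.62
smb_win_q3, smb_win_q4 = 24, 19  # percent

# Deal count times average value should match the reported $2.8M.
q4_revenue = deals_closed * average_value

# Derived estimates (assumption: the quoted percentages are exact).
implied_q3_revenue = q4_revenue / (1 + growth_vs_q3)
enterprise_revenue = q4_revenue * enterprise_share

# The SMB drop can be stated in points or relative to the Q3 rate.
drop_points = smb_win_q3 - smb_win_q4
drop_relative = drop_points / smb_win_q3

print(f"Q4 revenue: ${q4_revenue / 1e6:.2f}M")          # Q4 revenue: $2.80M
print(f"Implied Q3: ${implied_q3_revenue / 1e6:.2f}M")  # Implied Q3: $2.37M
print(f"Enterprise: ${enterprise_revenue / 1e6:.2f}M")  # Enterprise: $1.73M
print(f"SMB drop: {drop_points} pts ({drop_relative:.1%})")  # SMB drop: 5 pts (20.8%)
```

The last line shows why the SMB figure deserves attention: a 5-point drop from 24% is roughly a fifth of the segment's win rate.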

4. Follow-up prompts

Continue the conversation with Claude to refine, expand, or explore further.

Test your understanding

After generating the report, ask Claude to question you on the findings. This ensures you've absorbed the analysis and understand the overall picture.

Quiz me on the findings from this report like your manager. In addition to just the numbers, test me with questions about trends, what's driving them, and why it matters.

Combine internal data with external intelligence

Enable Research and ask for market context so Claude can compare your data with current market intelligence.

Pull my metrics, then research industry benchmarks for SaaS companies our size. How do we compare on win rate and sales cycle?

Deep dive by segment

After reading the report, zoom in on an area of particular interest to analyze specific findings and implications.

Take the Enterprise segment data and create a detailed analysis document. Break down performance by rep, identify which industries or company sizes are converting best, and analyze deal characteristics for our highest-value wins. I want to understand what's making Enterprise work so we can replicate it.
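The breakdowns in this prompt share one pattern: group closed deals by an attribute and rank the groups by win rate. A minimal sketch, assuming hypothetical field names (rep, industry, amount, won), placeholder data, and an arbitrary minimum sample size:

```python
from collections import Counter


def win_rate_by(deals, field, min_closed=2):
    """Rank values of `field` by win rate, skipping groups with too few deals."""
    closed = Counter(d[field] for d in deals)
    won = Counter(d[field] for d in deals if d["won"])
    rates = {key: won[key] / n for key, n in closed.items() if n >= min_closed}
    return sorted(rates.items(), key=lambda item: item[1], reverse=True)


def top_wins(deals, count=2):
    """Return the highest-value won deals for closer inspection."""
    wins = [d for d in deals if d["won"]]
    return sorted(wins, key=lambda d: d["amount"], reverse=True)[:count]


# Hypothetical Enterprise deals; field names and values are placeholders.
enterprise = [
    {"rep": "A", "industry": "Finance", "amount": 200_000, "won": True},
    {"rep": "A", "industry": "Finance", "amount": 150_000, "won": True},
    {"rep": "A", "industry": "Retail", "amount": 70_000, "won": False},
    {"rep": "B", "industry": "Retail", "amount": 90_000, "won": True},
    {"rep": "B", "industry": "Retail", "amount": 80_000, "won": False},
    {"rep": "C", "industry": "Health", "amount": 300_000, "won": True},
]

print([name for name, _ in win_rate_by(enterprise, "industry")])  # ['Finance', 'Retail']
print([name for name, _ in win_rate_by(enterprise, "rep")])       # ['A', 'B']
print([d["amount"] for d in top_wins(enterprise)])                # [300000, 200000]
```

The minimum sample size keeps a group with a single win from topping the ranking at 100%, while that deal still shows up among the highest-value wins.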

5. Tricks, tips, and troubleshooting

Request professional formatting

Ask Claude for "professional design" or "sophisticated formatting" and specify you want documents with visual hierarchy, strategic color accents, and proper whitespace. Claude can generate charts and graphs directly from your numbers and embed them into your report, so trends and comparisons are immediately visible without switching to separate files. You can also request companion spreadsheets with editable charts and visualizations that refer to the data in your document.
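As a rough illustration of a chart and a companion spreadsheet that draw on the same numbers, the sketch below builds both from one dictionary. It swaps in SVG and CSV because they need only the standard library; this is not how Claude necessarily builds its files. The 62% Enterprise share comes from the sample report, while the other shares, helper names, and styling values are assumptions.

```python
import csv
import io
from html import escape


def bar_chart_svg(values, width=400, bar_height=24, label_width=110):
    """Render a horizontal bar chart, scaling bars to the largest value."""
    peak = max(values.values())
    step = bar_height + 8  # bar plus the gap below it
    parts = []
    for i, (label, value) in enumerate(values.items()):
        y = i * step
        bar_width = round((width - label_width) * value / peak)
        parts.append(
            f'<text x="0" y="{y + bar_height - 8}">{escape(label)}</text>'
            f'<rect x="{label_width}" y="{y}" width="{bar_width}" '
            f'height="{bar_height}" fill="#1f3a5f"/>'
        )
    return (
        f'<svg xmlns="http://www.w3.org/2000/svg" width="{width}" '
        f'height="{len(values) * step}" font-family="Georgia, serif">'
        + "".join(parts) + "</svg>"
    )


def companion_csv(values):
    """Write the charted values as CSV text for editing in a spreadsheet."""
    buffer = io.StringIO()
    writer = csv.writer(buffer, lineterminator="\n")
    writer.writerow(["segment", "revenue_share_pct"])
    writer.writerows(values.items())
    return buffer.getvalue()


# Mid-Market and SMB shares are placeholders; only 62 appears in the report.
shares = {"Enterprise": 62, "Mid-Market": 25, "SMB": 13}
chart = bar_chart_svg(shares)
sheet = companion_csv(shares)
print(sheet.splitlines()[1])  # Enterprise,62
```

Generating both outputs from a single source keeps the chart and the spreadsheet from drifting apart.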

Stay current with live information

Uploaded CSV files are static snapshots, while connectors give Claude access to current data from your tools. Whenever you need an update, ask Claude to pull the latest Q4 data from HubSpot and regenerate the report, with no files to re-export.
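The difference comes down to storing a query instead of storing its results. As a sketch, this builds the kind of request body a "deals closed in Q4" lookup might use. The body shape and property names are assumptions modeled on HubSpot's CRM search API, the year and UTC time zone are placeholders, and the connector's actual requests may look different.

```python
from datetime import datetime, timezone


def quarter_bounds_ms(year, quarter):
    """Return [start, end) of a calendar quarter as UTC epoch milliseconds."""
    first_month = 3 * (quarter - 1) + 1
    start = datetime(year, first_month, 1, tzinfo=timezone.utc)
    if quarter == 4:
        end = datetime(year + 1, 1, 1, tzinfo=timezone.utc)
    else:
        end = datetime(year, first_month + 3, 1, tzinfo=timezone.utc)
    return int(start.timestamp() * 1000), int(end.timestamp() * 1000)


def deals_closed_query(year, quarter):
    """Build a search body; the shape is assumed, so check HubSpot's docs."""
    start, end = quarter_bounds_ms(year, quarter)
    return {
        "filterGroups": [{
            "filters": [
                {"propertyName": "closedate", "operator": "GTE", "value": str(start)},
                {"propertyName": "closedate", "operator": "LT", "value": str(end)},
            ]
        }],
        "properties": ["amount", "dealstage", "createdate", "closedate"],
        "limit": 100,
    }


query = deals_closed_query(2024, 4)  # placeholder year
print(quarter_bounds_ms(2024, 4))    # (1727740800000, 1735689600000)
```

Running the same query again later returns whatever the CRM holds at that moment, including late-entered or edited deals that an earlier CSV export would miss.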

Expand analysis across tools

If you store market research in Google Drive or track initiatives in Asana, add those connectors so Claude can correlate additional factors with sales performance. For example: pull competitive intelligence from Drive while analyzing win rates to understand what's influencing deals, or cross-reference Asana milestones with pipeline velocity to see how product launches affect sales momentum.
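The milestone comparison can be sketched as pipeline velocity measured in equal windows before and after a launch date. This assumes a common definition of velocity (deal count × win rate × average won value ÷ average cycle length); the record layout, launch date, window size, and amounts are all hypothetical.

```python
from datetime import date, timedelta
from statistics import mean


def pipeline_velocity(deals):
    """Estimate revenue per day (assumed formula) from closed deals."""
    won = [d for d in deals if d["won"]]
    if not won:
        return 0.0
    win_rate = len(won) / len(deals)
    avg_value = mean(d["amount"] for d in won)
    avg_cycle = mean(d["cycle_days"] for d in deals)
    return len(deals) * win_rate * avg_value / avg_cycle


def velocity_around(deals, milestone, window_days=30):
    """Compare velocity in equal-length windows before and after a milestone."""
    window = timedelta(days=window_days)
    before = [d for d in deals if milestone - window <= d["closed"] < milestone]
    after = [d for d in deals if milestone <= d["closed"] < milestone + window]
    return pipeline_velocity(before), pipeline_velocity(after)


# Placeholder CRM deals and a placeholder launch date from a project tracker.
deals = [
    {"closed": date(2024, 10, 10), "cycle_days": 60, "amount": 40_000, "won": True},
    {"closed": date(2024, 10, 20), "cycle_days": 40, "amount": 30_000, "won": False},
    {"closed": date(2024, 11, 8), "cycle_days": 40, "amount": 60_000, "won": True},
    {"closed": date(2024, 11, 15), "cycle_days": 40, "amount": 40_000, "won": True},
    {"closed": date(2024, 11, 25), "cycle_days": 40, "amount": 20_000, "won": False},
]
before, after = velocity_around(deals, date(2024, 11, 1))
print(round(before), round(after))  # 800 2500
```

Equal windows keep the deal counts comparable. A jump after a launch is a correlation worth investigating, since seasonality or end-of-quarter pushes can produce the same pattern.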

6. Ready to try for yourself?

Connect your CRM, describe the information you need to display, and let Claude handle the analysis and formatting work.