M&A diligence

Material issues flagged and the diligence summary drafted, every line cited to the source document.

15 min · Legal · Claude Cowork

Set up

Try a plugin

The Corporate Legal plugin ships with /diligence-issue-extraction, /tabular-review, and other M&A skills as a starting point, already structured to walk a data room, pull the provisions that matter on a change of control, and cite every finding back to its source document. It's one of twelve practice-area plugins for legal teams. If your admin manages plugins and it's not available yet, skip this step. The prompt below works without it.

Corporate Legal: Runs M&A diligence at scale with cited tabular review, builds disclosure schedules and closing checklists, drafts board consents and minutes in house format, and tracks entity compliance deadlines across jurisdictions.

/diligence-issue-extraction: Read virtual data room (VDR) documents and extract issues per house categories and materiality thresholds, producing findings in house memo format.
/tabular-review: Tabular review with one row per document, one column per data point, and every cell cited to source.
/material-contract-schedule: Build the material contracts disclosure schedule from diligence findings, applying the purchase agreement’s Material Contract definition and formatting per the agreement’s schedule format.
/cold-start-interview: House cold-start interview (request list and prior memo), with a per-deal pass for deal-specific context.
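
To picture the shape of a tabular review (one row per document, one column per data point, every cell cited), here is a minimal sketch. It is not the plugin's code: the to_table function and the sample contract are made up for illustration. Like the skill's CSV output, it splits the table in two: one file for the values and a companion file (`_sources.csv`) for the quotes and locations.

```python
import csv
import io


def to_table(rows, columns, part):
    """Hypothetical helper: one CSV row per document, one column per data point."""
    buf = io.StringIO()
    writer = csv.writer(buf, lineterminator="\n")
    writer.writerow(["document", *columns])
    for document, cells in rows.items():
        out = [document]
        for column in columns:
            # Each cell is a (value, source) pair; absent data points are labeled.
            value, source = cells.get(column, ("not_present", ""))
            out.append(value if part == "values" else source)
        writer.writerow(out)
    return buf.getvalue()


# Hypothetical sample data, not from a real data room.
rows = {
    "supply-agreement.pdf": {
        "term": ("3 years", "s. 2.1: a term of three years"),
        "assignment": ("consent_required", "s. 14.2: no assignment without consent"),
    }
}
print(to_table(rows, ["term", "assignment"], "values"), end="")
# document,term,assignment
# supply-agreement.pdf,3 years,consent_required
print(to_table(rows, ["term", "assignment"], "sources"), end="")
# document,term,assignment
# supply-agreement.pdf,s. 2.1: a term of three years,s. 14.2: no assignment without consent
```

Keeping the quotes and locations in a companion file keeps the main file clean and the evidence trail complete.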

Connect your tools

Claude can do more when it works directly with your systems. You control permissions and access.

Add a connector for each tool you want Claude to use.

Box: Read the data room directly so diligence runs against the indexed document set, not a downloaded zip.
Datasite: Read the deal room itself so every contract, consent, and schedule in the index is in scope.
iManage: Write the document index, issues list, and diligence summary back to the matter workspace.
Microsoft 365: The document index lands as Excel and the diligence summary as Word, ready for the deal team.

Set the working folder

Put the diligence request list and your summary template in one folder on your machine, then in the Claude desktop app choose Add folder and select it. Save it as a project so your request list, instructions, and memory stay attached as new documents land in the data room. Claude reads from the connected room and writes the index and summary back to the folder.

Deals / Project-Silvern
diligence-request-list.docx (May 9, 2026, 46 KB)
diligence-summary-template.docx (Feb 3, 2026, 52 KB)

In Cowork’s chat bar: Deals / Project-Silvern

The prompt

Copy this into Claude

Read every document in the connected data room. Categorize each by type, then for the material contracts extract counterparty, term, change-of-control, assignment, and consent provisions. Flag the material issues and draft the diligence summary with a citation back to the source document and section for every entry.

Why this works

Prompt

Categorize first, then extract. Sorting the room by document type means the extraction step runs only on the material contracts, so the issues list isn't buried in noise.
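
The two-stage order can be sketched as a filter. This toy version sorts by filename keywords, which is a deliberate simplification rather than how Claude reads the documents; the document types, keywords, function names, and filenames are all assumptions.

```python
# Hypothetical categories and keywords, chosen only for illustration.
TYPE_KEYWORDS = {
    "customer contract": ("master services", "msa"),
    "supply contract": ("supply",),
    "board minutes": ("minutes",),
}
# Assumption: only these types count as material contracts.
MATERIAL_TYPES = {"customer contract", "supply contract"}


def categorize(filename):
    """Return the first type whose keyword appears in the filename."""
    name = filename.lower()
    for doc_type, keywords in TYPE_KEYWORDS.items():
        if any(keyword in name for keyword in keywords):
            return doc_type
    return "other"


def select_for_extraction(filenames):
    """Index every document, then keep only the material ones for extraction."""
    index = {name: categorize(name) for name in filenames}
    material = [name for name, t in index.items() if t in MATERIAL_TYPES]
    return index, material


room = ["Acme MSA.pdf", "Board minutes 2025-03.pdf",
        "Supply agreement.pdf", "Org chart.pdf"]
index, material = select_for_extraction(room)
print(material)  # ['Acme MSA.pdf', 'Supply agreement.pdf']
```

Every document still gets an index entry, so nothing drops out of view; only the detailed extraction is narrowed.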

Prompt

Name the provisions that matter. Change-of-control, assignment, and consent are the terms an acquisition can trigger, so naming them keeps the index actionable instead of exhaustive.
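
A rough sketch of why naming provisions narrows the output: only sections that touch a named term are reported. It swaps in plain regular expressions for an actual reading of the contract, and the patterns, the find_provisions function, and the sample clauses are assumptions.

```python
import re

# Hypothetical patterns for the three named provisions.
PROVISIONS = {
    "change-of-control": re.compile(r"change (of|in) control", re.IGNORECASE),
    "assignment": re.compile(r"\bassign(s|ed|ment)?\b", re.IGNORECASE),
    "consent": re.compile(r"\bconsent\b", re.IGNORECASE),
}


def find_provisions(sections):
    """Map each provision to the section numbers whose text matches it."""
    hits = {name: [] for name in PROVISIONS}
    for number, text in sections.items():
        for name, pattern in PROVISIONS.items():
            if pattern.search(text):
                hits[name].append(number)
    return hits


# Hypothetical contract sections.
sections = {
    "2.1": "The initial term is three years.",
    "14.2": "Neither party may assign this Agreement without prior written consent.",
    "15.1": "Either party may terminate upon a Change of Control of the other.",
}
print(find_provisions(sections))
# {'change-of-control': ['15.1'], 'assignment': ['14.2'], 'consent': ['14.2']}
```

Keyword matching would miss clauses worded differently, so treat this as an illustration of scope, not a substitute for review.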

Prompt

Require a citation for every entry. The deal team can click through to the source document and section to verify each finding before it goes into the summary.
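
A citation is useful because it can be checked. This minimal sketch assumes each finding carries a short quote alongside its document and section (the quote is an addition to what the prompt asks for); the Finding fields, the unverified function, and the sample text are hypothetical.

```python
from dataclasses import dataclass


@dataclass
class Finding:
    """Hypothetical shape of one entry in the issues list."""
    summary: str
    document: str
    section: str
    quote: str  # assumption: each finding includes supporting text


def unverified(findings, room):
    """Return findings whose citation does not resolve to the quoted text."""
    bad = []
    for finding in findings:
        text = room.get(finding.document, {}).get(finding.section)
        # Fail on an unknown document or section, an empty quote, or a mismatch.
        if text is None or not finding.quote or finding.quote not in text:
            bad.append(finding)
    return bad


# Hypothetical room contents: document -> section -> text.
room = {"msa.pdf": {"14.2": "No assignment without prior written consent."}}
findings = [
    Finding("Consent needed to assign", "msa.pdf", "14.2", "prior written consent"),
    Finding("Termination on change of control", "msa.pdf", "15.1", "may terminate"),
]
print([f.section for f in unverified(findings, room)])  # ['15.1']
```

A check like this only confirms the cited text exists; whether it supports the finding is still the deal team's call.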

Source

Read the room directly. With the Box or Datasite connector, the review runs against the live index, so late uploads aren't missed.
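
The gap between a downloaded zip and the live room is a set difference. In this sketch the live index is just a list of paths standing in for whatever a connector returns; that list, the missed_uploads function, and the filenames are assumptions.

```python
import io
import zipfile


def missed_uploads(zip_bytes, live_index):
    """Return paths in the live index that the downloaded zip does not contain."""
    with zipfile.ZipFile(io.BytesIO(zip_bytes)) as archive:
        downloaded = set(archive.namelist())
    return sorted(set(live_index) - downloaded)


# Build a hypothetical snapshot zip in memory.
buf = io.BytesIO()
with zipfile.ZipFile(buf, "w") as archive:
    archive.writestr("contracts/msa.pdf", "")
    archive.writestr("contracts/supply.pdf", "")

# Assumption: the seller uploaded a lease after the download.
live_index = ["contracts/msa.pdf", "contracts/supply.pdf", "contracts/lease.pdf"]
print(missed_uploads(buf.getvalue(), live_index))  # ['contracts/lease.pdf']
```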

Get a better draft

Practice

Add an example to match. Drop a prior diligence summary you like into the folder and Claude matches your structure and headings.

Practice

Ask it to flag uncertainty. Add "flag anything you're not confident about" so you know which entries to verify first.
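
One way to use those flags is to set the verification order. A minimal sketch, assuming each entry comes back with a flagged marker; the field names, the review_order function, and the entries are hypothetical.

```python
def review_order(entries):
    """Put flagged entries first; sorted() is stable, so ties keep their order."""
    return sorted(entries, key=lambda entry: not entry["flagged"])


# Hypothetical entries; "flagged" marks the ones Claude was unsure about.
entries = [
    {"cite": "msa.pdf s. 14.2", "flagged": False},
    {"cite": "lease.pdf s. 9", "flagged": True},
    {"cite": "supply.pdf s. 3", "flagged": False},
]
print([entry["cite"] for entry in review_order(entries)])
# ['lease.pdf s. 9', 'msa.pdf s. 14.2', 'supply.pdf s. 3']
```

Unflagged entries move down the queue but stay in it.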

Make Claude work for you

Tell Claude your own rules for this task, such as your summary format and the provisions you flag on every deal, then save what you've done as a skill of your own. A few minutes of conversation and it runs with your standards from then on.

Make what we've done in this task so far into a skill called /data-room-review.

Review the skill, and save it if Claude hasn't already.

Make it repeatable

Share it as an artifact

A diligence summary is stale the moment the seller uploads another folder. Ask Claude to publish the document index and issues list as an artifact so the deal team works from one link.

Publish the document index and material-issues list as an artifact for the deal team. Re-run it against the connected data room and keep a short "what's new since the last run" note at the top.
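
The "what's new since the last run" note amounts to comparing two states of the room. This sketch assumes content hashes as the comparison method, which may differ from how Claude tracks changes; the function names, note format, and sample files are hypothetical.

```python
import hashlib


def fingerprint(room):
    """Map each filename to a SHA-256 hash of its bytes (assumed method)."""
    return {name: hashlib.sha256(data).hexdigest() for name, data in room.items()}


def whats_new(previous, current):
    """Summarize added, changed, and removed documents between two runs."""
    added = sorted(current.keys() - previous.keys())
    removed = sorted(previous.keys() - current.keys())
    # Same filename but a different hash means the file was replaced.
    changed = sorted(name for name in current.keys() & previous.keys()
                     if current[name] != previous[name])
    groups = (("Added", added), ("Changed", changed), ("Removed", removed))
    lines = [f"{label}: {', '.join(names)}" for label, names in groups if names]
    return "\n".join(lines) or "No changes since the last run."


# Hypothetical room contents on two consecutive runs.
yesterday = fingerprint({"msa.pdf": b"v1", "supply.pdf": b"v1"})
today = fingerprint({"msa.pdf": b"v2", "supply.pdf": b"v1", "lease.pdf": b"v1"})
print(whats_new(yesterday, today))
# Added: lease.pdf
# Changed: msa.pdf
```

Comparing contents rather than filenames catches a seller replacing a document under the same name.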

Re-run it as the room fills

New documents land in the data room every day during diligence. Ask Claude to set up a scheduled task, or open Scheduled in the sidebar, so that /data-room-review re-runs each morning and the index and issues list stay current.

Set up a scheduled task that runs daily at 7am during the diligence window: re-run /data-room-review against the connected data room, update the document index and issues list, and note what's new since yesterday at the top.

Scheduled task (Active): Data-room diligence refresh

Runs /data-room-review against the connected data room, updates the document index and issues list, and notes what's new since the last run.

Every day at 7am during the diligence window

To use a folder on your computer during a scheduled task, keep your computer on and awake with the Claude desktop app open so Claude can access it.
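
To know when the computer needs to be awake, it helps to spell out "daily at 7am during the diligence window". This sketch is not Claude's scheduler: the next_run function, the window dates, and the use of local time with an inclusive end date are assumptions.

```python
from datetime import date, datetime, time, timedelta


def next_run(now, start, end, at=time(7, 0)):
    """Return the next run inside the window, or None once it has closed."""
    # Never schedule before the window opens.
    day = max(now.date(), start)
    # If that day's run time has already passed, move to the following day.
    if datetime.combine(day, at) <= now:
        day += timedelta(days=1)
    # Assumption: the end date itself still gets a run.
    return datetime.combine(day, at) if day <= end else None


# Hypothetical diligence window, in local time.
start, end = date(2026, 5, 11), date(2026, 6, 19)
print(next_run(datetime(2026, 5, 11, 9, 30), start, end))  # 2026-05-12 07:00:00
print(next_run(datetime(2026, 6, 19, 8, 0), start, end))   # None
```

Giving Claude explicit start and end dates removes any ambiguity about when the window closes.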

Share with your teammates

Your /data-room-review skill now carries your request list, your summary format, and the provisions you flag on every deal. Share it so the corporate team runs the room the same way, and the issues list reads consistently no matter who picks up a folder.

Going forward