Debate practice with feedback

Test your ideas against opposing views through an interactive tool where you defend your position and get real-time pushback.

15 min · Personal · Claude

1. Describe the task

Claude can take your position and research the opposing viewpoints in depth. It can then turn that research into an interactive practice environment where you test your responses and get immediate feedback.

Tell Claude your debate topic and any arguments you've already encountered. Ask it to create an interactive simulator, and specify that you want performance feedback after each round.

I have a debate coming up and need to prepare. I want to be able to state my topic and position, then get challenged with real counterarguments and evidence so I can test my responses.

Can you create an artifact where I can practice debating any topic against the strongest possible opponent? Make it genuinely tough. I need practice against the best case for the other side, not weak strawman arguments.

The artifact's design should be offwhite with grayscale foundation with desaturated watercolor punctuation and analog fidelity through blueprint grids and paper textures. Think editorial refinement meets architectural drawing with transparency modulation, atmospheric zoning, and layered warmth.

2. Give Claude context

Enable the right capabilities for Claude to build interactive tools.

Required context

The first time the artifact uses Claude, you see a permission request and choose whether to allow it.

Allowing it lets the artifact use Claude's reasoning, so your debate simulator can generate counterarguments and evaluate your responses in real time, all within the tool itself.

3. What Claude creates

Claude researches the strongest intellectual opposition to your position, then creates an interactive practice simulator where you defend your arguments against a challenging opponent. The artifact uses Claude's API to generate counterarguments in real time, evaluate your responses, and adapt the difficulty to your performance.
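
To make the evaluate-and-adapt step concrete, here is a minimal sketch of how a simulator like this might turn an evaluation into the opponent's next move. It assumes the model is asked to reply in JSON. The field names, the 1 to 5 difficulty scale, the adjustment rules, and the function names are all hypothetical; the artifact Claude builds for you may work differently.

```typescript
// Hypothetical labels for how a response was judged.
type Verdict = "strong" | "weak" | "dodged";

// Assumed shape of the model's JSON reply.
interface Evaluation {
  verdict: Verdict;
  feedback: string;
}

interface TurnPlan {
  difficulty: number;
  instruction: string;
}

// Assumed scale: 1 is gentle, 5 is the toughest opponent.
const MAX_DIFFICULTY = 5;

function isVerdict(value: unknown): value is Verdict {
  return value === "strong" || value === "weak" || value === "dodged";
}

// Validates the reply instead of trusting it, since model output can drift.
function parseEvaluation(raw: string): Evaluation {
  const data: unknown = JSON.parse(raw);
  if (typeof data !== "object" || data === null) {
    throw new Error("Evaluation must be a JSON object");
  }
  const { verdict, feedback } = data as Record<string, unknown>;
  if (!isVerdict(verdict) || typeof feedback !== "string") {
    throw new Error("Evaluation needs a valid verdict and feedback");
  }
  return { verdict, feedback };
}

// Hypothetical rules: dodges and strong answers raise the difficulty,
// while weak answers keep it steady so the same flaw can be practiced.
function planNextTurn(difficulty: number, evaluation: Evaluation): TurnPlan {
  const harder = Math.min(difficulty + 1, MAX_DIFFICULTY);
  switch (evaluation.verdict) {
    case "dodged":
      return { difficulty: harder, instruction: "Press the unanswered question again." };
    case "strong":
      return { difficulty: harder, instruction: "Concede the point, then raise a new argument." };
    case "weak":
      return { difficulty, instruction: "Probe the flaw named in the feedback." };
  }
}

// Illustrative reply: a dodge at difficulty 3 raises the next turn to 4.
const evaluation = parseEvaluation(
  '{"verdict": "dodged", "feedback": "The cost question went unanswered."}'
);
const plan = planNextTurn(3, evaluation);
```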

Done! I've created a Debate Practice Simulator (React Artifact).

This Simulator has three phases:

Research Phase:

  • Claude generates a research brief analyzing the 3 strongest opposing arguments with evidence
  • Creates an intelligent opponent persona that genuinely believes the opposing view

Practice Interface:

  • Visual performance dashboard tracking strong arguments, weak responses, and dodged questions
  • Opponent challenges presented in cards with a torn-paper aesthetic and a flame icon
  • Response input with paper-grain texture and organic focus effects
  • Real-time evaluation from Claude analyzing your logic, evidence, and rhetoric
  • Adaptive difficulty that presses harder on dodges and acknowledges strong points

Analysis Phase:

  • Performance breakdown with color-coded statistics across all three rounds
  • Round-by-round history showing each challenge, your response, and evaluation
  • Opposition research brief displaying Claude's analysis of the strongest counterarguments
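
The dashboard and the analysis phase can both draw on the same record of each round. As a rough sketch, a simulator might store rounds and summarize them like this. The Round and Analysis types, the analyze function, and the sample rounds are hypothetical, not code from the artifact described above.

```typescript
// Hypothetical labels matching the dashboard's three categories.
type Verdict = "strong" | "weak" | "dodged";

// Assumed record of one round: the challenge, the response, the evaluation.
interface Round {
  challenge: string;
  response: string;
  verdict: Verdict;
}

interface Analysis {
  counts: Record<Verdict, number>;
  strongRate: number; // fraction of rounds judged strong, from 0 to 1
  toReview: Round[]; // rounds judged weak or dodged
}

function analyze(rounds: Round[]): Analysis {
  const counts: Record<Verdict, number> = { strong: 0, weak: 0, dodged: 0 };
  for (const round of rounds) {
    counts[round.verdict] += 1;
  }
  return {
    counts,
    // Avoids dividing by zero before any round has been played.
    strongRate: rounds.length === 0 ? 0 : counts.strong / rounds.length,
    toReview: rounds.filter((round) => round.verdict !== "strong"),
  };
}

// Made-up placeholder rounds for illustration.
const analysis = analyze([
  { challenge: "Where is the evidence?", response: "Cites a source", verdict: "strong" },
  { challenge: "Who pays for it?", response: "Changes the subject", verdict: "dodged" },
  { challenge: "What about side effects?", response: "Asserts there are none", verdict: "weak" },
]);
```

Computing the statistics from the stored rounds, rather than keeping separate counters, keeps the breakdown consistent with the round-by-round history.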

4. Follow-up prompts

Continue the conversation with Claude to refine, expand, or explore further.

Analyze your weaknesses

Get detailed feedback on where your arguments fell short.

Review my responses from the practice session. From each weak point you identified, explain: (1) why it was weak, (2) what assumption I made that was flawed, (3) show how a skilled debater would have exploited that gap, and (4) a stronger version of what I could've said.

Create response cards for predictable questions

Identify the 5 to 10 topics or questions you're most likely to face and prepare strong answers. Claude can predict common challenges based on your position, then help you craft concise responses you can practice until they sound natural.

Based on my position, what are the 5 questions I'm most likely to get asked? For each one, draft a 30-second response that directly answers the question, uses evidence, and doesn't sound rehearsed. I want to practice these until they feel conversational.

Handle specific rhetorical tactics

Prepare for the ways opponents actually derail arguments: emotional appeals, false equivalencies, and moving goalposts. Claude can simulate these tactics and show you how to redirect without appearing defensive or dismissive.

My opponent tends to pivot to emotional stories when data doesn't support their position. Practice that scenario—when I present evidence, respond with an emotional anecdote that sounds compelling. Then show me how to acknowledge the story while returning to the actual question without seeming cold.

5. Tricks, tips, and troubleshooting

Ask for the research first, then practice

Don't jump straight into the practice tool. Say: "Show me the research brief first, then create the simulator." This gives you time to understand the strongest opposing arguments before you start defending your position.

Customize the artifact's design

To give your debate artifact its own style, tell Claude about your favorite brands, design works, or aesthetic preferences, or paste in code snippets from designs you like.

Artifacts that use Claude

This debate simulator calls Claude from within the tool in real time, so it generates counterarguments on demand, adapted to your specific position, rather than serving pre-written responses.
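
One plausible way to get that adaptive behavior is to rebuild the opponent's prompt on every turn from your position, the research brief, and the exchange so far. The sketch below assumes this approach. The types, prompt wording, and function names are hypothetical, and the complete parameter is a stand-in for whatever mechanism the artifact uses to reach Claude, not a real API.

```typescript
interface Exchange {
  opponent: string;
  user: string;
}

// Hypothetical state the simulator carries between turns.
interface DebateState {
  topic: string;
  position: string;
  brief: string;
  exchanges: Exchange[];
}

// Assumed stand-in for the artifact's call to Claude.
type Complete = (promptText: string) => Promise<string>;

// Includes the full transcript so the next challenge can respond
// to what the user actually said.
function buildOpponentPrompt(state: DebateState): string {
  const transcript = state.exchanges
    .map((e, i) => `Round ${i + 1}\nOpponent: ${e.opponent}\nUser: ${e.user}`)
    .join("\n\n");
  return [
    `Topic: ${state.topic}`,
    `The user argues: ${state.position}`,
    `Research brief on the opposing side:\n${state.brief}`,
    `Debate so far:\n${transcript || "(no rounds yet)"}`,
    "Argue the opposing side with the strongest case, never a strawman.",
  ].join("\n\n");
}

// Requests a fresh challenge for the current state of the debate.
function nextChallenge(state: DebateState, complete: Complete): Promise<string> {
  return complete(buildOpponentPrompt(state));
}

// Placeholder debate for illustration.
const opponentPrompt = buildOpponentPrompt({
  topic: "Four-day work week",
  position: "It should be the default",
  brief: "Coverage gaps, transition costs, uneven fit across industries",
  exchanges: [{ opponent: "Who covers the fifth day?", user: "Staggered schedules" }],
});
```

Because each prompt carries your latest answer, two sessions on the same topic can diverge as soon as you argue differently.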

6. Ready to try for yourself?

Practice against the strongest opposition before the real debate. Claude researches counterarguments and builds you an interactive tool that shows where your reasoning breaks down.