Write the design doc or RFC

A structured proposal with prior art and trade-offs filled in.

10 min · Engineering · Claude Cowork

Set up

Try a plugin

The Engineering plugin ships with /system-design as a starting point, already structured to fill an RFC template and look up prior art across your wiki. If your admin manages plugins and it's not available yet, skip this step. The prompt below works without it.

Engineering: Streamline engineering workflows such as standups, code review, architecture decisions, incident response, and technical documentation. Works with your existing tools or standalone.
/system-design: Design systems, services, and architectures.
/architecture: Create or evaluate an architecture decision record (ADR).

Connect your tools

Claude does more when it works directly with your systems: it can read your wiki and code, then write the draft where your team reviews it. You control permissions and access.

Add a connector for each tool you want Claude to use.

Confluence
Look up prior RFCs and architecture pages and write the new doc straight into your engineering space. Confluence access comes through the Atlassian Rovo connector (Jira and Confluence).

GitHub
Read the relevant code and past ADRs so the proposal references the system as it actually is.

Notion (optional)
Pull the RFC template and publish the draft into your design-review database.

Set your working folder

Drag the files you'll use (your RFC template, the one-pager or notes you've already written, related past RFCs, the service's architecture diagram) into one folder and point Claude at it. Claude reads from there and writes the draft, the alternatives table, and the diagram back to it. Create a project from your RFCs folder so your template, your review checklist, and your team's writing conventions stay attached.

RFCs / 0087-streaming-events
rfc-template.md · Jan 4, 2026 · 2 KB
notes-streaming-migration.md · Apr 24, 2026 · 5 KB
current-pipeline-diagram.png · Mar 11, 2026 · 142 KB

In Cowork’s chat bar: RFCs / 0087-streaming-events
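
If you set these folders up often, a quick check can catch a missing input before you point Claude at one. Here's a minimal sketch, assuming the three files in the example folder are the ones you need. The helper missing_inputs is hypothetical and not part of Cowork, and treating an empty file as missing is an assumption.

```python
import tempfile
from pathlib import Path

# File names from the example folder; swap in your own list.
EXPECTED = [
    "rfc-template.md",
    "notes-streaming-migration.md",
    "current-pipeline-diagram.png",
]


def missing_inputs(folder: Path) -> list[str]:
    """Hypothetical helper: list expected files that are absent or empty."""
    missing = []
    for name in EXPECTED:
        path = folder / name
        # Assumption: a zero-byte file counts as missing.
        if not path.is_file() or path.stat().st_size == 0:
            missing.append(name)
    return missing


# Demo: a throwaway folder that holds only the template.
with tempfile.TemporaryDirectory() as tmp:
    folder = Path(tmp) / "RFCs" / "0087-streaming-events"
    folder.mkdir(parents=True)
    (folder / "rfc-template.md").write_text("# RFC\n")
    gaps = missing_inputs(folder)

print(gaps)
# ['notes-streaming-migration.md', 'current-pipeline-diagram.png']
```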

The prompt

Copy this into Claude

Write a design doc for moving our event pipeline from batch to streaming. Look up prior art and architecture constraints, then draft the proposal in our RFC template: problem, goals and non-goals, two or three approaches with trade-offs, the recommendation, and open questions. I'll fill in the parts only I know.

Working folder: RFCs / 0087-streaming-events
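
The prompt names five sections and asks for two or three approaches, so you can check a draft's shape mechanically. Here's a rough sketch, assuming your template is Markdown with one "## " heading per section and one "### " heading per approach. The exact heading names and both helpers are hypothetical, so match them to your own template.

```python
# Assumption: heading names mirror the sections listed in the prompt.
REQUIRED = [
    "Problem",
    "Goals and non-goals",
    "Approaches",
    "Recommendation",
    "Open questions",
]


def split_sections(draft: str) -> dict[str, list[str]]:
    """Hypothetical helper: map each lowercased '## ' heading to its lines."""
    sections: dict[str, list[str]] = {}
    current = None
    for line in draft.splitlines():
        if line.startswith("## "):
            current = line[3:].strip().lower()
            sections[current] = []
        elif current is not None:
            sections[current].append(line)
    return sections


def review(draft: str) -> list[str]:
    """Hypothetical helper: report missing sections and the approach count."""
    sections = split_sections(draft)
    issues = [f"missing section: {name}" for name in REQUIRED
              if name.lower() not in sections]
    # Assumption: each approach gets its own '### ' subheading.
    count = sum(line.startswith("### ") for line in sections.get("approaches", []))
    if not 2 <= count <= 3:
        issues.append(f"expected 2 or 3 approaches, found {count}")
    return issues


draft = """## Problem
## Goals and non-goals
## Approaches
### Full streaming
## Recommendation
"""
print(review(draft))
# ['missing section: Open questions', 'expected 2 or 3 approaches, found 1']
```

This only checks structure. Whether the trade-offs hold up is still your call.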

Why this works

Prompt: Ask for prior art explicitly. Claude searches your wiki and past RFCs so the doc cites what's been tried before.

Prompt: Force two or three approaches. You get a real trade-off table, not a sales pitch for the first idea.

Prompt: Say which parts you'll fill in. Claude handles structure and lookup; you spend time on the actual judgment call.

Source: Give it your template to follow. Output follows your sections and headings, so reviewers see the structure they expect.
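
Two of these ideas fit together in one small example: every approach gets judged on the same criteria, and anything only you know stays marked for you. Here's a minimal sketch of that table shape, not how Claude builds it. The criteria, the approach names, the cell values, and the tradeoff_table helper are all hypothetical.

```python
# Hypothetical criteria; use the ones your reviewers always ask about.
CRITERIA = ["Latency", "Migration effort", "Operational risk"]
TODO = "TODO (author)"  # Assumed marker for cells only the author can fill.


def tradeoff_table(approaches: dict[str, dict[str, str]]) -> str:
    """Hypothetical helper: render one Markdown row per approach."""
    if len(approaches) < 2:
        raise ValueError("a trade-off table needs at least two approaches")
    header = ["Approach", *CRITERIA]
    rows = [header, ["---"] * len(header)]
    for name, notes in approaches.items():
        # Blank cells become visible TODOs instead of being dropped.
        rows.append([name, *(notes.get(c, TODO) for c in CRITERIA)])
    return "\n".join("| " + " | ".join(row) + " |" for row in rows)


# Placeholder values for illustration only.
table = tradeoff_table({
    "Smaller batches": {"Latency": "higher", "Migration effort": "low"},
    "Full streaming": {"Latency": "lower", "Migration effort": "high"},
})
print(table)
```

Refusing to render a single row is the point: with one approach there is nothing to compare.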

Get a better draft

Practice: Add an example to match. Drop an RFC you like into the folder and Claude matches its structure and voice.

Practice: Ask it to flag uncertainty. Add "flag anything you're not confident about" so you know where to look first when you review the draft.
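
Flags are easier to find when they share one format. Here's a small sketch, assuming you also ask Claude to write each flag as [UNSURE: reason]. That marker is a made-up convention rather than a built-in output format, and the flagged helper and sample draft are hypothetical.

```python
import re

# Assumption: the prompt asked for flags in the form [UNSURE: reason].
FLAG = re.compile(r"\[UNSURE:\s*(.+?)\]")


def flagged(draft: str) -> list[tuple[int, str]]:
    """Hypothetical helper: return (line number, reason) for every flag."""
    return [
        (number, match.group(1))
        for number, line in enumerate(draft.splitlines(), start=1)
        for match in FLAG.finditer(line)
    ]


# Made-up draft text for illustration.
draft = """## Problem
The batch job runs nightly. [UNSURE: schedule taken from an old page]
## Recommendation
Move to streaming. [UNSURE: ordering needs not confirmed]
"""
for number, reason in flagged(draft):
    print(f"line {number}: {reason}")
# line 2: schedule taken from an old page
# line 4: ordering needs not confirmed
```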

Make Claude work for you

A plugin skill is a starting point. Customize it with your own practices and expertise, or save what you've done as a skill of your own. A few minutes of conversation and it runs with your standards from then on.

Make what we've done in this task so far into a skill, or edit the /system-design skill with my feedback.

Working folder: RFCs

Make it repeatable

Run it from any one-pager

Design docs often start as a paragraph in a Slack thread or a notes file. Ask Claude to set up a scheduled task, or open Scheduled in the sidebar to create one. On each run, the customized skill checks your RFCs/inbox folder and turns any new one-pager into a structured first draft.

Set up a scheduled task for weekdays at 9am: check RFCs/inbox for new one-pagers, run /system-design on each one, and write the structured draft to a numbered folder under RFCs/.

Working folder: RFCs

Scheduled task (active): RFC inbox to draft

Weekdays at 9am, picks up new one-pagers from RFCs/inbox, runs /system-design with prior-art lookup, and writes a structured draft to a numbered RFC folder.

Every weekday at 9:00am
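
The task has to decide two things on each run: which one-pagers are new, and which number comes next. Here's one way to think about that logic, as a sketch and not what the scheduled task runs internally. It assumes folders follow the 0087-streaming-events pattern, one-pagers are .md files, and a one-pager counts as handled once a numbered folder shares its name. The plan_drafts helper and schema-registry.md are hypothetical.

```python
import re
import tempfile
from pathlib import Path

# Assumption: RFC folders look like 0087-streaming-events.
NUMBERED = re.compile(r"^(\d{4})-(.+)$")


def plan_drafts(rfcs: Path) -> list[tuple[str, str]]:
    """Hypothetical helper: pair each new one-pager with its target folder."""
    highest, drafted = 0, set()
    for entry in rfcs.iterdir():
        match = NUMBERED.match(entry.name)
        if entry.is_dir() and match:
            highest = max(highest, int(match.group(1)))
            drafted.add(match.group(2))

    plan = []
    for note in sorted((rfcs / "inbox").glob("*.md")):
        # Assumption: a matching folder name means it was already drafted.
        if note.stem in drafted:
            continue
        highest += 1
        plan.append((note.name, f"{highest:04d}-{note.stem}"))
    return plan


# Demo: one note already has a folder, the other (hypothetical) is new.
with tempfile.TemporaryDirectory() as tmp:
    rfcs = Path(tmp) / "RFCs"
    (rfcs / "inbox").mkdir(parents=True)
    (rfcs / "0087-streaming-events").mkdir()
    (rfcs / "inbox" / "streaming-events.md").write_text("notes")
    (rfcs / "inbox" / "schema-registry.md").write_text("notes")
    plan = plan_drafts(rfcs)

print(plan)  # [('schema-registry.md', '0088-schema-registry')]
```

Whatever rule you pick for "new", spell it out in the task prompt so a daily run doesn't draft the same one-pager twice.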

Share with your teammates

Your customized /system-design now carries your template, your prior-art sources, and your reviewers' standing questions. Share it so every tech lead's RFC arrives in the same shape, and architecture review spends time on the decision instead of the formatting.

What changes for design review