Competitive teardown and heuristic audit

Heuristic-scored teardown of competitor flows with evidence.

10 min · Design · Claude Cowork

Set up

Try a plugin

The Design plugin ships with /design-critique, a command already structured to review a screen for usability, hierarchy, and consistency. If your admin manages plugins and Design isn't available yet, skip this step. The prompt below works without it.

Design: Accelerate design workflows (critique, design system management, UX writing, accessibility audits, research synthesis, and dev handoff). From exploration to pixel-perfect specs.
/design-critique: Get structured design feedback on usability, hierarchy, and consistency.
/design-system: Audit, document, or extend your design system.

Connect your tools

Claude can do more when it works directly with your systems. You control permissions and access.

Add a connector for each tool you want Claude to use.

Figma: Compare competitor screens against your own current frames side by side.
Miro: Drop the scored teardown onto a board for the competitive workshop.
Google Drive (optional): Read the competitor docs folder and write the teardown back as a shareable Doc.

Set your working folder

Drag the files you'll use (competitor flow screenshots, competitor help-center PDFs, your own current screens, and your heuristic rubric) into one folder on your machine, then give Claude access to that folder in the Claude desktop app. Claude reads from the folder and writes the scored teardown back to it. If you do teardowns regularly, create a project from the folder so your rubric and memory stay attached.

Competitive / Teardown-Q2

File                           Date            Size
competitor-a-onboarding.png    Apr 23, 2026    2.4 MB
competitor-b-checkout.png      Apr 23, 2026    1.9 MB
heuristic-rubric.pdf           Jan 12, 2026    64 KB

In Cowork’s chat bar: Competitive / Teardown-Q2

The prompt

Copy this into Claude

Run a heuristic audit of these competitors. Score each screen against Nielsen's ten heuristics plus our three custom ones, note where each competitor is stronger or weaker than us, and end with the three patterns worth stealing and the three to avoid.

Working folder: Competitive / Teardown-Q2

Why this works

Prompt: Score against a named rubric. Nielsen's ten heuristics plus your three custom ones give you comparable scores, not vibes.

Prompt: Compare against your own baseline. Every finding is measured against your current product.

Prompt: Ask for a clear recommendation. Three patterns to steal and three to avoid turn the teardown into a decision, not a report.

Source: Your source files are the evidence. Every score points at a frame in the folder.
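
If it helps to see these four ideas working together, here is a minimal sketch of the scoring logic. It is an illustration, not how Claude performs the audit. It assumes a 1 to 5 scale where higher is better and one score per product, flow, and heuristic. The Score fields, function names, the "us" label, the our-*.png filenames, and all score values are hypothetical.

```python
from dataclasses import dataclass


@dataclass(frozen=True)
class Score:
    """One rubric score. All field names are hypothetical."""
    product: str    # "us" marks the baseline (assumed label)
    flow: str       # e.g. onboarding or checkout
    heuristic: str  # a heuristic from the rubric
    value: int      # assumed 1-5 scale, higher is better
    evidence: str   # file in the working folder that backs the score


def gaps_to_baseline(scores, baseline="us"):
    """Return (gap, score) pairs for competitors, biggest lead over us first."""
    ours = {(s.flow, s.heuristic): s.value for s in scores if s.product == baseline}
    gaps = [
        (s.value - ours[(s.flow, s.heuristic)], s)
        for s in scores
        # Skip competitor scores that have no matching baseline score.
        if s.product != baseline and (s.flow, s.heuristic) in ours
    ]
    return sorted(gaps, key=lambda pair: pair[0], reverse=True)


def steal_and_avoid(gaps, n=3):
    """Pick up to n largest competitor leads and up to n largest deficits."""
    steal = [pair for pair in gaps if pair[0] > 0][:n]
    avoid = [pair for pair in reversed(gaps) if pair[0] < 0][:n]
    return steal, avoid


# Placeholder scores for illustration only, not real audit results.
scores = [
    Score("us", "onboarding", "Visibility of system status", 3, "our-onboarding.png"),
    Score("us", "checkout", "Error prevention", 4, "our-checkout.png"),
    Score("competitor-a", "onboarding", "Visibility of system status", 5,
          "competitor-a-onboarding.png"),
    Score("competitor-b", "checkout", "Error prevention", 2,
          "competitor-b-checkout.png"),
]

steal, avoid = steal_and_avoid(gaps_to_baseline(scores))
for label, picks in (("steal", steal), ("avoid", avoid)):
    for gap, s in picks:
        print(f"{label}: {s.product}, {s.heuristic} ({gap:+d}), see {s.evidence}")
# steal: competitor-a, Visibility of system status (+2), see competitor-a-onboarding.png
# avoid: competitor-b, Error prevention (-2), see competitor-b-checkout.png
```

Ranking by the gap to your own score, rather than by the raw score, keeps the baseline in every finding, and carrying the filename along lets a reviewer check each pick against its frame.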

Get a better draft

Practice: Add an example to match. Drop a teardown you like into the folder and Claude matches its structure and voice.

Practice: Ask it to flag uncertainty. Add "flag anything you're not confident about" so you know where to look first when you review the draft.

Make Claude work for you

Tell Claude your own rules for this task, such as your severity scale and your steal/avoid framing, then save what you've done as a skill of your own. It takes a few minutes of conversation, and the skill applies your standards from then on.

Make what we've done in this task so far into a skill called /heuristic-audit.

Working folder: Competitive / Teardown-Q2

Review the skill, and save it if Claude hasn't already.

Make it repeatable

Share it as an artifact

Competitors ship weekly, so a static teardown ages fast. Ask Claude to publish the scorecard as an artifact so product leadership has one link, then re-run the skill or schedule it to keep the scorecard current.

Publish that teardown scorecard as an artifact. Keep a "what changed since last quarter" note at the top.

Working folder: Competitive / Teardown-Q2
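
The "what changed since last quarter" note boils down to a diff between two scorecards. A minimal sketch, assuming each scorecard maps a (product, heuristic) pair to a numeric score; that shape, the function name, and the values are hypothetical, and Claude may build the note differently.

```python
def what_changed(previous, current):
    """List score changes between two scorecards.

    Assumed (hypothetical) shape: {(product, heuristic): score}.
    """
    notes = []
    for key in sorted(previous.keys() | current.keys()):
        product, heuristic = key
        old, new = previous.get(key), current.get(key)
        if old == new:
            continue  # unchanged scores stay out of the note
        if old is None:
            change = f"newly scored at {new}"
        elif new is None:
            change = f"no longer scored (was {old})"
        else:
            change = f"{'up' if new > old else 'down'} from {old} to {new}"
        notes.append(f"{product}, {heuristic}: {change}")
    return notes


# Placeholder scores for illustration only.
last_quarter = {
    ("us", "Error prevention"): 4,
    ("competitor-a", "Error prevention"): 2,
}
this_quarter = {
    ("us", "Error prevention"): 4,
    ("competitor-a", "Error prevention"): 3,
    ("competitor-b", "Error prevention"): 3,
}

print("\n".join(what_changed(last_quarter, this_quarter)))
# competitor-a, Error prevention: up from 2 to 3
# competitor-b, Error prevention: newly scored at 3
```

The diff is only meaningful if both quarters used the same rubric and scale, which is one more reason to keep them in the skill.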

Run it weekly to catch competitor releases

Ask Claude to set up a scheduled task, or open Scheduled in the sidebar, and set /heuristic-audit to run every Monday so it picks up any new screenshots dropped in the folder.

Set up a scheduled task for Mondays at 10am: check Competitive/Teardown-Q2 for new screenshots and re-run /heuristic-audit, updating the scorecard and flagging any heuristic where a competitor overtook us.

Working folder: Competitive / Teardown-Q2

Scheduled task (active): Weekly competitive rescore

Each Monday at 10am, checks the teardown folder for new screenshots, re-runs /heuristic-audit, and flags any heuristic where a competitor overtook us.

Schedule: Every Monday at 10am

To use a folder on your computer during a scheduled task, keep your computer on and awake with the Claude desktop app open so Claude can access it.
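
The weekly task depends on two checks: which screenshots are new, and where a competitor overtook you. A minimal sketch of one way to define them, assuming screenshots are .png files, "new" means a filename not seen in an earlier run, and "overtook" means a competitor was at or below your score last run and is above it now. The function names, the scorecard shape, the "us" label, and the values are hypothetical; this is not how the scheduled task is implemented.

```python
from pathlib import Path


def new_screenshots(folder, seen):
    """Return .png filenames in folder that are not in the set of seen names."""
    return sorted(p.name for p in Path(folder).glob("*.png") if p.name not in seen)


def overtakes(previous, current, baseline="us"):
    """Flag (product, heuristic) pairs where a competitor moved ahead of us.

    Assumed (hypothetical) scorecard shape: {(product, heuristic): score},
    with higher scores being better.
    """
    flagged = []
    for (product, heuristic), theirs_now in sorted(current.items()):
        if product == baseline:
            continue
        theirs_before = previous.get((product, heuristic))
        ours_before = previous.get((baseline, heuristic))
        ours_now = current.get((baseline, heuristic))
        if None in (theirs_before, ours_before, ours_now):
            continue  # not enough history to call it an overtake
        if theirs_before <= ours_before and theirs_now > ours_now:
            flagged.append((product, heuristic))
    return flagged


# Placeholder scores for illustration only.
last_run = {
    ("us", "Error prevention"): 3,
    ("competitor-a", "Error prevention"): 3,
    ("competitor-b", "Error prevention"): 4,
}
this_run = {
    ("us", "Error prevention"): 3,
    ("competitor-a", "Error prevention"): 4,
    ("competitor-b", "Error prevention"): 5,
}

print(overtakes(last_run, this_run))
# [('competitor-a', 'Error prevention')]
```

Here competitor-b is not flagged because it was already ahead. If you also want to hear about a lead that widened, say so in the scheduled prompt.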

Share with your teammates

Your /heuristic-audit skill now carries your rubric, your severity scale, and your steal/avoid framing. Share it so every designer and PM scores competitors the same way, and the quarterly review compares like with like.

What changes for competitive review