Design system drift review

Shipped screens and PRs flagged for design-system drift.

15 min · Design · Claude Cowork

Set up

Try a plugin

The Design plugin ships with /design-system already structured to audit components for naming, token use, and hardcoded values. If your admin manages plugins and it's not available yet, skip this step. The prompt below works without it.

Design: Accelerate design workflows (critique, design system management, UX writing, accessibility audits, research synthesis, and dev handoff). From exploration to pixel-perfect specs.
/design-system: Audit, document, or extend your design system.
/ux-copy: Write or review UX copy (microcopy, error messages, empty states, CTAs).

Connect your tools

Claude can do more when it works directly with your systems, such as reading PRs and posting reports. You control permissions and access.

Add a connector for each tool you want Claude to use.

GitHub: Read open PRs that touch UI and post the drift report as a review comment.
Figma: Use the published library as the source of truth for tokens and components.
Slack (optional): Post the daily drift summary to the design-system channel for triage.

Set your working folder

Drag the files you'll use (production screenshots, the PR diffs you're reviewing, your tokens file, the component inventory) into one folder on your machine, then give Claude access to it in the Claude desktop app. Claude reads from the folder and writes the drift report back to it. If you run design QA regularly, create a project from that folder so your design-system source files stay attached.

Design-QA / Sprint-42
prod-settings-billing.png · Apr 27, 2026 · 820 KB
pr-4821-billing-panel.diff · Apr 27, 2026 · 14 KB
tokens.json · Apr 20, 2026 · 18 KB

In Cowork’s chat bar: Design-QA / Sprint-42
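
A review is only as complete as the folder it reads from. Here's a minimal sketch of a pre-flight check for the four kinds of input named above. The filename patterns and the missing_inputs helper are hypothetical, so adjust them to however your team names files.

```python
from fnmatch import fnmatch

# Assumption: these filename patterns are hypothetical naming conventions.
EXPECTED_INPUTS = {
    "production screenshots": "*.png",
    "PR diffs": "*.diff",
    "tokens file": "tokens*.json",
    "component inventory": "*inventory*",
}


def missing_inputs(filenames: list[str]) -> list[str]:
    """Hypothetical helper: name each input type with no matching file."""
    return [
        label
        for label, pattern in EXPECTED_INPUTS.items()
        if not any(fnmatch(name.lower(), pattern) for name in filenames)
    ]


# The three files shown in the Sprint-42 folder.
sprint_42 = [
    "prod-settings-billing.png",
    "pr-4821-billing-panel.diff",
    "tokens.json",
]
print(missing_inputs(sprint_42))  # ['component inventory']
```

To check a real folder, pass in the result of os.listdir() for that path.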

The prompt

Copy this into Claude

Review the shipped screens and open PRs in this folder against our design system. For each one, list every place it drifts from our tokens, components, spacing, or interaction patterns, rate the severity, and suggest the system-compliant fix. Skip anything that already matches.

Working folder: Design-QA / Sprint-42
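
To make "drift from our tokens" concrete, here's a rough sketch of the simplest case: hardcoded values on the added lines of a PR diff. It's an illustration using a plain regex scan, not how Claude performs the review. The token names and values, the sample diff, and the find_hardcoded helper are all hypothetical.

```python
import re

# Assumption: a flat name-to-value map with hypothetical tokens.
TOKENS = {"color.brand.primary": "#0055ff", "space.2": "8px", "space.4": "16px"}
VALUE_TO_TOKEN = {value: name for name, value in TOKENS.items()}

# Matches six-digit hex colors and pixel lengths such as 14px or 1.5px.
LITERAL = re.compile(r"#[0-9a-fA-F]{6}\b|\b\d+(?:\.\d+)?px\b")


def find_hardcoded(diff: str) -> list[tuple[str, str]]:
    """Hypothetical helper: return (literal, suggested fix) pairs."""
    findings = []
    for line in diff.splitlines():
        # Only added lines count; "+++" is the file header, not code.
        if not line.startswith("+") or line.startswith("+++"):
            continue
        for literal in LITERAL.findall(line):
            token = VALUE_TO_TOKEN.get(literal.lower())
            fix = f"replace with {token}" if token else "no matching token"
            findings.append((literal, fix))
    return findings


# Hypothetical diff excerpt.
sample_diff = "\n".join([
    "+++ b/BillingPanel.css",
    "-  padding: var(--space-4);",
    "+  padding: 14px;",
    "+  color: #0055FF;",
    "+  margin: var(--space-2);",
])
for literal, fix in find_hardcoded(sample_diff):
    print(f"{literal}: {fix}")
# 14px: no matching token
# #0055FF: replace with color.brand.primary
```

The margin line already uses a token, so it never shows up. A scan like this can't judge component choice or interaction patterns, which the prompt also names.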

Why this works

Prompt: Spell out what to check for. Naming tokens, components, spacing, and interaction patterns gives Claude an explicit checklist.

Prompt: Ask for a severity on each finding. Whoever triages the report can see what to fix this sprint.

Prompt: Say what to leave out. Skipping anything that already matches keeps the report to items that need work.

Source: Put the reference files in the folder. Claude reads your current tokens and component inventory from the files instead of relying on memory.
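
The three prompt choices can be sketched as rules for shaping a report: a fixed checklist, a severity on every item, and matches dropped. The Check fields, the high/medium/low scale, and the sample rows below are assumptions for illustration, not the format Claude produces.

```python
from dataclasses import dataclass

CHECKLIST = {"tokens", "components", "spacing", "interaction"}
# Assumption: a three-level scale, where a lower rank sorts first.
SEVERITY_RANK = {"high": 0, "medium": 1, "low": 2}


@dataclass(frozen=True)
class Check:
    """Hypothetical record comparing a shipped value with the system value."""
    category: str
    actual: str
    expected: str
    severity: str


def build_report(checks: list[Check]) -> list[Check]:
    """Hypothetical helper: keep only drift, most severe first."""
    unknown = {c.category for c in checks} - CHECKLIST
    if unknown:
        raise ValueError(f"not on the checklist: {sorted(unknown)}")
    drift = [c for c in checks if c.actual != c.expected]
    return sorted(drift, key=lambda c: SEVERITY_RANK[c.severity])


# Hypothetical sample rows; the second one matches and is skipped.
report = build_report([
    Check("spacing", "14px", "16px", "low"),
    Check("tokens", "color.text", "color.text", "low"),
    Check("components", "custom div", "Button", "high"),
])
print([c.category for c in report])  # ['components', 'spacing']
```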

Get a better draft

Practice: Add an example to match. Drop a drift report you like into the folder and Claude matches its structure and voice.

Practice: Ask it to flag uncertainty. Add "flag anything you're not confident about" so you know where to look first when you review the draft.

Make Claude work for you

Once the prompt produces a drift report you'd actually post on a PR, tell Claude to save what you've done as a skill of your own. Layer in your severity thresholds, your allowed exceptions, your component-to-code mapping, and the comment tone your engineers respond to. After a few minutes of conversation, the skill applies your standards on every run.

Make what we've done in this task so far into a skill called /drift-review.

Working folder: Design-QA / Sprint-42

Review the skill, and save it if Claude hasn't already.
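
Thresholds, exceptions, and mappings are easier to hand over once you can state them precisely. This sketch shows one way to pin them down before you describe them to Claude; it isn't the skill file format. The spacing scale, pixel thresholds, file paths, component names, and rate_spacing helper are all hypothetical.

```python
from typing import Optional

# Assumption: every value in these four rules is a hypothetical placeholder.
SPACING_SCALE_PX = [4, 8, 16, 24]
SEVERITY_THRESHOLDS_PX = [(4, "high"), (2, "medium")]  # largest first
ALLOWED_EXCEPTIONS = {"marketing/Hero.tsx"}
COMPONENT_TO_CODE = {"Button/Primary": '<Button variant="primary">'}


def rate_spacing(path: str, value_px: int) -> Optional[str]:
    """Hypothetical helper: return a severity, or None if nothing to report."""
    if path in ALLOWED_EXCEPTIONS:
        return None
    # Distance from the closest step on the spacing scale.
    offset = min(abs(value_px - step) for step in SPACING_SCALE_PX)
    if offset == 0:
        return None
    for threshold, severity in SEVERITY_THRESHOLDS_PX:
        if offset >= threshold:
            return severity
    return "low"


print(rate_spacing("billing/Panel.tsx", 14))   # medium
print(rate_spacing("marketing/Hero.tsx", 14))  # None
print(COMPONENT_TO_CODE["Button/Primary"])     # <Button variant="primary">
```

The same 14px value is a finding in one file and an allowed exception in another, which is the kind of team knowledge a generic prompt doesn't carry.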

Make it repeatable

Share it as an artifact

Drift compounds quietly between sprints. Ask Claude to publish the report as an artifact so the design-system team has one link to check. Re-run the skill or schedule it to refresh the report.

Publish that drift report as an artifact for the design-system channel. Keep a running tally of high-severity items still open.

Working folder: Design-QA / Sprint-42
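
A running tally amounts to comparing each run's high-severity findings with the previous run's. A minimal sketch using set differences follows, assuming each finding has an ID that stays the same between runs. The IDs, field names, and update_tally helper are hypothetical.

```python
def update_tally(previous_high: set[str], findings: list[dict]) -> dict:
    """Hypothetical helper: compare this run's high items with the last run's."""
    # Assumption: "id" is stable across runs for the same drift item.
    current_high = {f["id"] for f in findings if f["severity"] == "high"}
    return {
        "open": sorted(current_high),
        "new": sorted(current_high - previous_high),
        # No longer high: either fixed or re-rated to a lower severity.
        "cleared": sorted(previous_high - current_high),
    }


# Hypothetical data for two consecutive runs.
last_run = {"billing:button", "billing:color"}
this_run = [
    {"id": "billing:button", "severity": "high"},
    {"id": "settings:modal", "severity": "high"},
    {"id": "settings:gap", "severity": "low"},
]
tally = update_tally(last_run, this_run)
print(len(tally["open"]), tally["new"], tally["cleared"])
# 2 ['settings:modal'] ['billing:color']
```

Stable IDs matter here: if the same issue gets a new name on each run, it looks new and cleared at the same time.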

Run it on every PR that touches UI

Drift is cheapest to catch before merge. Ask Claude to set up a scheduled task, or open Scheduled in the sidebar, and set /drift-review to run twice a day, checking open PRs and the latest production screenshots.

Set up a scheduled task for weekdays at 10am and 4pm: check open PRs labeled "ui" and Design-QA/Sprint-42 for new screens, run /drift-review on each, and draft the drift report as a PR comment or a #design-system post for me to approve.

Working folder: Design-QA / Sprint-42

Scheduled task (active): UI drift check

At 10am and 4pm, checks open UI PRs and the QA folder, runs /drift-review, and drafts the drift report as a PR comment or a #design-system post for your approval.

Every weekday at 10 am & 4 pm · checks open UI PRs and Design-QA/Sprint-42Open in Claude

To use a folder on your computer during a scheduled task, keep your computer on and awake with the Claude desktop app open so Claude can access it.
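
The scheduled task makes two decisions: when to run and what to review. This sketch spells out both as plain logic so you can check the prompt says what you mean; it isn't how Claude's scheduler is implemented. The PR fields, the sample labels, the second PR number, the new screenshot name, and both helpers are hypothetical.

```python
from datetime import datetime

RUN_HOURS = {10, 16}  # 10am and 4pm, assumed to be local time


def is_run_slot(now: datetime) -> bool:
    """Hypothetical helper: True at 10:00 or 16:00, Monday (0) to Friday (4)."""
    return now.weekday() < 5 and now.hour in RUN_HOURS and now.minute == 0


def review_queue(prs: list[dict], screens: list[str], seen: set[str]) -> list[str]:
    """Hypothetical helper: open PRs labeled "ui" plus unreviewed screens."""
    ui_prs = [f"PR {p['number']}" for p in prs if p["open"] and "ui" in p["labels"]]
    new_screens = [name for name in screens if name not in seen]
    return ui_prs + new_screens


# Assumption: PR fields, labels, and the new screenshot are made up.
prs = [
    {"number": 4821, "open": True, "labels": ["ui"]},
    {"number": 9999, "open": True, "labels": ["backend"]},
]
screens = ["prod-settings-billing.png", "prod-new-screen.png"]
queue = review_queue(prs, screens, seen={"prod-settings-billing.png"})

print(is_run_slot(datetime(2026, 4, 27, 10, 0)))  # True (a Monday)
print(queue)  # ['PR 4821', 'prod-new-screen.png']
```

In standard cron notation the same timing is 0 10,16 * * 1-5. Filtering on the label means a UI change that nobody labeled "ui" is skipped.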

Share with your teammates

Your /drift-review skill now carries your tokens, your component map, your severity scale, and your exception list. Share it so every squad gets the same review on every PR, and the design-system team stops being the bottleneck for "Is this on-system?"

What changes for design QA