Design spec from scattered threads

One review-ready spec from threads, notes, and screenshots.

10 min · Design · Claude Cowork

Set up

Try a plugin

The Design plugin ships with /design-handoff and other research and structuring skills. They are a starting point, already shaped to the section order most design reviews expect. If your admin manages plugins and the Design plugin isn't available yet, skip this step. The prompt below works without it.

Design: Accelerate design workflows (critique, design system management, UX writing, accessibility audits, research synthesis, and dev handoff). From exploration to pixel-perfect specs.
/design-handoff: Generate developer handoff specs from a design.
/research-synthesis: Synthesize user research into themes, insights, and recommendations.

Connect your tools

Claude can do more when it works directly with your systems. You control permissions and access.

Add a connector for each tool you want Claude to use.

Slack: Read the project channel and DM threads where the real decisions were made.
Notion: Pull the meeting notes and PRD draft, and write the finished spec back to the project page.
Figma (optional): Reference the exploration frames and pull the screenshot annotations into the spec.

Set your working folder

Drag the files you'll use (exported Slack threads, meeting notes, the screenshots people kept pasting) into one folder on your machine, then point Claude at it. Claude reads from it and writes the assembled spec back to it. If you write specs regularly, create a project from that folder so your spec template, instructions, and memory stay attached.

Design / Checkout-Redesign
slack-export-checkout.txt · Apr 25, 2026 · 62 KB
kickoff-notes.docx · Apr 18, 2026 · 24 KB
current-flow-screens.png · Apr 18, 2026 · 1.1 MB

In Cowork’s chat bar: Design / Checkout-Redesign
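
If you collect the same kinds of files for every project, a small script can stand in for the dragging. This is a minimal sketch, assuming your exports use the three extensions listed above; the function name gather_context is hypothetical and not part of Claude or the plugin.

```python
import shutil
from pathlib import Path

# Assumption: exported threads, notes, and screenshots use these extensions.
CONTEXT_SUFFIXES = {".txt", ".docx", ".png"}


def gather_context(sources, folder):
    """Hypothetical helper: copy context files into one working folder."""
    folder = Path(folder)
    folder.mkdir(parents=True, exist_ok=True)
    copied = []
    for source in map(Path, sources):
        if source.suffix.lower() not in CONTEXT_SUFFIXES:
            continue  # skip file types outside the assumed set
        target = folder / source.name
        if target.exists():
            continue  # never overwrite a file already in the folder
        shutil.copy2(source, target)  # copy2 tries to keep the modified date
        copied.append(target.name)
    return sorted(copied)
```

Keeping the modified dates can help later, when you need to tell which of two sources is newer.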

The prompt

Copy this into Claude

Assemble everything in this folder into a single design spec. Structure it as problem, goals, constraints, proposed solution, open questions, and out of scope. Quote the source for any decision already made and flag anything contradictory.

Working folder: Design / Checkout-Redesign
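
Because the prompt names six sections in a fixed order, you can check a draft against that order mechanically. This is a rough sketch, assuming the spec is saved as Markdown with one heading per section; check_sections and the sample draft are hypothetical.

```python
# The six sections named in the prompt, in order.
EXPECTED = [
    "problem",
    "goals",
    "constraints",
    "proposed solution",
    "open questions",
    "out of scope",
]


def check_sections(spec_text):
    """Hypothetical helper: return (missing sections, whether the order holds)."""
    # Assumption: headings are Markdown lines that start with '#'.
    headings = [
        line.lstrip("#").strip().lower()
        for line in spec_text.splitlines()
        if line.startswith("#")
    ]
    found = [h for h in headings if h in EXPECTED]
    missing = [s for s in EXPECTED if s not in found]
    in_order = found == sorted(found, key=EXPECTED.index)
    return missing, in_order


# Made-up draft: one section is missing and two are swapped.
draft = "# Problem\n# Goals\n# Proposed solution\n# Constraints\n# Out of scope\n"
print(check_sections(draft))  # (['open questions'], False)
```

The check covers structure only. Whether the quotes and flags are right still needs a human read.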

Why this works

Prompt: Name the section order. The output matches the review template, so nothing needs reshuffling.

Prompt: Ask it to cite its sources. Nobody re-litigates what was already settled in Slack.

Prompt: Ask it to flag contradictions explicitly. Conflicts surface before the review, not during it.

Source: Put all the context in one place. Threads, notes, and screenshots all carry equal weight.
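
One way to picture how cited sources and contradiction flags fit together is a decision log in which each entry keeps its source, and a topic is flagged when its entries disagree. This is a simplified sketch of the idea, not how Claude works internally; the field names, find_contradictions, and the sample decisions are all hypothetical.

```python
from collections import defaultdict


def find_contradictions(decisions):
    """Hypothetical helper: return topics recorded with conflicting values."""
    by_topic = defaultdict(list)
    for decision in decisions:
        by_topic[decision["topic"]].append(decision)
    # A topic is flagged when it has more than one distinct value.
    return {
        topic: entries
        for topic, entries in by_topic.items()
        if len({entry["value"] for entry in entries}) > 1
    }


# Assumption: made-up decisions, each tagged with the file it came from.
log = [
    {"topic": "guest checkout", "value": "in scope", "source": "kickoff-notes.docx"},
    {"topic": "guest checkout", "value": "out of scope", "source": "slack-export-checkout.txt"},
    {"topic": "step count", "value": "three", "source": "kickoff-notes.docx"},
]

for topic, entries in find_contradictions(log).items():
    print(topic, [(e["value"], e["source"]) for e in entries])
```

The sketch reports both sides with their sources instead of picking a winner, which matches giving every source equal weight.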

Get a better draft

Practice: Add an example to match. Drop an example you like into the folder and Claude matches your structure and voice.

Practice: Ask it to flag uncertainty. Add "flag anything you're not confident about" so you know where to look first when you review the draft.

Make Claude work for you

A plugin skill is a starting point. Customize it with your own practices and expertise, or save what you've done as a skill of your own. A few minutes of conversation and it runs with your standards from then on.

Make what we've done in this task so far into a skill, or edit the /design-handoff skill with my feedback.

Make it repeatable

Share it as an artifact

A spec is out of date the moment someone replies in the channel. Ask Claude to publish it as an artifact so the cross-functional team has one link. To refresh it, re-run the skill or put it on a schedule.

Publish that spec as an artifact for the squad. Keep a "decisions changed since last version" section at the top.

Working folder: Design / Checkout-Redesign
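
A "decisions changed since last version" section amounts to a comparison between two versions of the decision list. This is a minimal sketch, assuming each version can be reduced to topic and decision pairs; changed_decisions and the sample values are hypothetical.

```python
def changed_decisions(previous, current):
    """Hypothetical helper: list added, removed, and changed decisions."""
    lines = []
    for topic in sorted(previous.keys() | current.keys()):
        old, new = previous.get(topic), current.get(topic)
        if old == new:
            continue  # unchanged decisions stay out of the summary
        if old is None:
            lines.append(f"Added: {topic} = {new}")
        elif new is None:
            lines.append(f"Removed: {topic} (was {old})")
        else:
            lines.append(f"Changed: {topic} from {old} to {new}")
    return lines


# Assumption: made-up decisions from two versions of the spec.
v1 = {"guest checkout": "in scope", "step count": "three"}
v2 = {"guest checkout": "out of scope", "step count": "three", "promo field": "collapsed"}

print("\n".join(changed_decisions(v1, v2)))
# Changed: guest checkout from in scope to out of scope
# Added: promo field = collapsed
```

Listing only the differences keeps the top section short enough for returning readers to scan.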

Run it the morning before every review

When a review is on the calendar, the spec should already reflect last night's thread. Ask Claude to set up a scheduled task (or open Scheduled in the sidebar) and have the customized skill run each morning, re-reading the channel and folder.

Set up a scheduled task for weekdays at 8am: re-read #checkout-redesign and Design/Checkout-Redesign and re-run /design-handoff, updating the spec file and listing any decisions that changed overnight.

Scheduled task (active): Spec freshness pass

Each weekday at 8am, re-reads the project channel and folder, re-runs /design-handoff, and updates the spec with a list of decisions that changed overnight.

Every weekday at 8am · re-reads #checkout-redesign and the project folder
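
To see when a message will show up in the spec, it helps to work out the next run of a weekday 8am schedule. This is a small sketch, assuming local time and Monday-to-Friday weekdays; next_run is hypothetical and does not describe how Claude's scheduler is implemented.

```python
from datetime import datetime, timedelta


def next_run(now):
    """Hypothetical helper: next weekday 8am strictly after `now`."""
    candidate = now.replace(hour=8, minute=0, second=0, microsecond=0)
    if candidate <= now:
        candidate += timedelta(days=1)  # today's run time has passed
    # Assumption: weekdays are Monday (0) through Friday (4).
    while candidate.weekday() >= 5:
        candidate += timedelta(days=1)
    return candidate


# A reply posted on Friday, Apr 24, 2026 at 9am waits until Monday.
print(next_run(datetime(2026, 4, 24, 9, 0)))  # 2026-04-27 08:00:00
```

Anything posted after the 8am run misses that day's refresh, so re-run the skill by hand if a decision changes just before the review.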

Share with your teammates

Your customized /design-handoff now carries your section order, your decision-log format, and your contradiction flags. Share it so every designer on the team writes specs the same way, and reviewers know exactly where to look no matter who owns the project.

What changes for design review