1. Describe the task
Pair your program expertise with Claude's ability to map program logic and build structured frameworks, and you can quickly produce comprehensive program documentation that typically requires significant coordination and synthesis.
I'm designing a tech workforce preparation program for young adults ages 18-26 from underserved Detroit communities. We'll serve 120 participants annually, helping them prepare for entry-level IT careers.
Program Structure:
- 6-hour virtual course covering IT career pathways, resume building, interview skills, and professional networking
- 4 one-on-one career coaching sessions to support job search and applications
Target Outcomes: 80% course completion, 60% job placement within 90 days, $40K average starting salary.
Create a comprehensive program design toolkit in Excel with: program description with mission and goals, logic model (inputs → activities → outputs → outcomes), SWOT analysis with recommendations, evaluation framework with indicators and data collection methods, resource planning (staffing, budget), and executive dashboard.
Make this consulting-grade with premium formatting, sophisticated design, and advanced Excel features. Use a professional color scheme—avoid default Excel colors.
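Before sending a prompt like this, it can help to convert the percentage targets into headcounts so you can sanity-check the workbook later. This is a minimal sketch using the figures from the prompt. The function and variable names are hypothetical, and because the prompt does not say whether the 60% placement target applies to everyone enrolled or only to completers, the sketch computes both readings.

```python
# Figures taken from the sample prompt.
ENROLLED = 120
COMPLETION_TARGET_PCT = 80
PLACEMENT_TARGET_PCT = 60
COACHING_SESSIONS_EACH = 4


def headcount_needed(base: int, target_pct: int) -> int:
    """Hypothetical helper: smallest whole headcount that meets the target."""
    # Integer ceiling division avoids floating-point rounding surprises.
    return (base * target_pct + 99) // 100


completers = headcount_needed(ENROLLED, COMPLETION_TARGET_PCT)

# Assumption: the placement denominator is ambiguous, so show both readings.
placed_of_enrolled = headcount_needed(ENROLLED, PLACEMENT_TARGET_PCT)
placed_of_completers = headcount_needed(completers, PLACEMENT_TARGET_PCT)

# Assumption: every enrolled participant uses all four coaching sessions.
coaching_sessions = ENROLLED * COACHING_SESSIONS_EACH

print(completers)            # 96
print(placed_of_enrolled)    # 72
print(placed_of_completers)  # 58
print(coaching_sessions)     # 480
```

The two readings differ by 14 placements, so it is worth stating the denominator explicitly in your own prompt.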
2. Give Claude context
Selecting a higher effort level in the model menu helps Claude develop more sophisticated program frameworks: it plans the structure, considers implementation challenges, and tests the logical connections before building the toolkit.
Required context
Give Claude your Theory of Change model, or share documentation that describes your inputs, outputs, immediate outcomes, and goals. Consider phrasing it as: "If we do X → then Y happens → leading to Z impact".
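If your program has several causal chains, one way to keep them in the same X → Y → Z form is to store each part separately and generate the sentences. This is a rough sketch: the `CausalLink` class is hypothetical, and the example wording is an illustrative reading of the sample program rather than its official theory of change.

```python
from dataclasses import dataclass


@dataclass(frozen=True)
class CausalLink:
    """Hypothetical structure for one theory-of-change statement."""
    action: str  # X: what the program does
    result: str  # Y: the immediate outcome
    impact: str  # Z: the long-term goal

    def as_prompt_line(self) -> str:
        return f"If we {self.action} → then {self.result} → leading to {self.impact}"


# Assumption: illustrative wording based loosely on the sample program.
links = [
    CausalLink(
        "deliver a 6-hour virtual career course",
        "participants build resumes and interview skills",
        "stronger job applications",
    ),
    CausalLink(
        "provide 4 one-on-one coaching sessions",
        "participants land entry-level IT jobs",
        "economic mobility",
    ),
]

# One line per causal chain, ready to paste into the prompt.
context = "\n".join(link.as_prompt_line() for link in links)
print(context)
```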
3. What Claude creates
Claude generates a multi-sheet Excel workbook that serves as your complete program planning resource. Each sheet works as a standalone tool and connects to the others to form an integrated framework.
I've created a comprehensive program planning Excel workbook. Here's what's included across six interconnected sheets:
Sheet 1: Executive Dashboard A visual summary of your tech training program with key metrics, timeline, and participant outcomes. Clean, professional layout shows annual capacity (120 participants), program phases, and target outcomes including 80% course completion, 60% job placement within 90 days, and $40K average starting salary.
Sheet 2: Program Design Template Complete program narrative covering mission (empowering Detroit youth through tech careers), target population (ages 18-26 from underserved communities), theoretical framework (closing opportunity gap through training + certifications + internships), and detailed breakdown of all three phases plus wraparound services. Structured for easy adaptation into grant proposals.
Sheet 3: Logic Model Visual framework mapping your inputs (budget, staff, partnerships) → activities (technical training, professional development, internships, support services) → outputs (120 enrolled, 97 completers, 87 certified, 73 placed in jobs) → short-term outcomes (industry certifications, IT employment, living wages, professional networks) → long-term impact (economic mobility, poverty reduction, Detroit talent retention). Color-coded by category with clear causal pathways.
Sheet 4: SWOT Analysis Matrix Strategic planning tool. Each quadrant includes specific strategic recommendations for leveraging strengths, addressing weaknesses, pursuing aspirations, and mitigating threats.
Sheet 5: Evaluation Framework Comprehensive measurement plan with 12 outcome indicators including: process measures, outcome measures, impact measures, and satisfaction measures. Each indicator shows target, data source, collection method, frequency, responsible party, and current status. Includes data validation dropdowns for tracking progress (On Track/Needs Attention/In Progress) with color-coded status visualization.
Sheet 6: Resource Planning Detailed breakdown including staffing and operating budget.
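A quick way to review a workbook like this is to check the logic model's outputs against the dashboard targets. The sketch below uses the counts from Sheet 3 and the status labels from Sheet 5. The `status` rule is an assumption (the workbook's own rules may differ), as is measuring every rate against total enrollment.

```python
from typing import Optional

# Output counts from the Sheet 3 logic model.
outputs = {"enrolled": 120, "completers": 97, "certified": 87, "placed": 73}

# Rate targets from the Sheet 1 dashboard (none is listed for certification).
targets = {"completers": 0.80, "placed": 0.60}


def status(actual: Optional[float], target: float) -> str:
    """Hypothetical rule for choosing one of the Sheet 5 dropdown labels."""
    if actual is None:  # no data collected yet
        return "In Progress"
    return "On Track" if actual >= target else "Needs Attention"


# Assumption: every rate uses total enrollment as its denominator.
rates = {
    name: count / outputs["enrolled"]
    for name, count in outputs.items()
    if name != "enrolled"
}

for name, target in targets.items():
    print(f"{name}: {rates[name]:.1%} vs {target:.0%}, {status(rates[name], target)}")
# completers: 80.8% vs 80%, On Track
# placed: 60.8% vs 60%, On Track
```

Under that denominator, both outputs clear their targets by less than one percentage point.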
4. Follow-up prompts
Continue the conversation with Claude to refine, expand, or explore further.
Create implementation timeline
Use this prompt to build an implementation timeline that gets the program off the ground.
Add a new sheet with a detailed implementation timeline. Break down the first year into phases: planning/partnership development, staff hiring and training, participant recruitment, program launch, and ongoing operations. Include key milestones, dependencies, and decision points. Use Gantt-style visual formatting.
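To see how dependencies drive a Gantt-style timeline, here is a minimal sketch that schedules the five phases named in the prompt, starting each one as soon as its prerequisites finish. The durations and dependencies are placeholder assumptions, not figures from the program.

```python
from graphlib import TopologicalSorter  # Python 3.9+

# Assumption: placeholder durations (weeks) and prerequisites for each phase.
PHASES = {
    "Planning/partnerships": (8, []),
    "Hiring and training": (6, ["Planning/partnerships"]),
    "Recruitment": (8, ["Planning/partnerships"]),
    "Launch": (4, ["Hiring and training", "Recruitment"]),
    "Ongoing operations": (32, ["Launch"]),
}


def schedule(phases):
    """Hypothetical helper: return {phase: (start_week, end_week)}."""
    graph = {name: deps for name, (_, deps) in phases.items()}
    plan = {}
    # static_order() yields each phase only after all of its prerequisites.
    for name in TopologicalSorter(graph).static_order():
        weeks, deps = phases[name]
        start = max((plan[dep][1] for dep in deps), default=0)
        plan[name] = (start, start + weeks)
    return plan


plan = schedule(PHASES)

# Text Gantt chart: one character per week.
for name in PHASES:
    start, end = plan[name]
    print(f"{name:<22}|{' ' * start}{'#' * (end - start)}")
```

With these placeholder numbers, recruitment (ending week 16) rather than hiring (ending week 14) determines the launch date. That kind of constraint is what the timeline sheet should make visible.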
Create external-facing program materials
Reuse the toolkit for other purposes, including external-facing program resources.
Using the program design toolkit, create external-facing materials to recruit participants and engage stakeholders. I need:
- A one-page program overview for potential participants explaining what the program offers, eligibility, benefits, and how to apply. Make it visually appealing and accessible for young adults.
- An FAQ document addressing common questions from participants, employers, and funders about program structure, expectations, costs, and outcomes.
Build data tracking system
Put measurement in place so you can track progress toward your target outcomes.
Design a participant tracking sheet that connects to the evaluation framework. Include fields for intake data, training progress, certification completion, job placement details, and retention milestones. Add dropdown menus for status tracking and automatic calculations showing progress toward outcome targets.
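The automatic calculations in a tracking sheet depend on definitions you should settle first. This sketch shows one possible set, under three assumptions: the 90-day window starts at course completion, rates are measured against everyone enrolled, and the salary average covers only in-window placements. The field names and the four sample records are hypothetical.

```python
from dataclasses import dataclass
from datetime import date
from statistics import mean
from typing import Optional

WINDOW_DAYS = 90  # placement window from the program's target outcomes


@dataclass
class Participant:
    """Hypothetical subset of the tracking sheet's columns."""
    participant_id: str
    completed_on: Optional[date] = None
    placed_on: Optional[date] = None
    salary: Optional[int] = None

    def placed_in_window(self) -> bool:
        # Assumption: the clock starts on the course completion date.
        if self.completed_on is None or self.placed_on is None:
            return False
        return (self.placed_on - self.completed_on).days <= WINDOW_DAYS


def progress(roster):
    """Summarize a non-empty roster against the three target outcomes."""
    placed = [p for p in roster if p.placed_in_window()]
    salaries = [p.salary for p in placed if p.salary is not None]
    # Assumption: both rates use everyone enrolled as the denominator.
    return {
        "completion_rate": sum(p.completed_on is not None for p in roster) / len(roster),
        "placement_rate": len(placed) / len(roster),
        "avg_salary": mean(salaries) if salaries else None,
    }


# Made-up sample records for illustration only.
roster = [
    Participant("P1", date(2025, 3, 1), date(2025, 4, 15), 42000),  # placed on day 45
    Participant("P2", date(2025, 3, 1), date(2025, 7, 1), 39000),   # placed on day 122
    Participant("P3", date(2025, 3, 1)),                            # still searching
    Participant("P4"),                                              # has not completed
]
summary = progress(roster)
print(summary)
# {'completion_rate': 0.75, 'placement_rate': 0.25, 'avg_salary': 42000}
```

If your definitions differ, spell them out in the prompt so the sheet's formulas match what you report to funders.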
5. Tricks, tips, and troubleshooting
Open the actual Excel file to see the full sophistication
The preview in chat shows basic structure, but the file contains advanced formulas, conditional formatting with color scales, data validation dropdowns, frozen header rows, and professional typography that don't appear in previews. The real workbook is significantly more polished.
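If you want to confirm these features are present without clicking through every sheet, you can scan the file directly, since an .xlsx workbook is a ZIP archive of XML files. This is a rough sketch: the `count_features` helper is hypothetical, the text patterns are a heuristic that can miss features stored in extension elements, and the tiny in-memory workbook stands in for a real download.

```python
import io
import re
import zipfile

# Heuristic patterns for standard worksheet XML elements.
MARKERS = {
    "formulas": r"<f[ >]",
    "color scales": r"<colorScale[ >]",
    "dropdowns": r'<dataValidation [^>]*type="list"',
    "frozen panes": r'<pane [^>]*state="frozen',
}


def count_features(workbook):
    """Hypothetical helper: accepts a path or file object, returns match counts."""
    counts = dict.fromkeys(MARKERS, 0)
    with zipfile.ZipFile(workbook) as archive:
        for name in archive.namelist():
            if name.startswith("xl/worksheets/") and name.endswith(".xml"):
                xml = archive.read(name).decode("utf-8")
                for label, pattern in MARKERS.items():
                    counts[label] += len(re.findall(pattern, xml))
    return counts


# Stand-in archive holding one simplified worksheet (not a full workbook).
demo = io.BytesIO()
with zipfile.ZipFile(demo, "w") as archive:
    archive.writestr(
        "xl/worksheets/sheet1.xml",
        '<worksheet><sheetViews><sheetView><pane ySplit="1" state="frozen"/>'
        "</sheetView></sheetViews><sheetData><row><c><f>B2/B1</f></c></row>"
        '</sheetData><dataValidations count="1">'
        '<dataValidation type="list" sqref="C2:C9"/></dataValidations></worksheet>',
    )

found = count_features(demo)
print(found)
# {'formulas': 1, 'color scales': 0, 'dropdowns': 1, 'frozen panes': 1}
```

To check your own workbook, pass its file path instead of `demo`. A zero count is a cue to open that file and look, or to ask Claude to add the feature.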
For tech workforce programs, specific details matter
Rather than a generic "training program," describe your actual model, for example: 20-week virtual instruction + paid corporate internships + industry certifications. Include employer partnership commitments, the wraparound services you provide, and realistic outcome targets. Specific inputs produce frameworks grounded in how the program will actually run rather than in abstract concepts.
Iterate to perfect the design
After reviewing the file, refine specific elements: "Make the logic model more visual with icons," "Tighten the resource budget categories," "Add a theory of change narrative to Sheet 2," or "Create dropdown filters on the evaluation framework." Each round of feedback sharpens the result. Don't accept the first draft as final; push for portfolio-quality output.
Use integrated approaches for consistency
Program planning documents are often written separately, which makes them hard to keep consistent. Building them in one workbook helps your logic model align with your evaluation plan, your resources match your activities, and your SWOT analysis drive strategic decisions. When you update one element, the related sections sit in the same framework, so they are easier to keep coherent.
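One concrete test of that alignment is whether every logic model outcome has an indicator, and every indicator points back to a real outcome. This is a minimal sketch of such a check. The outcomes come from Sheet 3, while the indicator names, their mapping, and the `alignment_gaps` helper are hypothetical.

```python
# Short-term outcomes listed in the Sheet 3 logic model.
outcomes = {
    "industry certifications",
    "IT employment",
    "living wages",
    "professional networks",
}

# Assumption: hypothetical indicators mapped to the outcome each one measures.
indicators = {
    "Certification pass rate": "industry certifications",
    "Job placement within 90 days": "IT employment",
    "Average starting salary": "living wages",
    "Promotion rate": "career advancement",
}


def alignment_gaps(outcomes, indicators):
    """Return (outcomes with no indicator, indicators with no matching outcome)."""
    unmeasured = sorted(outcomes - set(indicators.values()))
    orphaned = sorted(name for name, goal in indicators.items() if goal not in outcomes)
    return unmeasured, orphaned


unmeasured, orphaned = alignment_gaps(outcomes, indicators)
print(unmeasured)  # ['professional networks']
print(orphaned)    # ['Promotion rate']
```

You can ask Claude to run the same two-way comparison across the sheets after each round of edits.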
6. Ready to try for yourself?
Whether you're launching a workforce reentry program, building an apprenticeship pipeline, or designing skills training for career changers, a well-structured planning toolkit transforms abstract ideas into actionable frameworks that guide implementation and demonstrate impact to funders.