Draft a credit memo from spreads and statements with Claude for Excel

Claude pulls the borrower's filings and spreads through the S&P Global connector and reads the underwriting workbook from your deal folder. You take the ratios and exceptions into Claude for Excel to update the model, then bring the writeup into Claude for Word for the credit memo.

15 min · Finance · Claude Cowork

1. Describe the task

The deal goes to committee Thursday. You've got three years of statements in the deal folder, a half-built spread in Excel, a covenant package the relationship manager sent over Friday, and a borrower that doesn't quite look like the last one you underwrote.

Claude pulls the borrower's filings and peer spreads through the S&P Global connector and reads your underwriting workbook from the deal folder. It tells you where the ratios trip your policy thresholds and which assumptions in the model don't square with the statements. You take that brief into Claude for Excel to update the spread and run the covenants, then open the memo template in Claude for Word. The Excel-to-Word handoff carries the conversation, so Claude already knows which ratios moved when you draft the writeup.

Claude pulls the spreads and runs the ratios; you make the credit decision.

Acme Manufacturing — $25M revolver renewal, committee Thursday. Walk me through the credit before I touch the spread.

Steps:

  • Pull three years of financials and peer spreads from S&P Global
  • Read the underwriting workbook in the deal folder and flag where ratios trip policy
  • Tell me which assumptions in the model don't match what's in the statements
  • Give me a brief I can take into Excel — cell refs, what to change, why

Show me the exceptions before I touch anything.

2. Give Claude context

The ratio analysis and policy check come first, in a conversation with Claude. Claude pulls borrower data through the S&P Global connector and reads your spread. Cell edits happen in Claude for Excel with the workbook open, and that Excel conversation carries into Claude for Word so the memo draft picks up where you left off.

Required context

Drag in the underwriting workbook, the statements, and the covenant package, or give Claude access to the deal folder in the Claude desktop app. Enable the S&P Global connector, listed in Claude as S&P - Deterministic Retrieval. Install the Claude for Excel and Claude for Word add-ins: you update the spread in the first and draft the memo in the second.

  • Deal folder
  • Acme spread workbook
  • Credit memo template

In Cowork’s chat bar: Deal folder

3. What Claude creates

A brief you can act on: where the borrower stands against policy, which ratios moved since last review, and the exact cells to look at when you open the spread.

Acme Manufacturing — $25M revolver renewal, FY25 review

Where it stands vs. policy

  • DSCR: 1.42x — passes 1.25x minimum, down from 1.68x last review
  • Funded debt / EBITDA: 3.1x — passes 3.5x ceiling, up from 2.4x
  • Fixed charge coverage: 1.18x — fails 1.20x minimum
  • Current ratio: 1.35x — passes 1.20x minimum
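
If you want to re-check those four results yourself, the test is a floor or ceiling comparison per ratio. This is a minimal sketch using the figures in the brief, not how Claude runs the check; the RatioTest class is hypothetical, and it assumes a ratio exactly at its limit passes.

```python
from dataclasses import dataclass


@dataclass(frozen=True)
class RatioTest:
    """Hypothetical record pairing one ratio with its policy limit."""
    name: str
    actual: float
    limit: float
    is_floor: bool  # True for a minimum, False for a ceiling

    @property
    def passes(self) -> bool:
        # Assumption: landing exactly on the limit counts as a pass.
        if self.is_floor:
            return self.actual >= self.limit
        return self.actual <= self.limit

    @property
    def headroom(self) -> float:
        # Positive means room to spare, negative means a breach.
        if self.is_floor:
            return self.actual - self.limit
        return self.limit - self.actual


tests = [
    RatioTest("DSCR", 1.42, 1.25, is_floor=True),
    RatioTest("Funded debt / EBITDA", 3.1, 3.5, is_floor=False),
    RatioTest("Fixed charge coverage", 1.18, 1.20, is_floor=True),
    RatioTest("Current ratio", 1.35, 1.20, is_floor=True),
]

for t in tests:
    print(f"{t.name}: {'pass' if t.passes else 'FAIL'} ({t.headroom:+.2f}x)")
# DSCR: pass (+0.17x)
# Funded debt / EBITDA: pass (+0.40x)
# Fixed charge coverage: FAIL (-0.02x)
# Current ratio: pass (+0.15x)
```

Signing headroom the same way for floors and ceilings lets you scan one column for negatives.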

2 exceptions to flag for committee

FCCR!D14 — Fixed charge coverage at 1.18x Tripping the covenant by 0.02x. Driver is the new equipment lease ($840K annual) that started in March; rent is now in fixed charges but the lease wasn't in the FY24 base. If you add back one quarter of pre-lease run-rate, FCCR comes to 1.23x. Your call on whether that warrants a waiver request or a covenant reset.

Assumptions!B22 — FY26E revenue growth at 8% Borrower's own forward guidance in the Q4 commentary is "mid-single digits, 4-6%." Your 8% is above their own range. RM notes from the site visit mention a contract with their largest customer is up for rebid in Q2 — not in the model.
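
To get a feel for how large a 0.02x FCCR miss is in dollars, you can back into the fixed charges implied by the two ratios. This sketch assumes the add-back removes one quarter of the lease ($210K) from the denominator and leaves the numerator unchanged, which may not match your covenant definition. The function name is hypothetical.

```python
def implied_fixed_charges(reported: float, adjusted: float, add_back: float) -> float:
    """Hypothetical helper: solve reported * D = adjusted * (D - add_back) for D."""
    return adjusted * add_back / (adjusted - reported)


quarterly_lease = 840 / 4  # $K, from the $840K annual lease

# Assumption: the add-back only reduces the denominator.
charges = implied_fixed_charges(1.18, 1.23, quarterly_lease)
cash_flow = 1.18 * charges
shortfall = 1.20 * charges - cash_flow  # extra cash flow needed to reach 1.20x

print(f"Implied fixed charges: ${charges:,.0f}K")    # $5,166K
print(f"Implied cash flow: ${cash_flow:,.0f}K")      # $6,096K
print(f"Shortfall to covenant: ${shortfall:,.0f}K")  # $103K
```

Treat the result as an order of magnitude. Both ratios are rounded to two decimals, so the implied charges could fall anywhere from roughly $4.3M to $6.4M; the inputs behind FCCR!D14 are the real answer.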

In your Excel workbook

With the Claude for Excel add-in installed, paste this into the sidebar with the spread open:

FY25 spread done. FCCR at 1.18x fails 1.20x — driver is the equipment lease. Walk me through FCCR!D14, then build me a covenant cushion view at +/- 5% revenue and +/- 100bp on the lease assumption.

Also flag Assumptions!B22 — my 8% growth is above the 4-6% the borrower guided to. Show me what base/downside looks like at their range.
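
The cushion view that prompt asks for is a two-way sensitivity grid. Here is a rough sketch of the arithmetic. Only the $840K lease and the 1.20x minimum come from the brief; the other inputs are hypothetical, chosen so the base case lands on 1.18x. It also assumes "100bp on the lease" means the lease's implicit rate applied to a financed balance.

```python
FCCR_MIN = 1.20
LEASE = 840  # $K annual, from the brief

# Hypothetical inputs ($K), picked so the base case equals 1.18x.
REVENUE = 60_000
FLOW_THROUGH = 0.30      # share of a revenue change that reaches cash flow
BASE_CASH_FLOW = 5_900
OTHER_CHARGES = 4_160
LEASE_BALANCE = 4_000    # assumption: balance the rate shock applies to


def fccr(revenue_shock: float, lease_bp: int) -> float:
    """Coverage after shocking revenue (fraction) and the lease rate (bp)."""
    cash_flow = BASE_CASH_FLOW + REVENUE * revenue_shock * FLOW_THROUGH
    charges = OTHER_CHARGES + LEASE + LEASE_BALANCE * lease_bp / 10_000
    return cash_flow / charges


# Cushion is coverage minus the minimum; negative cells are breaches.
cushion = {
    (rev, bp): fccr(rev, bp) - FCCR_MIN
    for rev in (-0.05, 0.0, 0.05)
    for bp in (-100, 0, 100)
}

for (rev, bp), gap in cushion.items():
    print(f"revenue {rev:+.0%}, lease {bp:+d}bp: {gap:+.2f}x")
```

With these made-up inputs, only the +5% revenue cases clear 1.20x, and revenue moves the ratio far more than the lease rate does. Your spread may rank the two drivers differently.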

Once you've signed off on the spread, open the memo template in Claude for Word. The conversation carries over from Excel, so Claude already knows which ratios flipped and which exceptions need committee narrative.

4. Follow-up prompts

Continue the conversation with Claude to refine, expand, or explore further.

Compare to last review

Back in your first conversation, ask what's moved since the last review.

what changed vs. the FY24 review — leverage, coverage, working capital
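
One way to read the answer is to ask how much headroom each move used up, not only how far the ratio moved. This sketch covers the two ratios the brief gives prior values for, and assumes the policy limits were the same at the last review. The helper name is hypothetical.

```python
def headroom_used(prior: float, current: float, limit: float) -> float:
    """Hypothetical helper: share of last review's headroom consumed since then.

    Works for floors and ceilings alike, because the sign of the distance
    to the limit cancels in the division.
    """
    return (prior - current) / (prior - limit)


# Assumption: the 1.25x and 3.5x limits also applied at the last review.
dscr_used = headroom_used(prior=1.68, current=1.42, limit=1.25)
leverage_used = headroom_used(prior=2.4, current=3.1, limit=3.5)

print(f"DSCR headroom used: {dscr_used:.0%}")          # 60%
print(f"Leverage headroom used: {leverage_used:.0%}")  # 64%
```

Both ratios still pass, but each has given up more than half its cushion since the last review.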

Pressure-test an assumption against the call

See if anything in the borrower's own commentary should move a cell.

is my 8% FY26 growth too rich? what did the borrower actually say about the pipeline in their Q4 narrative
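
You can size the gap before asking. This sketch indexes FY25 revenue to 100 (an assumption that avoids needing the actual figure) and compares the 8% in Assumptions!B22 with the borrower's 4-6% range; the 5% midpoint is derived, not something the borrower stated.

```python
BASE = 100.0         # assumption: FY25 revenue indexed to 100
MODEL_GROWTH = 0.08  # Assumptions!B22
guidance = {"low": 0.04, "midpoint": 0.05, "high": 0.06}  # midpoint is derived

model_revenue = BASE * (1 + MODEL_GROWTH)

# How far modeled FY26E revenue sits above each guided case.
excess = {
    case: model_revenue / (BASE * (1 + growth)) - 1
    for case, growth in guidance.items()
}

for case, pct in excess.items():
    print(f"{case}: model is {pct:.1%} higher")
# low: model is 3.8% higher
# midpoint: model is 2.9% higher
# high: model is 1.9% higher
```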

Build the downside case

Run this in Claude for Excel once you've signed off on the base case.

build me a downside scenario in a new tab — revenue down 10%, gross margin down 200bp, hold opex flat. show me where covenants break
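
The mechanics of that scenario fit in a few lines, which is useful for sanity-checking the new tab. In this sketch every dollar input except the $840K lease is hypothetical, chosen so the base case reproduces the brief's 1.42x, 3.1x, and 1.18x. The ratio definitions are simplified assumptions, and it treats the policy thresholds as the covenant levels.

```python
# Hypothetical inputs ($K), tuned to match the base-case ratios in the brief.
REVENUE, GROSS_MARGIN, OPEX = 60_000, 0.30, 10_000
TAXES_AND_CAPEX = 2_100
FUNDED_DEBT, DEBT_SERVICE = 24_800, 4_160
LEASE = 840  # annual equipment lease, from the brief


def ratios(revenue_change: float = 0.0, margin_bp: int = 0) -> dict:
    """Simplified ratio definitions (assumption); opex is held flat."""
    revenue = REVENUE * (1 + revenue_change)
    ebitda = revenue * (GROSS_MARGIN + margin_bp / 10_000) - OPEX
    cash_flow = ebitda - TAXES_AND_CAPEX
    return {
        "DSCR": cash_flow / DEBT_SERVICE,
        "Leverage": FUNDED_DEBT / ebitda,
        "FCCR": cash_flow / (DEBT_SERVICE + LEASE),
    }


def breaches(r: dict) -> list:
    """Names of ratios outside the thresholds listed in the brief."""
    checks = {
        "DSCR": r["DSCR"] < 1.25,
        "Leverage": r["Leverage"] > 3.5,
        "FCCR": r["FCCR"] < 1.20,
    }
    return [name for name, broken in checks.items() if broken]


base = ratios()
downside = ratios(revenue_change=-0.10, margin_bp=-200)

print(breaches(base))      # ['FCCR']
print(breaches(downside))  # ['DSCR', 'Leverage', 'FCCR']
```

Holding opex flat is what makes the case bite: with these inputs, a 10% revenue drop and 200bp of margin take EBITDA from $8,000K to $5,120K, a 36% decline.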

5. Tricks, tips, and troubleshooting

Ask Claude for the Excel-ready brief

Before you move to Excel, ask Claude for a one-paragraph brief with the cell references and the policy exceptions. Claude for Excel starts its own conversation, so paste the brief there to give it what it needs.

Click the cell reference

When Claude flags FCCR!D14 in the Excel sidebar, click it and Excel jumps to that cell. Check the formula and the inputs before you agree to change anything.
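
Checking the inputs means listing every cell the formula reads. As a rough illustration, the sketch here pulls simple A1-style references out of a formula string. The formula, the Spread sheet name, and the helper are hypothetical, not the contents of the Acme workbook.

```python
import re

# Optional unquoted sheet name, then a column and row with optional $ anchors.
CELL_REF = re.compile(r"(?:([A-Za-z_]\w*)!)?\$?([A-Z]{1,3})\$?(\d+)")


def referenced_cells(formula: str, home_sheet: str) -> list:
    """Hypothetical helper: list single-cell references, qualified by sheet."""
    return [
        f"{sheet or home_sheet}!{col}{row}"
        for sheet, col, row in CELL_REF.findall(formula)
    ]


# Hypothetical formula standing in for whatever FCCR!D14 holds.
formula = "=(Spread!D30-Spread!D34)/(D10+$D$11)"
print(referenced_cells(formula, "FCCR"))
# ['Spread!D30', 'Spread!D34', 'FCCR!D10', 'FCCR!D11']
```

The pattern doesn't handle ranges, quoted sheet names, or named ranges. Inside Excel, Trace Precedents does the same job more reliably.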

Excel to Word carries the conversation

When you open the memo template in Claude for Word, Claude already knows which ratios moved and which exceptions you decided to surface. You don't need to re-explain the deal; just say "draft the credit summary and the exceptions section."

Save it as a skill

Renewal underwriting is the same loop every cycle. Once it works for one deal, ask Claude to save it as a skill so the next renewal in the portfolio follows the same steps.

6. Ready to try for yourself?

Try it on your next renewal. Give Claude the underwriting workbook and the statements, ask where the borrower stands against policy, and review the exceptions before anything changes.