Draft clinical trial protocols with Claude

See how clinical development teams can use Claude to draft protocols, flag risky endpoints, and trace findings back to their sources.

3 min · Claude

1. Describe the task

Most of a protocol comes from your company's documents and prior clinical data on the drug. Claude can draft from those files and use similar trials and FDA guidance as references.

In your prompt, name the drug, the condition and your planned primary endpoint.

Use the Clinical Trial Protocol skill to draft a Phase 2 protocol for [drug] in [condition] from the attached files. Follow our template and save the draft as a Word document.

Our planned primary endpoint is [endpoint]. Before you draft, check it against similar trials and FDA guidance. List any risks and alternatives, and cite your sources. Then wait for me to confirm the endpoint and sample size assumptions.

2. Give Claude context

Required context

Attach your internal documents on the drug, prior clinical data and all preclinical data, including toxicology. Leave out personal health information. Add your protocol template as a Markdown (.md) file.

Then add the sample Clinical Trial Protocol skill and the Clinical Trials connector, which searches ClinicalTrials.gov. The skill needs code execution and web search. Review the skill's README before you use it.

Optional context

Add the PubMed connector so Claude can search published studies.

3. What Claude creates

Claude can check your endpoint against similar trials and FDA guidance, then list risks and alternatives.
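
To spot-check the comparison against similar trials yourself, you could pull registered primary endpoints straight from ClinicalTrials.gov. This is a minimal sketch, not how the skill or the connector works. It assumes the public ClinicalTrials.gov v2 API and its field names (confirm them against the current API documentation), and the function names and sample records are hypothetical.

```python
import json
from collections import defaultdict
from urllib.parse import urlencode
from urllib.request import urlopen

# Assumption: the public ClinicalTrials.gov v2 endpoint and parameter names.
API_URL = "https://clinicaltrials.gov/api/v2/studies"


def search_url(condition, page_size=50):
    """Build a query for Phase 2 studies in one condition (hypothetical helper)."""
    params = {
        "query.cond": condition,
        "filter.advanced": "AREA[Phase]PHASE2",
        "pageSize": page_size,
    }
    return f"{API_URL}?{urlencode(params)}"


def fetch_studies(url):
    """Download the first page of results. Needs network access."""
    with urlopen(url) as response:
        return json.load(response).get("studies", [])


def trials_by_endpoint(studies):
    """Map each primary endpoint (lowercased) to the trial IDs that use it."""
    grouped = defaultdict(list)
    for study in studies:
        protocol = study.get("protocolSection", {})
        trial_id = protocol.get("identificationModule", {}).get("nctId")
        outcomes = protocol.get("outcomesModule", {}).get("primaryOutcomes", [])
        for outcome in outcomes:
            grouped[outcome["measure"].strip().lower()].append(trial_id)
    return dict(grouped)


def sample_study(trial_id, measure):
    """Placeholder record in the assumed response shape; not real trial data."""
    return {
        "protocolSection": {
            "identificationModule": {"nctId": trial_id},
            "outcomesModule": {"primaryOutcomes": [{"measure": measure}]},
        }
    }


studies = [
    sample_study("TRIAL-A", "Change in symptom score"),
    sample_study("TRIAL-B", "change in symptom score"),
    sample_study("TRIAL-C", "Responder rate"),
]
print(trials_by_endpoint(studies))
```

For live data, pass `fetch_studies(search_url("your condition"))` in place of the sample records. Sponsors word the same endpoint in different ways, so exact-text grouping is only a starting point for reading the records.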

After you confirm the endpoint and sample size assumptions, Claude can draft the protocol using your company's template.

Figure: The title page and synopsis of a Phase 2 protocol draft.

For illustration purposes only. The company, drug and data are fictional.
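
It helps to see which sample size assumptions you are confirming and how they combine. The sketch below uses the standard normal approximation for comparing two means, assuming a continuous endpoint, two equal arms and a two-sided test. The skill may use a different method. The function name and every input value (effect, standard deviation, dropout rate) are hypothetical.

```python
from math import ceil
from statistics import NormalDist


def n_per_arm(effect, sd, alpha=0.05, power=0.90, dropout=0.0):
    """Participants to enroll per arm (hypothetical helper).

    Assumes two equal arms, a common standard deviation and a two-sided test.
    """
    z = NormalDist().inv_cdf
    # n = 2 * (sd * (z_{1 - alpha/2} + z_{power}) / effect)^2
    evaluable = ceil(2 * (sd * (z(1 - alpha / 2) + z(power)) / effect) ** 2)
    # Enroll extra participants so enough remain after dropout.
    return ceil(evaluable / (1 - dropout))


# Hypothetical assumptions: 3.0-point effect, standard deviation of 8.0.
print(n_per_arm(effect=3.0, sd=8.0))                # 150
print(n_per_arm(effect=3.0, sd=8.0, dropout=0.15))  # 177
```

The effect and the standard deviation are both squared, so halving the assumed effect roughly quadruples the sample size.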

4. Follow-up prompts

Compare eligibility criteria

Claude can read each trial's full criteria on ClinicalTrials.gov.

Compare our eligibility criteria with those of the similar trials you found. Show where ours are stricter, and cite each trial's NCT number.
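
For numeric criteria, "stricter" can be read as a higher lower limit or a lower upper limit. The sketch below shows that comparison, assuming you have already copied the limits into (low, high) pairs in matching units. The function name, criteria, limits and trial IDs are hypothetical; real NCT numbers would replace the IDs.

```python
from math import inf


def stricter_criteria(ours, trials):
    """List (trial ID, criterion, limit) wherever our range is narrower.

    Hypothetical helper. A criterion that a trial does not list is treated
    as unrestricted in that trial (an assumption worth checking).
    """
    findings = []
    for trial_id, criteria in trials.items():
        for name, (our_low, our_high) in ours.items():
            low, high = criteria.get(name, (-inf, inf))
            if our_low > low:
                findings.append((trial_id, name, "lower limit"))
            if our_high < high:
                findings.append((trial_id, name, "upper limit"))
    return findings


# Placeholder values; inf marks a side with no limit.
ours = {"age_years": (18, 65), "baseline_score": (20, inf)}
trials = {
    "TRIAL-A": {"age_years": (18, 75), "baseline_score": (20, inf)},
    "TRIAL-B": {"age_years": (18, 65), "baseline_score": (15, inf)},
}

for finding in stricter_criteria(ours, trials):
    print(finding)
# ('TRIAL-A', 'age_years', 'upper limit')
# ('TRIAL-B', 'baseline_score', 'lower limit')
```

Free-text criteria, such as prior treatments or comorbidities, do not reduce to ranges and need a side-by-side read.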

Calculate power for a smaller effect

An effect size from a small Phase 1 cohort may be an overestimate. If the true effect is smaller, a trial sized on that estimate has less power than planned.

How does our power change if the effect is smaller than we assumed?

Figure: Claude shows power of 90%, 77% and 58% for effects of 3.0, 2.5 and 2.0 points, respectively.

For illustration purposes only.
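
Figures like these are easy to check by hand. This minimal sketch assumes a two-sided test at alpha = 0.05, a normal approximation and a trial sized for 90% power at an effect of 3.0 points. The significance level, the method and the function name are assumptions, and Claude may calculate power differently.

```python
from statistics import NormalDist


def power_at(effect, planned_effect, planned_power=0.90, alpha=0.05):
    """Power at a new effect size with the sample size held fixed.

    Hypothetical helper. Assumes a two-sided z-test at the given alpha and
    ignores the negligible chance of rejecting in the wrong direction.
    """
    normal = NormalDist()
    z_alpha = normal.inv_cdf(1 - alpha / 2)
    # The planned effect and power imply the standard error of the design.
    se = planned_effect / (z_alpha + normal.inv_cdf(planned_power))
    return normal.cdf(effect / se - z_alpha)


for effect in (3.0, 2.5, 2.0):
    print(f"{effect} points: {power_at(effect, planned_effect=3.0):.0%}")
# 3.0 points: 90%
# 2.5 points: 77%
# 2.0 points: 58%
```

The standard deviation and sample size are not needed as inputs, because together they set the standard error, which the planned effect and power already determine.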

5. Tricks, tips, and troubleshooting

Get the research without a draft

If you haven't chosen a design, ask Claude to use the skill in Research Only mode. Claude can summarize its research and suggest a study design. You can continue to a full protocol afterward.

Check the FDA guidance

Ask Claude to link and quote the FDA guidance it uses so you can check the original. Claude may miss relevant documents, so search the FDA's guidance documents yourself too.
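
When there are many quotes, a short script can flag the ones that do not appear in the original. This sketch assumes you have saved the guidance as plain text. The function names are hypothetical, and the sample text is a placeholder, not FDA wording.

```python
import re

# Map curly quotes to straight ones so typography does not cause mismatches.
QUOTES = str.maketrans({
    "\u2018": "'", "\u2019": "'", "\u201c": '"', "\u201d": '"',
})


def normalize(text):
    """Ignore differences in case, line breaks and quote style."""
    return re.sub(r"\s+", " ", text.translate(QUOTES)).strip().casefold()


def unmatched_quotes(quotes, source_text):
    """Return the quotes not found word for word in the source (hypothetical helper)."""
    source = normalize(source_text)
    return [quote for quote in quotes if normalize(quote) not in source]


# Placeholder text standing in for the saved guidance document.
source_text = "The sponsor\u2019s endpoint should be\ndefined in advance."
quotes = [
    "the sponsor's endpoint should be defined in advance",
    "the endpoint must be defined in advance",
]
print(unmatched_quotes(quotes, source_text))
# ['the endpoint must be defined in advance']
```

A match shows only that the words appear in the document, so read the surrounding passage for context. A miss may come from PDF extraction, such as a word hyphenated across two lines.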

Have your experts review the draft

The draft is not medical, legal or regulatory advice. Get clinical, regulatory and legal review, and have a biostatistician confirm the sample size.

6. Ready to try for yourself?

Attach your files and send the prompt with your own drug, condition and endpoint.