Draft investment memos

Generate investment memos from platform data, formatted to match your firm's structure and requirements.

15 min · Finance · Claude

1. Describe the task

Claude can connect directly to your financial tools, so you can query them in natural language and receive analysis with source citations. Instead of opening multiple browser tabs to gather data, copying metrics into spreadsheets, and formatting a Word document from scratch, you can request the complete workflow in one conversation.

Tell Claude which company you're evaluating, what metrics drive your investment decision, and what deliverable format you need.

I'm evaluating CloudBridge Technologies (ticker: CLDG) for a potential equity investment and need an initial memo for our IC meeting next week.

Pull the data I need: Using Daloopa, get CloudBridge's revenue, operating margins, and free cash flow for the last 12 quarters, plus their segment revenue breakdowns. Using Kensho, identify who CloudBridge lists as competitors in their SEC filings and pull revenue growth and margins for those competitors. Also get CloudBridge's key business relationships and major customers.

Analyze this: Calculate cloud platform segment growth versus overall company growth. Determine free cash flow conversion rate. Compare margins year-over-year. Benchmark CloudBridge against the competitors we identified. Flag customer concentration risks.

Create a professional investment memo in Word format: executive summary with recommendation, business overview with segment analysis, financial performance highlighting trends, competitive positioning, valuation assessment, and key risks. Use IC-ready formatting.
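
Some of the metrics in this prompt have more than one common definition, so it can help to state the one your firm uses. The minimal sketch below shows one reading: year-over-year means the same quarter one year earlier, and free cash flow conversion changes depending on the denominator. The function names and all numbers are hypothetical, and this is not necessarily how Claude computes these values.

```python
def yoy_growth(quarterly):
    """Compare each quarter with the same quarter one year (4 quarters) earlier."""
    return [quarterly[i] / quarterly[i - 4] - 1 for i in range(4, len(quarterly))]


def yoy_margin_change_bps(margins):
    """Year-over-year margin change in basis points (1 percentage point = 100 bps)."""
    return [round((margins[i] - margins[i - 4]) * 10_000) for i in range(4, len(margins))]


def fcf_conversion(fcf, base):
    """Free cash flow divided by a chosen base, such as revenue or net income."""
    return fcf / base


# Hypothetical inputs for illustration only, not CloudBridge data.
revenue = [100, 105, 110, 115, 120, 126, 132, 138]
margins = [0.30, 0.30, 0.31, 0.31, 0.32, 0.33, 0.33, 0.34]

print([f"{g:.0%}" for g in yoy_growth(revenue)])  # ['20%', '20%', '20%', '20%']
print(yoy_margin_change_bps(margins))  # [200, 300, 200, 300]

# The same free cash flow gives very different ratios depending on the base.
print(f"{fcf_conversion(30, 120):.0%} of revenue")  # 25% of revenue
print(f"{fcf_conversion(30, 40):.0%} of net income")  # 75% of net income
```

Under this definition, 12 quarters of data yield 8 year-over-year comparisons. Naming the denominator in your prompt (for example, "free cash flow divided by net income") removes the ambiguity.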

2. Give Claude context

Connect your data platforms so Claude can build memos from current data and you don't have to gather metrics from multiple sources by hand.

Required context

Use connectors to give Claude access to financial data providers. Browse through the connector library in your settings to find tools from trusted financial partners.

Set up connections to Daloopa for SEC filings and fundamental data, and to S&P Global for market intelligence and competitor analysis. The example prompt refers to Kensho, which is an S&P Global company.

This workflow uses capabilities available to Claude Enterprise customers. Financial data connectors may require existing subscriptions or licenses with the underlying providers.

Optional context

Make sure Web Search is turned on for additional context on the company you are evaluating. If you have the new Claude experience, there's no web search toggle. Claude searches the web when it helps.

Raise the effort level in the model menu, or turn on thinking if your model has that toggle, for better synthesis of data from multiple platforms and higher-quality documents.

3. What Claude creates

Claude pulls data from Daloopa and S&P Global, calculates growth rates and margins, compares performance across competitors, and generates a professional Word document ready for investment committee review.

Perfect! I've retrieved the financial data and created your investment memo:

Data Retrieved:

  • CloudBridge quarterly data: Revenue grew from $1.8B to $2.8B over 12 quarters, operating margins expanded from 37.5% to 41.2%, free cash flow increased from $610M to $915M
  • Segment breakdown: Cloud Platform Services (58% of revenue, 34% growth), Developer Tools (28%, 18% growth), Professional Services (14%, 12% growth)
  • Competitors from SEC filings: DataFlow Inc. and SkyLink Corp.
  • Competitive data: DataFlow growing 19% at 36% margins, SkyLink growing 15% at 28% margins
  • Business relationships: 8 major customers totaling 22% of cloud revenue, largest customer at 5%

Analysis:

  • Cloud Platform segment growing 34% versus 27% overall company growth—driving mix improvement
  • Free cash flow conversion at 33% margin demonstrates capital efficiency
  • Margins expanded 380 basis points YoY, outpacing peers by 5-13 percentage points
  • CloudBridge maintains strongest growth and margin profile among enterprise infrastructure competitors
  • Customer concentration moderate and declining—no single-customer dependency risk

Investment Memo:

The document includes executive summary with BUY recommendation and $165 target (28% upside), business overview analyzing segment performance, financial highlights showing margin expansion and cash generation, competitive benchmarking table, valuation using three methodologies, and risk assessment with mitigating factors. Formatted for IC presentation with professional typography and clear visual hierarchy.
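
Before a memo like this goes to committee, it's worth recomputing the headline figures from the retrieved data. The sketch below is one way to do that with the numbers in the sample response. It assumes the segment growth rates are year-over-year and that peer margins are operating margins, and the variable names are hypothetical.

```python
# Figures copied from the sample response (dollar amounts in $M).
revenue_latest, fcf_latest = 2_800, 915
margin_start, margin_latest = 0.375, 0.412
# Segment name -> (share of revenue, growth rate).
segments = {
    "Cloud Platform Services": (0.58, 0.34),
    "Developer Tools": (0.28, 0.18),
    "Professional Services": (0.14, 0.12),
}
# Assumption: these are operating margins, comparable to CloudBridge's.
peer_margins = {"DataFlow Inc.": 0.36, "SkyLink Corp.": 0.28}

fcf_margin = fcf_latest / revenue_latest
margin_change_bps = round((margin_latest - margin_start) * 10_000)
peer_gap_pp = {name: round((margin_latest - m) * 100, 1) for name, m in peer_margins.items()}

# If shares describe current revenue, back out each segment's prior-year size first.
prior_base = sum(share / (1 + growth) for share, growth in segments.values())
growth_current_shares = 1 / prior_base - 1
# If shares describe prior-year revenue, a weighted average of growth rates applies.
growth_prior_shares = sum(share * growth for share, growth in segments.values())

# A $165 target with 28% upside implies this current share price.
implied_price = 165 / 1.28
# Top customers are quoted as a share of cloud revenue; restate against total revenue.
top_customers_of_total = 0.22 * segments["Cloud Platform Services"][0]

print(f"FCF margin: {fcf_margin:.1%}")  # FCF margin: 32.7%
print(f"Margin change over 12 quarters: {margin_change_bps} bps")  # 370 bps
print(peer_gap_pp)  # {'DataFlow Inc.': 5.2, 'SkyLink Corp.': 13.2}
print(f"Implied growth: {growth_current_shares:.1%} or {growth_prior_shares:.1%}")  # 25.8% or 26.4%
print(f"Implied current price: ${implied_price:.2f}")  # $128.91
print(f"Top customers: {top_customers_of_total:.1%} of total revenue")  # 12.8%
```

Either reading of the segment shares implies overall growth of about 26%, slightly below the 27% in the analysis. Rounding may explain part of the gap, but it's the kind of difference to ask Claude about before you circulate the memo.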

4. Follow-up prompts

Continue the conversation with Claude to refine, expand, or explore further.

Show source citations for verification

Get specific platform references and data points for the memo. Claude can trace each number and claim back to its source so you can verify it.

Cite the exact source for each metric: platform name, date pulled, and the filing or transcript it came from. Show me where the Q3 revenue number came from, which analyst report supports the margin expansion claim, and the specific competitor data points.
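
If you track citations outside the chat, a simple record with the three fields this prompt asks for makes gaps easy to spot. The sketch below is a hypothetical structure, not a format Claude or any data provider returns, and its entries are placeholders.

```python
from dataclasses import dataclass, fields
from typing import Optional


@dataclass
class Citation:
    """Hypothetical record: one memo metric plus the source details requested."""
    metric: str
    platform: Optional[str] = None
    date_pulled: Optional[str] = None
    document: Optional[str] = None  # Filing, transcript, or analyst report.


def missing_fields(citation):
    """Return the names of fields that are empty or unset."""
    return [f.name for f in fields(citation) if not getattr(citation, f.name)]


# Placeholder entries; fill them in from Claude's response.
citations = [
    Citation("Q3 revenue", "Daloopa", "YYYY-MM-DD", "placeholder filing"),
    Citation("Margin expansion", "Daloopa"),
]

# Keep only the metrics that still need follow-up.
gaps = {c.metric: missing_fields(c) for c in citations if missing_fields(c)}
print(gaps)  # {'Margin expansion': ['date_pulled', 'document']}
```

Any metric left in the output is one to send back to Claude with a request for the missing source details.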

Expand on the valuation methodology

Add detailed calculations and assumptions to support your price target. Claude shows the underlying math and how your valuation changes under different scenarios.

Show me the DCF math step by step: revenue assumptions, margin projections, discount rate, terminal value. Then create a sensitivity table showing how the target price changes if growth rates or margins differ from the base case by 5 percentage points.
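
For a sense of the math this prompt asks for, here is a minimal DCF sketch with a perpetuity growth (Gordon growth) terminal value and a 5 percentage point sensitivity grid. The 27% growth rate and 33% free cash flow margin come from the sample response. The annualized revenue, five-year horizon, discount rate, terminal growth, net cash, and share count are assumptions, so the output is not meant to reproduce the $165 target.

```python
def dcf_price(revenue, growth, fcf_margin, discount_rate, terminal_growth,
              net_cash, shares, years=5):
    """Per-share value from constant growth and margin, with year-end discounting."""
    if discount_rate <= terminal_growth:
        raise ValueError("discount_rate must exceed terminal_growth")

    pv_fcf = 0.0
    fcf = 0.0
    for year in range(1, years + 1):
        revenue *= 1 + growth  # Project revenue one year forward.
        fcf = revenue * fcf_margin  # Convert revenue to free cash flow.
        pv_fcf += fcf / (1 + discount_rate) ** year

    # Terminal value at the end of the final year, discounted back to today.
    terminal_value = fcf * (1 + terminal_growth) / (discount_rate - terminal_growth)
    enterprise_value = pv_fcf + terminal_value / (1 + discount_rate) ** years
    return (enterprise_value + net_cash) / shares


BASE = {
    "revenue": 11_200,  # Assumption: $2.8B latest quarter x 4, in $M.
    "growth": 0.27,  # From the sample response.
    "fcf_margin": 0.33,  # From the sample response.
    "discount_rate": 0.10,  # Assumption.
    "terminal_growth": 0.03,  # Assumption.
    "net_cash": 0,  # Assumption, in $M.
    "shares": 1_000,  # Assumption, in millions.
}

# Shift growth and margin down 5 points, not at all, and up 5 points.
shifts = (-0.05, 0.0, 0.05)
table = {
    (dg, dm): dcf_price(**{**BASE,
                           "growth": BASE["growth"] + dg,
                           "fcf_margin": BASE["fcf_margin"] + dm})
    for dg in shifts
    for dm in shifts
}

# Rows vary growth; columns vary free cash flow margin.
print("growth " + "".join(f"{BASE['fcf_margin'] + dm:>10.0%}" for dm in shifts))
for dg in shifts:
    row = "".join(f"{table[(dg, dm)]:>10.2f}" for dm in shifts)
    print(f"{BASE['growth'] + dg:>6.0%} {row}")
```

Holding growth and margin constant keeps the grid easy to read. A committee-ready model would more likely fade growth toward the terminal rate, which you can ask Claude to do explicitly.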

Transform into presentation format

Convert your written memo into slides for your committee meeting. Claude restructures your content and creates charts to illustrate key findings.

Convert this analysis into a 6-slide PowerPoint: title slide with recommendation, business model overview, competitive comparison with charts, financial performance trends, valuation summary, and investment thesis. Show trends with graphs and charts.

5. Tricks, tips, and troubleshooting

Use specific and clear instructions

Claude has access to vast amounts of financial data when connected to multiple tools and sources. Without specific references in your prompt, you may receive more data than you need or miss critical metrics. Name the source, metric, and time period you want, as the example prompt does, so Claude returns the information your analysis requires.

Download the actual memo, not just the preview

The in-chat preview may not show the document's final typography, spacing hierarchy, and formatted tables. Open the file to see the complete output and continue editing it.

Match effort and model to task complexity

Start with your default model. If the memo falls short, raise the effort level first, then switch to a more capable model if it still falls short. For quick jobs like brainstorming or simple formatting, lower the effort level first, then try a less capable model if you still want faster answers. Change the model and effort level in the model menu, next to the send button. To learn more, see Choosing a Claude model for knowledge workers.

Unlock specialized capabilities

Claude for Financial Services goes beyond financial data connections. It adds specialized Skills for institutional-grade analysis and frameworks, such as those for financial analysis or valuation, along with expert implementation support through tailored onboarding, training, and best practices.

6. Ready to try for yourself?

Financial workflows that once required hours of data gathering and manual document formatting now collapse into focused conversations. Test the approach with one company evaluation to calibrate how Claude handles your specific analytical needs.