Elevate Claude's design using skills

Build a skill that automatically applies design principles to Claude’s outputs.

15 min | Personal | Claude

1. Describe the task

Claude can generate strong visual designs when given clear instructions and examples. Getting high-quality results consistently, however, often takes detailed prompting and several rounds of refinement, which costs both time and context. With Skills, you can package that process once, then activate high-quality design thinking in any conversation.

Tell Claude you want to create a design skill that raises any visual work to a higher standard. Share what the skill should include, such as the frameworks, standards, and processes Claude should follow when designing outputs.

I create a lot of visual outputs with Claude—presentations, dashboards, reports, HTML pages. They're functional but always feel generic, like first drafts rather than polished work. I want them to look like they've been through multiple rounds of professional design refinement.

I'd like to create a skill that automatically applies design thinking to any visual output I request. Something that makes Claude interrogate design choices, reference best practices, and push for excellence before delivering anything.

The skill should activate whenever I ask for presentations, spreadsheets, HTML artifacts, PDFs, or anything visual. Claude should:

  • Start with a functional version, then elevate it
  • Question every design choice (typography, color, layout, spacing)
  • Draw from professional design references (Stripe, Linear, Apple, Bauhaus, Swiss design)
  • Apply specific visual techniques rather than generic defaults
  • Balance bold choices with tasteful restraint
  • Ensure the final output looks hand-crafted, not template-based

I want the skill to have reference files that Claude consults:

  • A design interrogation checklist (questions to ask before delivering)
  • A technique catalog (specific visual moves organized by what they achieve)
  • A reference library (design exemplars and principles to draw from)
  • An elevation protocol (systematic process for refinement)
  • A design philosophy (principles for balancing expertise with restraint)

The goal is that when I ask "create a sales dashboard" or "make a presentation deck," Claude automatically thinks like a design director who wouldn't accept generic output. The user sees only the polished result unless they specifically ask to see the design thinking process. Help me create this skill with all the necessary reference files.

2. Give Claude context

Required context

This workflow uses Claude's Skills system. In Settings > Capabilities > Skills, make sure the code execution and file creation setting is turned on so Claude can create and use Skills.

3. What Claude creates

Claude produces a complete skill: a main instruction file plus supporting reference files. You can use it as soon as you add it to your Claude Skills library. When you request a visual output or refer to ‘design excellence’ in a chat, Claude automatically applies the skill’s visual thinking to whatever you're creating.

I've created your design elevation skill. This includes a main SKILL.md file that defines when and how the skill activates, plus five reference files to consult.

View your design-elevation/SKILL.md

Reference Files:

View DESIGN_INTERROGATION.md
Five levels of questioning Claude runs before delivering any design: first principles (what's this for?), element-by-element analysis (typography, color, layout), reference checking (what could this learn from?), uniqueness assessment, and removal testing.

View TECHNIQUE_CATALOG.md
A comprehensive vocabulary of 400+ visual techniques organized by what they achieve—typography as form, color phenomena, depth illusion, texture quality, motion, spatial composition. Claude selects 1-2 techniques to apply strongly rather than many weakly.

View REFERENCE_LIBRARY.md
Curated design exemplars from modern companies (Stripe, Linear, Airbnb), historical movements (Bauhaus, Swiss Design), natural patterns (Fibonacci, Voronoi), and proven typography combinations. Claude consults this to inform design direction.

View ELEVATION_PROTOCOL.md
An 8-phase systematic process: foundation assessment, initial interrogation, technique selection, reference checking, disciplined application, restraint verification, final polish, and uniqueness confirmation.

View DESIGN_PHILOSOPHY.md
Core principles for balancing impressive expertise with restraint—when to be bold versus subtle, how expertise shows in details, why unique doesn't mean busy, and making design feel inevitable.

How to use this skill:

  1. Add the entire design-elevation folder to your skills directory
  2. Next time you request any visual output, Claude will automatically consult these files
  3. You'll receive elevated outputs without needing to specify design requirements each time

Want me to adjust any of the reference content or add additional techniques to the catalog?
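
Claude builds these files for you, but it can help to see roughly how the folder fits together. Here is a minimal sketch that scaffolds a design-elevation folder and zips it. The file names come from Claude's response. The flat folder layout, the SKILL.md wording, the "read when" hints, the helper names, and the ZIP step are assumptions for illustration, and the skill Claude generates will be much richer.

```python
import shutil
import tempfile
from pathlib import Path

# Reference file -> when to read it (the hints are illustrative assumptions).
REFERENCES = {
    "DESIGN_INTERROGATION.md": "before delivering any design",
    "TECHNIQUE_CATALOG.md": "when choosing 1-2 techniques to apply",
    "REFERENCE_LIBRARY.md": "when setting a design direction",
    "ELEVATION_PROTOCOL.md": "when refining the functional draft",
    "DESIGN_PHILOSOPHY.md": "when weighing boldness against restraint",
}

# Placeholder wording: metadata sits at the top, instructions follow.
SKILL_TEMPLATE = """\
---
name: design-elevation
description: Elevates visual outputs. Use for presentations, spreadsheets, dashboards, HTML artifacts, and PDFs.
---

# Design elevation

Start with a functional version, then elevate it.
Show only the polished result unless the user asks to see the process.

## Reference files
{references}
"""


def scaffold(parent: Path) -> Path:
    """Hypothetical helper: create the skill folder with stub files."""
    skill_dir = parent / "design-elevation"
    skill_dir.mkdir(parents=True)  # raises if it exists, so nothing is overwritten
    links = "\n".join(f"- Read {name} {when}." for name, when in REFERENCES.items())
    skill_md = SKILL_TEMPLATE.format(references=links)
    (skill_dir / "SKILL.md").write_text(skill_md, encoding="utf-8")
    for name in REFERENCES:
        # Assumed layout: reference files sit next to SKILL.md.
        title = Path(name).stem.replace("_", " ").title()
        (skill_dir / name).write_text(f"# {title}\n", encoding="utf-8")
    return skill_dir


def package(skill_dir: Path) -> Path:
    """Hypothetical helper: zip the folder, keeping it as the archive's top level."""
    skill_dir = skill_dir.resolve()
    archive = shutil.make_archive(
        str(skill_dir), "zip", root_dir=skill_dir.parent, base_dir=skill_dir.name
    )
    return Path(archive)


if __name__ == "__main__":
    # Build in a temporary directory so existing work stays untouched.
    print(package(scaffold(Path(tempfile.mkdtemp()))))
```

In this sketch, SKILL.md stays short and points to each reference file, so the detailed material lives outside the main instructions.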

4. Follow-up prompts

Continue the conversation with Claude to refine, expand, or explore further.

See the skill in action

Use the skill to evaluate and improve work. Claude can rebuild a functional first version by applying the skill's techniques, so you can compare the before and after.

Let's test this skill. Create a quarterly performance dashboard. Use the design elevation process and show me both the initial functional version and the elevated result so I can see the difference.

Combine with MCP connections

See how the expertise packaged in your skill works alongside the tools you've enabled through connectors.

I have Google Drive connected via MCP. How would this design skill work when I ask you to pull an existing presentation from my Drive and improve it? Show me how the skill and the MCP connection work together.

Expand the technique catalog

Deepen the skill's vocabulary in specific areas, or add your own quality standards and examples to its instructions and reference files. Concrete examples give Claude a clearer picture of the output you want.

Add techniques for data visualization specifically—chart styling, dashboard layouts, and ways to make numbers more compelling visually. I also work in fintech. Add industry-leading financial design exemplars to the reference library.
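
If you'd rather extend the catalog yourself, the edit amounts to adding entries under the right category. This minimal sketch assumes TECHNIQUE_CATALOG.md uses "## Category" headings with "- " bullets, which may differ from what Claude generated for you. The add_techniques helper and the sample entries are hypothetical.

```python
def add_techniques(catalog: str, category: str, techniques: list[str]) -> str:
    """Hypothetical helper: add bullets under a category, skipping duplicates."""
    lines = catalog.rstrip("\n").splitlines()
    heading = f"## {category}"  # assumed heading format
    if heading not in lines:
        lines += ["", heading]  # new category goes at the end of the file

    # The section runs from its heading to the next "## " heading (or the end).
    start = lines.index(heading) + 1
    end = start
    while end < len(lines) and not lines[end].startswith("## "):
        end += 1
    # Step back over trailing blank lines so new bullets join the existing list.
    while end > start and not lines[end - 1].strip():
        end -= 1

    existing = set(lines[start:end])
    bullets = [f"- {t}" for t in dict.fromkeys(techniques)]  # dedupe, keep order
    lines[end:end] = [b for b in bullets if b not in existing]
    return "\n".join(lines) + "\n"


# Placeholder catalog content for illustration.
catalog = "# Technique Catalog\n\n## Motion\n- Staggered reveals\n"
updated = add_techniques(
    catalog,
    "Data visualization",
    ["Label series directly instead of using a legend", "Highlight one key number"],
)
print(updated)
```

Because duplicates are skipped, running the same update twice leaves the catalog unchanged.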

5. Tricks, tips, and troubleshooting

Evolve the skill through use and refinement

After applying the skill several times, you'll notice patterns: maybe you consistently want bolder colors, tighter information density, or a particular typographic style. Write those preferences into the skill files so your standards carry over to every conversation. Add new quality gates that matter to you, and include screenshots of work you love as reference examples. The skill becomes more personalized over time.
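
A quality gate tends to work best when it's measurable. As one possible example (not part of the generated skill), this sketch checks text and background colors with the WCAG contrast ratio formula and the AA threshold of 4.5:1 for normal-size text. The function names and sample colors are hypothetical.

```python
def relative_luminance(hex_color: str) -> float:
    """WCAG relative luminance of an sRGB color such as '#1a1a1a'."""
    digits = hex_color.lstrip("#")
    channels = []
    for i in (0, 2, 4):
        c = int(digits[i:i + 2], 16) / 255
        # Convert the gamma-encoded channel to linear light.
        channels.append(c / 12.92 if c <= 0.04045 else ((c + 0.055) / 1.055) ** 2.4)
    r, g, b = channels
    return 0.2126 * r + 0.7152 * g + 0.0722 * b


def contrast_ratio(foreground: str, background: str) -> float:
    """Ratio from 1 (identical luminance) to 21 (black on white)."""
    lighter, darker = sorted(
        (relative_luminance(foreground), relative_luminance(background)), reverse=True
    )
    return (lighter + 0.05) / (darker + 0.05)


def passes_contrast_gate(foreground: str, background: str, minimum: float = 4.5) -> bool:
    """Hypothetical gate: 4.5 is the WCAG AA minimum for normal-size text."""
    return contrast_ratio(foreground, background) >= minimum


# Sample palette for illustration only.
for text_color in ("#1a1a1a", "#aaaaaa"):
    print(text_color, passes_contrast_gate(text_color, "#ffffff"))
```

A gate like this lets you ask for bolder colors while keeping text readable.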

Skills use progressive disclosure to stay efficient

When Claude starts a task, it first scans each skill's metadata (the description at the top of SKILL.md) to decide whether the skill is relevant. Claude loads the full instructions only if it is, and reads reference files only when it needs them. This lets you keep many skills available without overwhelming Claude's context. Your design skill's 400+ techniques, for example, don't load until Claude needs to select techniques to fix a specific design weakness.
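
The three loading levels can be pictured with a small simulation. This is a sketch of the idea, not how Claude works internally: Claude judges relevance itself, while the sketch swaps in simple keyword overlap. The helper names, the one-line "key: value" metadata parsing, and the sample files are assumptions.

```python
import re
import tempfile
from pathlib import Path


def read_metadata(skill_md: Path) -> dict[str, str]:
    """Level 1: parse only the block between the '---' lines at the top."""
    meta = {}
    with skill_md.open(encoding="utf-8") as f:
        if f.readline().strip() != "---":
            return meta
        for line in f:
            if line.strip() == "---":
                break  # stop before the instructions
            key, _, value = line.partition(":")  # assumes one-line values
            meta[key.strip()] = value.strip()
    return meta


def keywords(text: str) -> set[str]:
    """Crude stand-in for relevance: words over 3 letters, trailing 's' removed."""
    return {w.rstrip("s") for w in re.findall(r"[a-z]+", text.lower()) if len(w) > 3}


def build_context(task: str, skill_dir: Path, needed_refs=()) -> dict[str, str]:
    """Hypothetical loader: return only the text that would enter the context."""
    skill_md = skill_dir / "SKILL.md"
    description = read_metadata(skill_md).get("description", "")
    context = {"metadata": description}
    if not keywords(task) & keywords(description):
        return context  # not relevant, so nothing else loads
    context["SKILL.md"] = skill_md.read_text(encoding="utf-8")  # level 2
    for name in needed_refs:  # level 3: only the references this task needs
        context[name] = (skill_dir / name).read_text(encoding="utf-8")
    return context


# Sample skill files for illustration.
skill = Path(tempfile.mkdtemp())
(skill / "SKILL.md").write_text(
    "---\nname: design-elevation\n"
    "description: Use for dashboards and presentations\n---\nElevate the draft.\n",
    encoding="utf-8",
)
(skill / "TECHNIQUE_CATALOG.md").write_text("# Technique Catalog\n", encoding="utf-8")

print(list(build_context("Fix my SQL query", skill)))
print(list(build_context("Create a sales dashboard", skill, ["TECHNIQUE_CATALOG.md"])))
```

The unrelated task costs only the description, while the dashboard task pulls in the instructions and the catalog. This is why a specific description matters: it decides whether the rest of the skill loads.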

Quality-standard questions turn defaults into intentional choices

The skill makes Claude evaluate each draft against quality standards and benchmarks. It also builds iteration into the process itself, so you don't need several rounds of prompting. Together, these checks push Claude to reject generic choices in favor of more creative, distinctive design decisions.
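
One way to picture that built-in iteration is a question-and-revise loop. In the skill, these steps are written instructions that Claude follows, so the code below is only a minimal sketch of the control flow. The Gate class, the design fields, the two sample questions, and the round limit are all hypothetical.

```python
from dataclasses import dataclass
from typing import Callable


@dataclass
class Gate:
    """Hypothetical quality question paired with a check and a revision."""
    question: str
    passes: Callable[[dict], bool]
    revise: Callable[[dict], dict]


# Sample gates; in practice Claude answers these questions with judgment.
GATES = [
    Gate(
        "Are only 1-2 techniques applied?",
        lambda d: 1 <= len(d["techniques"]) <= 2,
        # Keep the first two, or add a placeholder if there are none.
        lambda d: {**d, "techniques": d["techniques"][:2] or ["type hierarchy"]},
    ),
    Gate(
        "Is the typeface an intentional choice?",
        lambda d: d["font"] != "default",
        lambda d: {**d, "font": "chosen typeface"},
    ),
]


def elevate(draft: dict, gates: list[Gate], max_rounds: int = 3):
    """Revise until every gate passes or the (assumed) round limit is reached."""
    design = dict(draft)
    for _ in range(max_rounds):
        failing = [g for g in gates if not g.passes(design)]
        if not failing:
            break
        for gate in failing:
            design = gate.revise(design)
    # Report anything still failing instead of hiding it.
    unresolved = [g.question for g in gates if not g.passes(design)]
    return design, unresolved


draft = {"font": "default", "techniques": ["depth", "texture", "motion"]}
final, unresolved = elevate(draft, GATES)
print(final, unresolved)
```

All gates are rechecked each round because fixing one issue can introduce another.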

6. Ready to try for yourself?

Create your design excellence skill and watch every visual output transform from functional to portfolio-worthy. Build the skill once, then activate world-class design thinking in any conversation.