Draft your reports' performance reviews

A grounded review draft with linked evidence, per report.

10 min · Engineering · Claude Cowork

Set up

Try a plugin

The Human Resources plugin ships with /performance-review as a starting point, already structured to gather a report's work for the period and draft the review against your framework. If your admin manages plugins and this one isn't available yet, skip this step. The prompt below works without it.

Human Resources: Streamline people operations (recruiting, onboarding, performance reviews, compensation analysis, and policy guidance). Maintain compliance and keep your team running smoothly.

/performance-review: Structure a performance review with self-assessment, manager template, and calibration prep.
/people-report: Generate headcount, attrition, diversity, or org health reports.

Connect your tools

Claude Cowork can gather more evidence when it works directly with your systems. You control permissions and access.

Go to Customize → Connectors in Cowork to set up the connectors.

GitHub: Pull each report's merged PRs, reviews given, and incidents responded to over the period.
Slack: Surface the threads where they led, unblocked a teammate, or drove a decision.
Linear (optional): List the projects and epics they shipped and the cycle outcomes they owned.
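
If you want to spot-check the GitHub evidence by hand, here is a minimal sketch that builds search queries you can paste into GitHub's search box. It is not how the connector works internally. It assumes calendar quarters labeled like 2026-Q1, and the helper names, the org "example-org", and the login "example-dev" are hypothetical.

```python
import calendar


def quarter_range(label: str) -> str:
    """Turn a label like '2026-Q1' into a 'start..end' date range."""
    # Assumption: calendar quarters, so Q1 runs January through March.
    year_text, quarter_text = label.split("-Q")
    year, quarter = int(year_text), int(quarter_text)
    first_month = 3 * (quarter - 1) + 1
    last_month = first_month + 2
    last_day = calendar.monthrange(year, last_month)[1]
    return f"{year}-{first_month:02d}-01..{year}-{last_month:02d}-{last_day:02d}"


def evidence_queries(org: str, login: str, label: str) -> dict:
    """Build GitHub search strings for one report (hypothetical helper)."""
    span = quarter_range(label)
    return {
        # PRs the report authored that merged during the quarter.
        "merged": f"org:{org} is:pr is:merged author:{login} merged:{span}",
        # Other people's PRs the report reviewed, filtered by merge date.
        "reviewed": f"org:{org} is:pr reviewed-by:{login} -author:{login} merged:{span}",
    }


# Hypothetical org and login, for illustration only.
for kind, query in evidence_queries("example-org", "example-dev", "2026-Q1").items():
    print(f"{kind}: {query}")
```

The "reviewed" query filters on when the PR merged, not when the review was left, so treat it as an approximation near the edges of the quarter.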

Set your working folder

Drag the files you'll use (your career framework, the review template, last cycle's reviews, your team roster) into one folder and point Cowork at it. Cowork reads the framework from there and writes one draft per report back to it. Create a Cowork project from that folder so your framework and your writing voice stay attached.

Reviews / 2026-Q1

File                        Date            Size
eng-career-framework.pdf    Jan 12, 2026    220 KB
review-template.md          Jan 12, 2026    2 KB
team-roster.md              Apr 1, 2026     1 KB

In Cowork's chat bar: Reviews / 2026-Q1

The prompt

Copy this into Claude Cowork

I'm writing quarterly reviews for my reports. For each engineer in my team list, draft the review in our framework with evidence linked for every claim, drawing on their work this quarter and their last review's growth areas. Flag where I need to add my own judgment; do not write the rating.

Working folder: Reviews / 2026-Q1

Why this works

Prompt

Require evidence for every claim. The draft is defensible in calibration; nothing rests on vibes.

Prompt

Include prior context. Pointing at the last review's growth areas lets the draft track progress over time instead of giving a snapshot of this quarter alone.

Prompt

Keep judgment calls yours. Saying the rating is yours to make tells Claude where its job ends. The draft gathers and organizes the evidence, then stops.

Source

Give it your review framework. Every draft maps to your levels and your competencies, not a generic ladder.
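
Two of these rules, evidence for every claim and no rating, are mechanical enough to check before you read a draft closely. Here is a minimal sketch, assuming your template writes each claim as a "- " bullet, has a "Rating:" line, and marks judgment calls with a tag. The "[MANAGER]" tag, the check_draft helper, and the sample text are hypothetical; adapt them to your own template.

```python
import re

LINK = re.compile(r"https?://\S+")
JUDGMENT_FLAG = "[MANAGER]"  # Hypothetical tag for "add your own judgment here".


def check_draft(text: str) -> list:
    """Return (line number, problem) pairs for one draft."""
    problems = []
    for number, raw in enumerate(text.splitlines(), start=1):
        line = raw.strip()
        # Assumption: the rating sits on a line that starts with "Rating:".
        if line.lower().startswith("rating:") and line[len("rating:"):].strip():
            problems.append((number, "rating filled in"))
        # Assumption: every claim is a "- " bullet; flagged bullets need no link.
        elif line.startswith("- ") and JUDGMENT_FLAG not in line and not LINK.search(line):
            problems.append((number, "claim without a link"))
    return problems


# Made-up draft text, for illustration only.
draft = """\
- Led the cache rollout (https://example.com/pr/1)
- Improved team morale
- [MANAGER] Ready for broader scope?
Rating:
"""
print(check_draft(draft))  # [(2, 'claim without a link')]
```

This only confirms that a link is present. Whether the link supports the claim is still something you have to read for yourself.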

Get a better draft

Practice

Add an example to match. Drop a past review you like into the folder, and Cowork matches its structure and voice.

Practice

Ask it to flag uncertainty. Add "flag anything you're not confident about" so you know where to look first when you review the draft.

Make Cowork work for you

A plugin skill is a starting point. Customize it with your own practices and expertise, or save what you've done as a skill of your own. After a few minutes of conversation, the skill runs with your standards from then on.

Make what we've done in this task so far into a skill, or edit the /performance-review skill with my feedback.

Working folder: Reviews

Make it repeatable

Run it at the start of every cycle

The evidence packet should be ready before review season opens. Type /schedule or open Scheduled in the Cowork sidebar, and the customized skill builds the drafts as soon as the quarter folder appears.

/schedule Every Monday at 9am, if a new quarter folder exists under Reviews, run /performance-review for everyone in team-roster.md and write each draft to Reviews/<quarter>/<name>.md.

Working folder: Reviews

Scheduled task (active): Quarterly review drafts

When a new quarter folder appears, runs /performance-review for each report against GitHub, Linear, and Slack and writes evidence-linked drafts to the cycle folder.

Schedule: every Monday at 9:00am
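
Because the task runs every week, it helps to be clear about what counts as a "new" quarter folder. Here is a minimal sketch of one reading, not a description of how Cowork decides: take the latest quarter folder and list only the drafts that don't exist yet. It assumes folders named like 2026-Q1 and a team-roster.md with one "- name" line per report. The helper names and the people in the demo are hypothetical.

```python
import re
import tempfile
from pathlib import Path

QUARTER = re.compile(r"\d{4}-Q[1-4]")  # Assumed folder naming, e.g. 2026-Q1.


def read_roster(path: Path) -> list:
    """Assumption: the roster lists one report per '- name' line."""
    lines = path.read_text(encoding="utf-8").splitlines()
    return [line[2:].strip() for line in lines if line.startswith("- ")]


def pending_drafts(reviews: Path) -> list:
    """Return Reviews/<quarter>/<name>.md paths that still need a draft."""
    # YYYY-QN names sort chronologically, so the last one is the latest quarter.
    quarters = sorted(
        p for p in reviews.iterdir() if p.is_dir() and QUARTER.fullmatch(p.name)
    )
    if not quarters:
        return []
    latest = quarters[-1]
    roster = latest / "team-roster.md"
    if not roster.exists():
        return []
    drafts = (latest / f"{name}.md" for name in read_roster(roster))
    # Skip existing files so a later run never overwrites your edits.
    return [draft for draft in drafts if not draft.exists()]


# Demo in a throwaway directory with hypothetical names.
with tempfile.TemporaryDirectory() as tmp:
    cycle = Path(tmp) / "2026-Q1"
    cycle.mkdir()
    (cycle / "team-roster.md").write_text("- alex\n- sam\n", encoding="utf-8")
    (cycle / "alex.md").write_text("already drafted", encoding="utf-8")
    print([p.name for p in pending_drafts(Path(tmp))])  # ['sam.md']
```

If that behavior is what you want, say so in the scheduled prompt, for example by adding "skip anyone who already has a draft."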

Share with your teammates

Your customized /performance-review now carries your career framework, your evidence sources, and your tone. Share it so every manager in the org drafts against the same ladder, and calibration compares apples to apples.

What changes for review season