Engagement survey to action plan

Top themes, supporting quotes, and a 30-day action plan.

10 min · HR · Claude Cowork

Set up

Try a plugin

The Human Resources plugin ships with /org-planning and other org-health skills as a starting point, already structured to cluster open text, weight by frequency, and draft an action plan. If your admin manages plugins and this one isn't available to you yet, skip this step. The prompt below works without it.

Human Resources: Streamline people operations (recruiting, onboarding, performance reviews, compensation analysis, and policy guidance). Maintain compliance and keep your team running smoothly.
/org-planning: Headcount planning, org design, and team structure optimization.
/people-report: Generate headcount, attrition, diversity, or org health reports.

Connect your tools

Claude can do more when it works directly with your systems. You control permissions and access.

Add a connector for each tool you want Claude to use.

Slack (optional): Read the open-ended responses posted in the survey channel so free-form comments aren't missed.
Gusto: Pull headcount and team structure so themes break down by org, tenure, and manager.
Google Drive

Set your working folder

Drag the files you'll use (the raw survey CSV, the org roster for segmentation, last cycle's brief) into one folder on your machine, then point Claude at it. Claude reads from that folder and writes the People brief and action plan back to it. If you run the engagement survey each quarter, create a project from the parent folder so prior cycles and your anonymization rules stay attached.

People / engagement-Q2

File                        Date            Size
engagement-q2-export.csv    Apr 20, 2026    612 KB
org-roster-apr.csv          Apr 1, 2026     34 KB
q1-people-brief.docx        Jan 28, 2026    52 KB

In Cowork’s chat bar: People / engagement-Q2

The prompt

Copy this into Claude

Theme the open-text survey responses, segment by team and tenure where the data allows, and separate loud-minority comments from broad signal. Output a one-page People brief: the top three themes, two or three supporting quotes per theme, and a draft 30-day action plan for each. Never attribute a quote to an individual.

Working folder: People / engagement-Q2

Why this works

Prompt

State the privacy rule explicitly. "Never attribute a quote to an individual" tells Claude to leave names off quotes.
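
You can also spot-check the draft yourself before it circulates. Here is a minimal sketch that flags any quote containing part of a name from the roster. The function name, the people, and the quotes are all made up for illustration, and this is not how Claude applies the rule.

```python
import re


def flag_named_quotes(quotes, roster_names):
    """Return the quotes that contain any part of a roster name (hypothetical helper)."""
    # Split full names so a first or last name alone still matches; skip initials.
    parts = {part for name in roster_names for part in name.split() if len(part) > 1}
    if not parts:
        return []
    # Match whole words only, ignoring case.
    pattern = re.compile(
        r"\b(?:" + "|".join(re.escape(p) for p in sorted(parts)) + r")\b",
        re.IGNORECASE,
    )
    return [quote for quote in quotes if pattern.search(quote)]


# Made-up sample data.
roster = ["Dana Ortiz", "Sam Lee"]
quotes = ["Priorities change every week.", "Dana never shares the roadmap."]
flagged = flag_named_quotes(quotes, roster)
print(flagged)  # ['Dana never shares the roadmap.']
```

A name match only catches the obvious cases. A quote can still point to someone through a unique role or a very small team, so read the selected quotes too.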

Prompt

Say how to weight the responses. "Separate loud-minority comments from broad signal" tells Claude to weight a theme by how many distinct respondents raised it, not by how forcefully a few wrote about it.
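
To see the difference, compare raw mentions with distinct respondents. A minimal sketch, assuming each comment is already tagged with a theme and an anonymous respondent ID. The function name, the 25% cutoff, and the sample data are illustrative assumptions, not values Claude uses.

```python
from collections import Counter, defaultdict


def weigh_themes(comments, total_respondents, broad_share=0.25):
    """Label each theme by the share of respondents who raised it (hypothetical helper).

    comments: iterable of (respondent_id, theme) pairs.
    broad_share: assumed cutoff for calling a theme "broad".
    """
    mentions = Counter()
    people = defaultdict(set)
    for respondent, theme in comments:
        mentions[theme] += 1           # every comment counts here
        people[theme].add(respondent)  # each person counts once here
    return {
        theme: {
            "mentions": mentions[theme],
            "respondents": len(ids),
            "signal": "broad" if len(ids) / total_respondents >= broad_share else "narrow",
        }
        for theme, ids in people.items()
    }


# Made-up data: four people mention workload once, one person mentions tooling five times.
comments = [(r, "workload") for r in ("r1", "r2", "r3", "r4")] + [("r5", "tooling")] * 5
result = weigh_themes(comments, total_respondents=10)
print(result["workload"])  # {'mentions': 4, 'respondents': 4, 'signal': 'broad'}
print(result["tooling"])   # {'mentions': 5, 'respondents': 1, 'signal': 'narrow'}
```

Ranked by mentions, tooling comes first. Ranked by respondents, workload does. A narrow theme can still deserve attention, but it shouldn't be reported as the view of the whole org.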

Prompt

Ask for an action per theme. Asking for "a draft 30-day action plan for each" turns the readout into something a leader can commit to in the meeting, not a finding to file.

Source

Let the working folder supply context. The raw export and the org roster sit in the working folder, so team and tenure cuts come from your real structure and the brief is saved next to the source data.
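
The team and tenure cuts amount to a join between the two files. A rough sketch, assuming both share an employee_id column and the roster has team and start_date columns. Those column names, the tenure bands, and the rows are all assumptions. A fully anonymous export may have no key to join on.

```python
import csv
import io
from collections import Counter
from datetime import date


def tenure_band(start, as_of):
    """Bucket tenure into assumed bands."""
    years = (as_of - start).days / 365.25
    if years < 1:
        return "<1y"
    return "1-3y" if years < 3 else "3y+"


def segment_counts(survey_file, roster_file, as_of):
    """Count responses per (team, tenure band). Column names are hypothetical."""
    roster = {row["employee_id"]: row for row in csv.DictReader(roster_file)}
    counts = Counter()
    for row in csv.DictReader(survey_file):
        person = roster.get(row["employee_id"])
        if person is None:
            # Keep unmatched responses visible instead of dropping them.
            counts[("unmatched", "unmatched")] += 1
            continue
        start = date.fromisoformat(person["start_date"])
        counts[(person["team"], tenure_band(start, as_of))] += 1
    return counts


# Made-up rows standing in for the roster and the export.
roster_csv = io.StringIO(
    "employee_id,team,start_date\n"
    "e1,Sales,2025-09-01\n"
    "e2,Sales,2021-03-15\n"
    "e3,Support,2024-06-01\n"
)
survey_csv = io.StringIO("employee_id,comment\ne1,a\ne2,b\ne3,c\ne9,d\n")
counts = segment_counts(survey_csv, roster_csv, as_of=date(2026, 4, 20))
print(dict(counts))
```

A large unmatched count is a sign the roster may be out of date.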

Get a better draft

Practice

Add an example to match. Drop a brief you like into the folder and Claude matches its structure and voice.

Practice

Ask it to flag uncertainty. Add "flag anything you're not confident about" so you know where to look first when you review the draft.

Make Claude work for you

A plugin skill is a starting point. Customize it with your own practices and expertise, or save what you've done as a skill of your own. After a few minutes of conversation, it runs with your standards from then on.

Make what we've done in this task so far into a skill, or edit the /org-planning skill with my feedback.

Working folder: People / engagement-Q2

Make it repeatable

Run it every survey cycle

Surveys close on the same cadence each quarter. Ask Claude to set up a scheduled task, or open Scheduled in the sidebar. The task checks weekly, and when a new export arrives, the customized skill runs against it and writes the brief and action plan to that quarter's folder.

Set up a scheduled task for every Monday at 9am: if a new export is in People/engagement-<quarter>, run /org-planning against it and write the People brief and action plan to that folder.

People
Scheduled taskActive
Quarterly engagement brief

Runs /org-planning on the newest export in People/engagement and writes the one-page brief and 30-day action plans to that quarter's folder.

Every Monday at 9:00amOpen in Claude
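
It helps to be clear about what counts as a new export. One possible definition, sketched here: the newest export has no brief for its own quarter that is at least as recent. The file patterns are guessed from the example folder, the function name is hypothetical, and this is not how the scheduled task is implemented.

```python
import tempfile
from pathlib import Path


def pending_export(people_dir):
    """Return the newest export that still needs a brief, or None (hypothetical helper)."""
    # Assumed naming, modeled on engagement-Q2/engagement-q2-export.csv.
    exports = list(Path(people_dir).glob("engagement-*/*-export.csv"))
    if not exports:
        return None
    newest = max(exports, key=lambda p: p.stat().st_mtime)
    # "engagement-Q2" -> "q2", so last cycle's brief in the same folder is ignored.
    quarter = newest.parent.name.rsplit("-", 1)[-1].lower()
    briefs = newest.parent.glob(f"{quarter}-people-brief.*")
    if any(b.stat().st_mtime >= newest.stat().st_mtime for b in briefs):
        return None
    return newest


# Recreate part of the example folder with placeholder files.
with tempfile.TemporaryDirectory() as people:
    folder = Path(people) / "engagement-Q2"
    folder.mkdir()
    (folder / "engagement-q2-export.csv").write_text("placeholder")
    (folder / "q1-people-brief.docx").write_text("placeholder")
    before = pending_export(people)
    (folder / "q2-people-brief.docx").write_text("placeholder")
    after = pending_export(people)

print(before.name, after)  # engagement-q2-export.csv None
```

Under this definition most Mondays do nothing, and re-exporting the survey later triggers a fresh brief.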

Share with your teammates

Your customized /org-planning now carries your anonymization rules, your segment thresholds, and your action-plan format. Share it so HR business partners (HRBPs) across the org produce briefs in the same format, and leaders see consistent readouts whether the survey ran in Lattice, Culture Amp, or a Google Form.
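
A segment threshold is easiest to share when it's stated as an exact rule. A minimal sketch of one such rule: report a segment only if it has enough respondents, and pool the rest. The minimum of five, the pooled label, and the counts are assumptions, so use whatever your own policy sets.

```python
MIN_SEGMENT = 5  # assumed minimum, replace with your policy's number


def apply_threshold(counts, min_size=MIN_SEGMENT):
    """Hide small segments and pool them when the pool is large enough (hypothetical helper)."""
    shown = {segment: n for segment, n in counts.items() if n >= min_size}
    pooled = sum(n for n in counts.values() if n < min_size)
    # A pool that is itself below the minimum is left out entirely.
    if pooled >= min_size:
        shown["Other (pooled)"] = pooled
    return shown


# Made-up respondent counts per team.
teams = {"Sales": 14, "Support": 9, "Legal": 3, "Finance": 4}
reported = apply_threshold(teams)
print(reported)  # {'Sales': 14, 'Support': 9, 'Other (pooled)': 7}
```

If the brief also shows a company-wide total, a reader may be able to work out a hidden segment by subtraction, so check totals against the same rule.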

Going forward