Evaluate a company from the science to the balance sheet

Claude Opus 5.5 runs due diligence across SEC filings, clinical trial data, and patent documents at once, evaluating the science, modeling the financials, and catching where one contradicts the other.

15 min · Finance · Claude

1. Describe the task

Opus 5.5 reads across SEC filings, trial protocols, and patent documents simultaneously, reasoning through the dependencies between them. It catches where one document contradicts another — a risk factor in the 10-K that doesn't match revenue assumptions in the 10-Q, or an undisclosed regulatory requirement that changes the timeline.

State the decision your analysis feeds, name the documents Claude will work from, and spell out the deliverables you expect back. The prompt below does all three, then adds a boundary: it anchors on the Phase III readout, lists the five documents, asks for a research memo and a downloadable model, and tells Claude to work only from the uploaded documents rather than estimating what they don't support.

I'm evaluating Meridian Therapeutics (~$4B mid-cap biotech) ahead of their Phase III readout. I've uploaded the 10-K, 10-Q, proxy, trial protocol, and patent filings.

Evaluate the science and trial design. Build a risk-adjusted pipeline valuation. Flag anything in the filings that contradicts management's guidance or earnings narrative. Model the downside scenarios I should be stress-testing. Work only from the documents I've uploaded; where the filings don't support a number, say so instead of estimating.

Produce a research memo and a downloadable model. Tell me what I should be worried about that I haven't asked about.

2. Give Claude context

Upload all five documents together: the 10-K, 10-Q, proxy, trial protocol, and patent filings. What Claude gives you back is mostly determined by what you give it to read, so spend your effort assembling the complete filing set rather than polishing the wording of the ask. The buried finding in the memo below only surfaces because the 10-K and the 10-Q are in context at the same time.

Required context

SEC filings (10-K, 10-Q, proxy): PDF
Clinical trial protocol: PDF
Patent filings: PDF

Optional context

If your filings are already on your computer, the Claude Desktop app can read them directly from a folder, so you don't have to upload each one.

The effort level in the model menu sets how deeply Claude reasons. For multi-document financial analysis, it's worth raising that setting.

3. What Claude creates

Claude produces an integrated research memo, a downloadable financial model, an interactive scenario dashboard, and a patent cliff timeline. Because Opus 5.5 reads all five documents at once, it also surfaces a regulatory finding the prompt never named, the kind of detail that could change the risk assessment.

Research memo: Meridian Therapeutics

1. Mechanism and Phase II signal

MRD-4420 is a selective JAK1 inhibitor targeting the IL-6/STAT3 axis in rheumatoid arthritis. The selectivity matters — first-generation JAK inhibitors hit multiple isoforms, triggering the 2021 FDA boxed warning. Phase II showed ACR50 response rates of 48% vs. 32% for adalimumab (n=340), clinically meaningful but not powered for cardiovascular safety.
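
To see how much uncertainty sits behind that 16-point gap, here is a minimal sketch of a Wald confidence interval for the difference in response rates. The even 170/170 split between arms is an assumption (the memo gives only the total n), and diff_ci is a hypothetical helper, not part of Claude's model.

```python
from math import sqrt
from statistics import NormalDist


def diff_ci(p_drug, p_control, n_drug, n_control, level=0.95):
    """Hypothetical helper: Wald interval for a difference in response rates."""
    z = NormalDist().inv_cdf(0.5 + level / 2)
    # Unpooled standard error of the difference between the two arms.
    se = sqrt(p_drug * (1 - p_drug) / n_drug
              + p_control * (1 - p_control) / n_control)
    diff = p_drug - p_control
    return diff - z * se, diff + z * se


# Assumption: n=340 is split evenly, 170 patients per arm.
low, high = diff_ci(0.48, 0.32, 170, 170)
print(f"{low:.3f} to {high:.3f}")  # 0.057 to 0.263
```

Under that split the interval excludes zero but runs from about 6 to 26 points, so a smaller Phase III effect would be well within the Phase II data.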

2. Phase III risk

The superiority design (n=1200) requires wider margins than non-inferiority. At the Phase II effect size, power is ~88%. If the effect attenuates 25% (common in Phase II-to-III transitions), power drops to ~62%.
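
Power figures like these are worth a rough check. The sketch below uses a normal approximation in two ways: scaling the memo's ~88% for a 25% smaller effect, and computing power directly from the Phase II rates. A two-sided alpha of 0.05, 600 patients per arm, and both function names are assumptions for illustration, not the protocol's statistical plan.

```python
from math import sqrt
from statistics import NormalDist

STD = NormalDist()


def power_after_attenuation(base_power, attenuation, alpha=0.05):
    """Hypothetical helper: rescale power when the true effect shrinks."""
    z_alpha = STD.inv_cdf(1 - alpha / 2)
    # Expected z-statistic implied by the starting power.
    drift = z_alpha + STD.inv_cdf(base_power)
    # Assumption: the standard error is unchanged, so drift scales with the effect.
    return STD.cdf(drift * (1 - attenuation) - z_alpha)


def two_proportion_power(p_drug, p_control, n_per_arm, alpha=0.05):
    """Hypothetical helper: power of a plain two-proportion z-test."""
    z_alpha = STD.inv_cdf(1 - alpha / 2)
    se = sqrt((p_drug * (1 - p_drug) + p_control * (1 - p_control)) / n_per_arm)
    return STD.cdf((p_drug - p_control) / se - z_alpha)


print(f"{power_after_attenuation(0.88, 0.25):.2f}")  # 0.65
# Assumption: n=1200 is split evenly, 600 patients per arm.
print(two_proportion_power(0.48, 0.32, 600))
```

The rescaled figure lands near the memo's ~62%, but the direct calculation comes out above 99%. The ~88% starting point therefore appears to rest on design details not shown here, which is a good thing to ask Claude to cite from the protocol.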

3. Buried regulatory finding

Page 187 of the 10-K discloses an FDA request for a 52-week cardiovascular safety assessment — not in the original protocol. Cross-referencing the 10-Q, R&D guidance increased $45M without explanation. This likely means an additional safety extension study: 12–18 months added to timeline, $40–50M in costs, pushing earliest revenue to late 2028 vs. management's mid-2027 guidance. At $68M quarterly burn, cash runway narrows from 14 months post-filing to roughly 8.
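
The runway arithmetic can be sketched from the memo's own figures. This assumes a flat monthly burn and backs the cash balance out of the 14-month runway; the actual balance is not given here, and runway_months is a hypothetical helper.

```python
QUARTERLY_BURN = 68.0              # $M, from the memo
MONTHLY_BURN = QUARTERLY_BURN / 3  # assumption: burn is flat month to month

# Assumption: cash is whatever 14 months of flat burn implies.
implied_cash = 14 * MONTHLY_BURN


def runway_months(cash, extra_cost):
    """Hypothetical helper: months of runway after a one-off extra cost ($M)."""
    return (cash - extra_cost) / MONTHLY_BURN


for study_cost in (40, 50):
    print(f"${study_cost}M study: {runway_months(implied_cash, study_cost):.1f} months")
# $40M study: 12.2 months
# $50M study: 11.8 months

# Extra cash draw needed to fall from 14 months to 8.
draw_to_eight = (14 - 8) * MONTHLY_BURN
print(f"${draw_to_eight:.0f}M")  # $136M
```

On these assumptions the study cost alone removes about two months. Reaching roughly 8 would take other inputs, such as burn during the delay, so check which ones the model uses.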

4. Scenario summary

The model maps three scenarios based on the assumptions above:

Clean data, on-timeline: highest valuation range.
Ambiguous data with 6-month delay and dilutive raise: mid-range.
Failed superiority with pivot to non-inferiority: lowest range.

Per-share estimates depend on your discount rate, probability weights, and dilution assumptions. Adjust these in the downloadable model below.
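
A minimal sketch of how those three inputs combine into a probability-weighted per-share value. Apart from the 6-month delay in the middle scenario, every number (weights, cash flows, share counts, discount rate, sales years) and every name is a hypothetical placeholder, not output from the downloadable model.

```python
from dataclasses import dataclass


@dataclass
class Scenario:
    name: str
    weight: float            # probability weight
    launch_in_years: float   # years until first revenue
    annual_cash_flow: float  # $M per year once launched
    new_shares: float        # millions issued in a raise


def npv(cash_flow, start, years, rate):
    """Discount a flat annual cash flow that begins `start` years from now."""
    return sum(cash_flow / (1 + rate) ** (start + t) for t in range(years))


def per_share(s, rate, base_shares=100.0, sales_years=9):
    # Assumption: raise proceeds are spent on burn, so they add no value.
    value = npv(s.annual_cash_flow, s.launch_in_years, sales_years, rate)
    return value / (base_shares + s.new_shares)


# Hypothetical placeholder inputs.
scenarios = [
    Scenario("Clean data, on-timeline", 0.40, 2.0, 900.0, 0.0),
    Scenario("Ambiguous data, delay, raise", 0.35, 2.5, 700.0, 15.0),
    Scenario("Pivot to non-inferiority", 0.25, 3.5, 400.0, 25.0),
]

rate = 0.12  # hypothetical discount rate
for s in scenarios:
    print(f"{s.name}: ${per_share(s, rate):.2f}")
weighted = sum(s.weight * per_share(s, rate) for s in scenarios)
print(f"Probability-weighted: ${weighted:.2f}")
```

Weighting per-share values rather than total NPV keeps each scenario's dilution attached to its own outcome.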

Interactive scenario dashboard

[View the scenario dashboard]

Toggle between scenarios, adjust key variables (probability of success, peak sales, discount rate, timeline delay), and watch the valuation recalculate in real time.

Patent cliff and cash runway timeline

[View the timeline]

The timeline maps the core composition-of-matter patent expiration (2036) and the method-of-use extension (to 2039) against cash runway and the projected revenue ramp under each scenario.
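
Patent expiry is fixed, so a launch delay comes straight out of the protected selling window. This small sketch assumes mid-year expiry dates and reads "late 2028" as the start of the fourth quarter; only the years come from the memo, and protected_years is a hypothetical helper.

```python
# Assumption: both patents expire mid-year (only the years are given).
EXPIRY = {"composition-of-matter": 2036.5, "method-of-use": 2039.5}
# Assumption: mid-2027 = 2027.5 and late 2028 = 2028.75.
LAUNCH = {"management guidance": 2027.5, "with safety study": 2028.75}


def protected_years(launch, expiry):
    """Hypothetical helper: years of sales before expiry, never negative."""
    return max(0.0, expiry - launch)


for case, launch in LAUNCH.items():
    for patent, expiry in EXPIRY.items():
        print(f"{case}, {patent}: {protected_years(launch, expiry):.2f} years")
# management guidance, composition-of-matter: 9.00 years
# management guidance, method-of-use: 12.00 years
# with safety study, composition-of-matter: 7.75 years
# with safety study, method-of-use: 10.75 years
```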

[Download: meridian-therapeutics-pipeline-model.xlsx]

Adjustable inputs for all key variables. Changing any assumption recalculates pipeline NPV and dilution scenarios automatically.
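
As a rough illustration of the dilution side, this sketch sizes a raise to cover the 6-month delay at the $68M quarterly burn. The 100M shares at $40 (chosen only to match a ~$4B market cap), the 25% price drop, and the dilution helper are all hypothetical; the spreadsheet's formulas may differ.

```python
def dilution(raise_amount, issue_price, base_shares):
    """Hypothetical helper: new shares (millions) and the stake they take."""
    new_shares = raise_amount / issue_price
    return new_shares, new_shares / (base_shares + new_shares)


# Assumption: the raise covers exactly two quarters of burn.
raise_amount = 68.0 * 2  # $M
# Hypothetical: 100M shares at $40, issued after a 25% price drop.
issue_price = 40.0 * (1 - 0.25)

new_shares, stake = dilution(raise_amount, issue_price, base_shares=100.0)
print(f"{new_shares:.2f}M new shares, {stake:.1%} dilution")
# 4.53M new shares, 4.3% dilution
```

The issue price matters as much as the amount raised: the same raise after a worse readout issues more shares.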

Important: Claude is a research tool, not a financial advisor. This analysis surfaces findings and structures scenarios based on the documents and assumptions you provide. All projections reflect those inputs and may not match actual outcomes. Consult a qualified financial professional before making investment decisions.

4. Follow-up prompts

The memo is a starting point, not the final word. Each follow-up below tests something the first pass produced: the evidence behind the buried regulatory finding, the downside decision tree, and the assumptions driving the valuation.

Pull the evidence behind the buried finding

The safety-study finding is an inference Claude built from two separate disclosures. Make it show its work before that finding moves your position.

Show me the exact disclosure on page 187 of the 10-K and the R&D guidance change in the 10-Q that the safety-study finding rests on. Quote both passages, then walk through the inference step by step so I can check it against the filings.

Push the analysis further

Opus 5.5 holds both the science and the financials in context at once, which means it can reason through multi-step problems where a change in one domain cascades into another.

Model what happens if Phase III misses the superiority endpoint by a narrow margin. Walk through the decision tree: does management pivot to non-inferiority? How does that cascade through the timeline, cash runway, and valuation?
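
The decision tree that prompt asks for can be sketched as a small expected-value rollback: chance nodes average their branches, and decision nodes take the best one. The branches other than the non-inferiority pivot, all probabilities, and all payoffs ($M, assumed already net of delay and dilution) are hypothetical placeholders.

```python
def expected_value(node):
    """Roll back a tree of leaf payoffs, chance nodes, and decision nodes."""
    if isinstance(node, (int, float)):
        return node
    kind, branches = node
    if kind == "chance":
        # Probability-weighted average over outcomes.
        return sum(p * expected_value(child) for p, child in branches)
    # Decision node. Assumption: management picks the highest expected value.
    return max(expected_value(child) for _, child in branches)


# Hypothetical branches, probabilities, and payoffs in $M.
narrow_miss = ("decision", [
    ("pivot to non-inferiority", ("chance", [(0.5, 1800), (0.5, 300)])),
    ("run a new superiority trial", ("chance", [(0.4, 2200), (0.6, 100)])),
    ("out-license the asset", 700),
])

for label, child in narrow_miss[1]:
    print(f"{label}: {expected_value(child):.0f}")
# pivot to non-inferiority: 1050
# run a new superiority trial: 940
# out-license the asset: 700
```

With branches this close, a modest change in one probability flips the choice, so ask Claude which protocol language supports each figure.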

Stress-test the model's assumptions

The scenario ranges move with your discount rate, probability weights, and dilution assumptions. Push on the inputs you would defend differently before the model shapes your number.

Rerun the scenario summary with a higher discount rate and a lower probability of success. Which scenario boundaries move the most, and at what inputs does the mid-range case stop holding?
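
One way to sanity-check the answer is a two-way sensitivity grid plus a break-even calculation. The cash flow, launch timing, sales years, and the $1,500M floor standing in for the bottom of the mid-range case are all hypothetical, as are the function names.

```python
def unrisked_npv(rate, cash_flow=700.0, launch=2.5, years=9):
    """Hypothetical defaults: flat $M cash flow starting `launch` years out."""
    return sum(cash_flow / (1 + rate) ** (launch + t) for t in range(years))


def risked_npv(rate, prob_success):
    # Assumption: failure is worth zero, so value is linear in the probability.
    return prob_success * unrisked_npv(rate)


def breakeven_probability(rate, floor):
    """Probability of success at which risked NPV equals the floor."""
    return floor / unrisked_npv(rate)


FLOOR = 1500.0  # hypothetical lower bound of the mid-range case, $M
for rate in (0.10, 0.12, 0.15):
    row = "  ".join(f"{risked_npv(rate, p):6.0f}" for p in (0.6, 0.5, 0.4))
    print(f"{rate:.0%}: {row}  break-even {breakeven_probability(rate, FLOOR):.0%}")
```

The break-even column answers the prompt's last question directly: as the discount rate rises, the mid-range case needs a higher probability of success to hold.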

5. Tricks, tips, and troubleshooting

Front-load your context

A missing filing doesn't announce itself. If the trial protocol is left out, the memo's trial-design analysis has nothing behind it; if the 10-Q is missing, there is nothing to cross-check the 10-K against. Attach the complete five-document set to a single message before you send the prompt.
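
If the documents live in one folder, a few lines can confirm the set is complete before you attach it. This sketch assumes each PDF's filename contains a recognizable keyword; the keywords, sample filenames, and function names are hypothetical.

```python
from pathlib import Path

# Assumption: each filename contains one of these lowercase keywords.
REQUIRED = {
    "10-K": "10-k",
    "10-Q": "10-q",
    "proxy": "proxy",
    "trial protocol": "protocol",
    "patent filings": "patent",
}


def missing_documents(filenames):
    """Return the labels of required documents with no matching filename."""
    names = [name.lower() for name in filenames]
    return [label for label, keyword in REQUIRED.items()
            if not any(keyword in name for name in names)]


def check_folder(folder):
    """Run the same check on the .pdf files in a folder."""
    return missing_documents(p.name for p in Path(folder).glob("*.pdf"))


# Hypothetical filenames with one document left out.
files = ["meridian_10-K.pdf", "meridian_proxy.pdf", "protocol.pdf", "patents.pdf"]
print(missing_documents(files))  # ['10-Q']
```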

Verify the finding before it moves your thesis

Match your verification effort to the cost of being wrong: a variable name in the model can pass on a skim, but a claim that changes your valuation needs to be traced back to its source. Before you act on the safety-study finding, open the 10-K to the cited page and the 10-Q's R&D guidance line and confirm the disclosures say what the memo says they say. The added study, its cost, and the timeline slip are Claude's inference from those two passages, not quoted facts.
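
For quoted passages, the first half of that check can be scripted. This sketch assumes you have already extracted the filing's text page by page; the sample pages are invented placeholders, not filing text, and both function names are hypothetical.

```python
def normalize(text):
    """Lowercase and collapse whitespace so line wraps don't break a match."""
    return " ".join(text.lower().split())


def pages_containing(quote, pages):
    """Return the page numbers whose text contains the quoted passage."""
    target = normalize(quote)
    return [number for number, text in pages.items() if target in normalize(text)]


# Hypothetical placeholder text standing in for extracted PDF pages.
pages = {
    186: "Placeholder text for an unrelated page.",
    187: "Placeholder text: the agency requested a\n52-week   safety assessment.",
}
print(pages_containing("requested a 52-week safety assessment", pages))  # [187]
```

A match only confirms that the words appear on the cited page. Whether they support the inference still takes a read of the surrounding text.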

Let Claude flag what you missed

Opus 5.5 works through much of the analysis before asking for direction, and reading across documents lets it catch what a surface read would miss. An instruction like "flag anything that changes the investment thesis" often turns up findings you didn't know to look for.

6. Ready to try for yourself?

Point the same structure at the company you're evaluating: the decision it feeds, the full filing set, the deliverables you expect. The documents change; the cross-checks don't.