Explain a variance

The variance narrative, written from the actuals.

10 min · Finance · Claude Cowork

Set up

Try a plugin

The Finance plugin ships with /variance-analysis and seven other close-week skills as a starting point. It already knows how to compare periods and structure commentary. If your admin manages plugins and it's not available yet, skip this step. The prompt below works without it.

Finance: Streamline finance and accounting workflows, from journal entries and reconciliation to financial statements and variance analysis. Speed up audit prep, month-end close, and keeping your books clean.

/variance-analysis: Decompose financial variances into drivers with narrative explanations and waterfall analysis.
/financial-statements: Generate financial statements (income statement, balance sheet, cash flow) with period-over-period comparison and variance analysis.
/close-management: Manage the month-end close process with task sequencing, dependencies, and status tracking.
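
To make "decompose into drivers" concrete, here is a minimal sketch using a standard two-factor price/volume split. That method is one of the decomposition techniques in the /variance-analysis skill, and the function name and figures are hypothetical.

```python
def decompose_variance(base_units, base_price, actual_units, actual_price):
    """Split a revenue variance into volume and price effects.

    Hypothetical helper.
    """
    # Volume effect: change in units, valued at the baseline price.
    volume = (actual_units - base_units) * base_price
    # Price effect: change in price, applied to the units actually sold.
    price = (actual_price - base_price) * actual_units
    # Total variance; the two effects add up to this by construction.
    total = actual_units * actual_price - base_units * base_price
    return {"volume": volume, "price": price, "total": total}


# Made-up figures: more units sold at a lower price.
bridge = decompose_variance(1_000, 200, 1_100, 190)
print(bridge)  # {'volume': 20000, 'price': -11000, 'total': 9000}
```

Each effect would be one bar in a waterfall running from the baseline to the actual.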

Connect your tools

Claude Cowork is more powerful when it works directly with your systems. You control permissions and access.

Go to Customize → Connectors in Cowork to set up your connections.

NetSuite: Pull GL detail, AP aging, and trial balances directly from the system of record.
Google Drive: Read and write spreadsheets, generate slides, and pull supporting docs from Drive.
Microsoft 365: Build and edit Excel models with working formulas, and draft Word memos and PowerPoint decks.

Set your working folder

Drag the files you'll use (actuals, prior period, budget, chart of accounts) into one folder on your machine, then point Cowork at it. Cowork reads from it and writes the narrative back to it. If you'll run this every close, create a Cowork project from that folder so instructions, memory, and scheduled runs stay attached to it.

FY26-Close / March
actuals-mar-2026.xlsx · Apr 2, 2026 · 84 KB
actuals-feb-2026.xlsx · Mar 3, 2026 · 81 KB
budget-FY26.xlsx · Jan 8, 2026 · 42 KB
chart-of-accounts.pdf · Dec 12, 2025 · 118 KB

In Cowork’s chat bar: FY26-Close / March

The prompt

Copy this into Claude Cowork

Draft this month's variance commentary for the monthly review. Compare actuals to last month and to budget, and for every line that moved more than 10% or $50K explain what moved and why, in plain English for a leadership audience. Write it to the close folder.

Working folder: FY26-Close / March
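
The prompt asks for two comparisons per line: against last month and against budget. A minimal sketch of that arithmetic, assuming each workbook has already been reduced to account totals. The function name, account names, and amounts are hypothetical, and this is not how Cowork necessarily computes it.

```python
def variances(actual, prior, budget):
    """Return (dollar change, fractional change) vs. prior month and budget.

    Hypothetical helper; assumes each input maps account name -> total.
    """
    rows = {}
    # Use every account from any source so new or dropped lines still appear.
    for account in sorted(set(actual) | set(prior) | set(budget)):
        amount = actual.get(account, 0)
        row = {}
        for label, baseline in (("vs_prior", prior), ("vs_budget", budget)):
            base = baseline.get(account, 0)
            delta = amount - base
            # A zero baseline has no meaningful percentage.
            row[label] = (delta, delta / abs(base) if base else None)
        rows[account] = row
    return rows


# Made-up totals standing in for the March, February, and budget files.
table = variances(
    actual={"Revenue": 1_150_000, "Travel": 36_000},
    prior={"Revenue": 1_000_000, "Travel": 40_000},
    budget={"Revenue": 1_200_000, "Travel": 30_000},
)
for account, row in table.items():
    print(account, row)
```

The two views can disagree: in these made-up numbers revenue is up on last month but under budget, which is why the prompt asks for both.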

Why this works

Prompt

Set the threshold. "10% or $50K" is your materiality line, so the narrative covers what matters and skips the rest.

Prompt

Name the audience. "For a leadership audience" tells Claude who's reading, so the same numbers are written up with less line-level detail and more interpretation than an audit version would have.

Source

Say where the output goes. Name a specific file and Cowork edits it; otherwise it creates the draft in your working folder for you to audit.
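
The "10% or $50K" threshold reduces to a single test per line. A minimal sketch, assuming "more than" is a strict inequality and that increases and decreases count equally. The function name and amounts are hypothetical.

```python
def is_material(actual, base, pct_limit=10, dollar_limit=50_000):
    """True if the line moved more than pct_limit percent OR dollar_limit dollars.

    Hypothetical helper; assumes direction of the move does not matter.
    """
    move = abs(actual - base)
    # Cross-multiplying avoids dividing by a zero baseline;
    # any move off a zero baseline counts as material.
    over_pct = move * 100 > pct_limit * abs(base)
    return over_pct or move > dollar_limit


# Made-up (actual, baseline) pairs.
print(is_material(1_060_000, 1_000_000))  # True: only 6%, but $60K
print(is_material(9_000, 8_000))          # True: only $1K, but 12.5%
print(is_material(520_000, 500_000))      # False: 4% and $20K
```

The "or" matters: the dollar test catches small percentage moves on large accounts, and the percentage test catches large swings on small ones.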

Get a better draft

Practice

Add an example to match. Drop last quarter's commentary in the folder and Cowork matches your structure and voice.

Practice

Ask it to flag uncertainty. Add "flag any line where the driver isn't clear from the data" so you know exactly where to dig before the review.
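
One way to think about "the driver isn't clear" is how much of a variance the known drivers leave unexplained. A minimal sketch under that assumption; the 20% tolerance, function name, and figures are hypothetical, and Claude may judge clarity differently.

```python
def driver_is_unclear(total, drivers, tolerance_pct=20):
    """True if identified drivers leave too much of the variance unexplained.

    Hypothetical helper; the 20% tolerance is an assumption.
    """
    residual = total - sum(drivers.values())
    return abs(residual) * 100 > tolerance_pct * abs(total)


# Made-up lines: total variance and the drivers found in the data.
lines = {
    "Hosting": (80_000, {"new region": 72_000}),
    "Contractors": (65_000, {"one project": 20_000}),
}
to_review = [
    name for name, (total, drivers) in lines.items()
    if driver_is_unclear(total, drivers)
]
print(to_review)  # ['Contractors']
```

If you have a rule like this in mind, state it in the prompt so the flags match your own standard.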

Make Cowork work for you

A plugin skill is a starting point. Customize it with your own practices and expertise, or save what you've done as a skill of your own. A few minutes of conversation and it runs with your standards from then on.

Make what we've done in this task so far into a skill, or edit the /variance-analysis skill with my feedback.

Working folder: FY26-Close

Make it repeatable

Share it as an artifact

A document is a snapshot. Ask Cowork to publish the same view as an artifact that reads the actuals through a connector, and it becomes a link the CFO can open any time to see the latest numbers. Everyone who opens it connects their own account.

Publish that variance analysis as an artifact for leadership. Have it read the actuals through a connector so it shows the latest numbers each time it opens.

Working folder: FY26-Close / March

Run it on a schedule

Variance commentary is due the same day every close. Type /schedule in the prompt, or open Scheduled in the Cowork sidebar, and the customized skill runs against the latest actuals automatically.

/schedule Every Monday at 9am, if a new actuals file is in FY26-Close, run /variance-analysis against it and write the draft to that folder.

Working folder: FY26-Close

Scheduled task (Active): Monthly variance narrative

Runs /variance-analysis against the latest actuals in FY26-Close and writes the draft commentary to the same folder.

Every Monday at 9:00am
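
The condition "if a new actuals file is in FY26-Close" is what lets a weekly schedule produce a monthly narrative. A minimal sketch of that check, assuming files follow the actuals-*.xlsx naming in the example folder and that processed names are tracked somewhere. The function and the tracking set are hypothetical, not Cowork's scheduler.

```python
import tempfile
from pathlib import Path


def new_actuals(folder, processed):
    """List actuals files under folder that have not been processed yet.

    Hypothetical helper; assumes the actuals-*.xlsx naming pattern.
    """
    # rglob also searches month subfolders such as March.
    return sorted(
        path.name
        for path in Path(folder).rglob("actuals-*.xlsx")
        if path.name not in processed
    )


# Build a throwaway folder with empty placeholder files.
with tempfile.TemporaryDirectory() as root:
    march = Path(root) / "March"
    march.mkdir()
    for name in ("actuals-feb-2026.xlsx", "actuals-mar-2026.xlsx", "budget-FY26.xlsx"):
        (march / name).touch()
    pending = new_actuals(root, processed={"actuals-feb-2026.xlsx"})

print(pending)  # ['actuals-mar-2026.xlsx']
```

On a Monday with nothing new, the list is empty and there is no draft to write.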

Share with your teammates

Your customized /variance-analysis now carries your team's standards. Share it so everyone on the close runs the same version: same threshold, same format, same voice.

What changes for close week