Feedback synthesis to prioritized themes

The five themes that matter, quantified and quoted.

10 min · Product · Claude Cowork

Set up

Try a plugin

The Product Management plugin ships with /synthesize-research and other discovery skills as a starting point, already structured to cluster raw signal into themes and rank them. If your admin manages plugins and it's not available yet, skip this step. The prompt below works without it.

Product Management: Write feature specs, plan roadmaps, and synthesize user research faster. Keep stakeholders updated and stay ahead of the competitive landscape.
/synthesize-research: Synthesize user research from interviews, surveys, and feedback into structured insights.
/roadmap-update: Update, create, or reprioritize your product roadmap.

Connect your tools

Claude can do more when it reads directly from your systems instead of relying on exports alone. You control permissions and access.

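Add a connector for each tool you want Claude to use. The prompt on this page also refers to Slack and Linear, so connect those too if you want them included.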

Zendesk (custom connector): Read support tickets and their tags so product hears what customers are actually saying, verbatim.
Google Drive (optional)

Set your working folder

Drag the files you'll use (the NPS verbatim export, the support ticket CSV, the sales call snippets, the six interview transcripts) into one folder on your machine, then point Claude at it. Claude reads from it and writes the Voice of Customer brief back to it. If you run this every quarter, create a project from that folder so your sources, instructions, and memory stay attached.

Product / voc-q2
nps-verbatims-q2.csv · Apr 22, 2026 · 412 KB
zendesk-export-feedback.csv · Apr 22, 2026 · 1.1 MB
sales-call-snippets.md · Apr 20, 2026 · 38 KB
interview-01-ops-lead.docx · Apr 9, 2026 · 52 KB
interview-02 through 06.docx (optional) · Apr 2026 · 5 files

In Cowork’s chat bar: Product / voc-q2

The prompt

Copy this into Claude

Read this folder plus the #product-feedback Slack channel and the open Zendesk tickets tagged feedback. Cluster everything into 5 to 7 themes, count how often each shows up and how severe it is, pull the best verbatim for each, flag which map to a Linear roadmap item versus net-new, and write a one-page Voice of Customer brief for roadmap review.

Working folder: Product / voc-q2

Why this works

Prompt

Give a number range. "5 to 7 themes" forces real clustering instead of a forty-row tag list, so the brief fits on one page and the roadmap conversation stays on the top signals.
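
To see what a cap on the theme count does, here is a minimal sketch that keeps merging the two most similar tags until the list fits. Word-overlap (Jaccard) similarity is a simple stand-in chosen for illustration, not how Claude clusters; the function names and sample tags are hypothetical.

```python
from itertools import combinations


def jaccard(a, b):
    """Share of distinct words that two word sets have in common."""
    return len(a & b) / len(a | b)


def cluster_tags(tags, max_themes=7):
    """Greedily merge the most similar clusters until at most max_themes remain."""
    clusters = [[tag] for tag in tags]

    def words(cluster):
        return {word for tag in cluster for word in tag.split()}

    while len(clusters) > max_themes:
        # Assumption: word overlap is a stand-in for similarity of meaning.
        i, j = max(
            combinations(range(len(clusters)), 2),
            key=lambda p: jaccard(words(clusters[p[0]]), words(clusters[p[1]])),
        )
        clusters[i].extend(clusters.pop(j))  # i < j, so index i stays valid
    return clusters


# Hypothetical tags, not real feedback data.
tags = [
    "slow export", "export timeout", "sso login", "login loop",
    "billing invoice", "invoice error", "dark mode", "mobile crash", "api limits",
]
themes = cluster_tags(tags, max_themes=6)
for theme in themes:
    print(theme)
```

With no cap, every tag stays its own row; the cap is what forces the near-duplicates together.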

Prompt

Ask for frequency and severity. Naming both gives Claude your ranking criteria, so the themes come back ordered by what matters to planning rather than just by how often they came up.
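
One way the two criteria can combine is a severity-weighted count, sketched here. The 1/3/9 weights, the function name, and the sample feedback are all assumptions for illustration; the prompt doesn't fix a formula, so substitute your team's severity scale.

```python
from collections import Counter

# Assumption: hypothetical weights, replace with your own severity scale.
SEVERITY_WEIGHT = {"low": 1, "medium": 3, "high": 9}


def rank_themes(feedback):
    """Return (theme, count, score) rows, highest weighted score first."""
    counts, scores = Counter(), Counter()
    for theme, severity in feedback:
        counts[theme] += 1
        scores[theme] += SEVERITY_WEIGHT[severity]
    rows = [(theme, counts[theme], scores[theme]) for theme in counts]
    # Ties fall back to raw frequency, then to theme name.
    return sorted(rows, key=lambda row: (-row[2], -row[1], row[0]))


# Hypothetical feedback: one frequent annoyance, one rarer blocker.
feedback = [("export speed", "low")] * 5 + [("sso login", "high")] * 2
ranked = rank_themes(feedback)
print(ranked)  # [('sso login', 2, 18), ('export speed', 5, 5)]
```

Ranked on frequency alone, the five mild complaints would lead; with severity counted, the two blockers do.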

Prompt

Ask for the single best example. One strong quote does more in roadmap review than a wall of evidence; Claude picks the strongest line and links the rest underneath.

Source

Compare against your existing plan. "Map to a Linear roadmap item versus net-new" means the brief arrives already split into validate-what-we-planned and here-is-what-we-missed.
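
That split can be sketched as a two-bucket sort, assuming the roadmap is available as a plain list of item titles. Matching on a shared word is a deliberately crude stand-in for judging whether a theme and an item cover the same problem; the function name and titles are hypothetical, and nothing here calls Linear.

```python
def split_against_roadmap(themes, roadmap_titles):
    """Return (planned, net_new): themes with matching roadmap items, and the rest."""
    planned, net_new = {}, []
    for theme in themes:
        theme_words = set(theme.lower().split())
        # Assumption: one shared word counts as a match.
        matches = [
            title for title in roadmap_titles
            if theme_words & set(title.lower().split())
        ]
        if matches:
            planned[theme] = matches
        else:
            net_new.append(theme)
    return planned, net_new


# Hypothetical themes and roadmap titles.
roadmap = ["Faster CSV export", "SSO login rework"]
planned, net_new = split_against_roadmap(
    ["slow export", "login failures", "dark mode"], roadmap
)
print(planned)  # themes the plan already covers, with their roadmap items
print(net_new)  # ['dark mode']
```

Keeping the matched titles next to each theme lets a reviewer check the mapping instead of taking it on trust.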

Get a better draft

Practice

Add an example to match. Drop a brief you like into the folder and Claude follows its structure and voice.

Practice

Ask it to flag uncertainty. Add "flag anything you're not confident about" so you know where to look first when you review the draft.

Make Claude work for you

A plugin skill is a starting point. Customize it with your own practices and expertise, or save what you've done as a skill of your own. A few minutes of conversation and it runs with your standards from then on.

Make what we've done in this task so far into a skill, or edit the /synthesize-research skill with my feedback.

Make it repeatable

Run it ahead of every roadmap review

Feedback piles up between planning cycles whether or not anyone is reading it. Ask Claude to set up a scheduled task, or open Scheduled in the sidebar, and the customized skill produces a fresh brief every Friday, so a current one is ready before each roadmap review.

Set up a scheduled task for every Friday at 4pm: run /synthesize-research against Product/voc-<current-quarter> plus the live Slack and Zendesk sources, and write the brief to that folder as voc-brief-<date>.md.

Product
Scheduled taskActive
Monthly Voice of Customer brief

Runs /synthesize-research against the quarter's VoC folder plus live Slack and Zendesk and writes the one-page brief back to the folder.

Every Friday at 4:00pmOpen in Claude
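
The <current-quarter> and <date> placeholders in the scheduling prompt have to resolve to a real path on each run. A minimal sketch of one reading, assuming calendar quarters named like voc-q2 and YYYY-MM-DD dates; the function name is hypothetical, and you should spell out your own convention if it differs.

```python
from datetime import date
from pathlib import PurePosixPath


def brief_path(run_date):
    """Build the output path for a brief written on run_date."""
    # Assumption: calendar quarters (Jan-Mar is q1), not a fiscal calendar.
    quarter = (run_date.month - 1) // 3 + 1
    folder = PurePosixPath("Product") / f"voc-q{quarter}"
    # Assumption: ISO dates, so file names sort in chronological order.
    return folder / f"voc-brief-{run_date.isoformat()}.md"


path = brief_path(date(2026, 4, 24))
print(path)  # Product/voc-q2/voc-brief-2026-04-24.md
```

Under these assumptions the folder name changes on the first Friday of a new quarter, so it's worth having that folder and its exports in place beforehand.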

Share with your teammates

Your customized /synthesize-research now carries your severity scale, your standing sources, and your brief format. Share it so every PM on the team clusters feedback the same way, and roadmap review reads one consistent VoC page no matter whose area it covers.

Going forward