A bug reported in an engineering channel often stays open until an engineer can set planned work aside, reproduce it and find the cause. That investigation is usually most of the work, and the change itself is small.
With Claude Tag in the channel and the repository connected, reply to a report and tag Claude. Claude reproduces the bug, finds the cause and opens a draft pull request. It posts its progress in the thread, where anyone on the team can ask for a different approach. It works on its own copy of the code under its own GitHub account, so branch protection and review apply. An engineer decides whether the pull request merges.
Set up
What to ask Claude, and what it does
When a bug report comes in, reply in its thread and ask Claude to reproduce and fix it. Tell it which repository to use and when to stop, such as once a draft PR is open and CI passes.
Claude's first reply is a checklist that it updates as it works, so you can check its progress at any point. When it finishes, it posts a final message in the thread.
Claude opens the pull request under its own GitHub account, so your branch protection and review rules apply to it.
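Those rules only help if the target branch has them. This is a minimal sketch of a request body for GitHub's branch protection REST endpoint that requires passing checks and an approving review. The check name `test`, the single approval and the helper `protection_rules` are assumptions for illustration, so adjust them to your repository.

```python
import json


def protection_rules(required_checks, approvals=1):
    """Hypothetical helper: build a body for GitHub's branch protection endpoint."""
    return {
        # The listed checks must pass, on a branch that is up to date with the base.
        "required_status_checks": {"strict": True, "contexts": list(required_checks)},
        # Apply the same rules to repository administrators.
        "enforce_admins": True,
        # Require this many approving reviews before a merge.
        "required_pull_request_reviews": {"required_approving_review_count": approvals},
        # None means no extra limit on which users or teams can push.
        "restrictions": None,
    }


# "test" is an assumed check name; use the names your CI reports.
print(json.dumps(protection_rules(["test"]), indent=2))
```

GitHub does not let an author approve their own pull request, so a required review means someone other than Claude's account has to approve the change.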
Before anyone merges, read the changed code in the pull request and check that the new test covers the reported case.
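One way to check coverage is to confirm that the test fails on the old code and passes on the new code. The sketch below assumes a made-up bug, a CSV export that does not quote commas. The bug, the inputs and every function name are hypothetical.

```python
import csv
import io


def export_row_before(fields):
    # Hypothetical buggy version: a comma inside a field splits it in two.
    return ",".join(fields) + "\n"


def export_row_after(fields):
    # Hypothetical fix: the csv module quotes fields that contain commas.
    buffer = io.StringIO()
    csv.writer(buffer, lineterminator="\n").writerow(fields)
    return buffer.getvalue()


def round_trips(export_row, fields):
    # The test: parsing the exported row should give back the same fields.
    return next(csv.reader(io.StringIO(export_row(fields)))) == fields


def covers_bug(fields):
    # The input covers the bug only if it fails before the fix and passes after.
    return not round_trips(export_row_before, fields) and round_trips(export_row_after, fields)


print(covers_bug(["Acme, Inc.", "42"]))  # True
print(covers_bug(["Acme", "42"]))  # False
```

The second input passes on both versions, so a test built on it would say nothing about the reported case.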
Follow-ups
Correct the approach in the thread
Anyone in the thread can ask for a change without tagging Claude again, and Claude updates the same pull request (reply in the thread to steer). For example, Leo, who owns the export code, can reply in the thread to correct the approach.
Have Claude follow a pull request
Claude can follow a pull request, no matter who opened it, and post each CI result in the thread. Ask it to tag you only when a check fails.
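The rule you are asking for can be sketched as a small function: every result gets posted, and only a failure carries a mention. This illustrates the behavior and is not how Claude implements it. The result labels, check names, handle and message format are assumptions.

```python
def ci_message(check, result, owner):
    """Hypothetical formatter: mention the owner only when a check fails."""
    text = f"{check}: {result}"
    # "fail" is an assumed label for a failed check.
    return f"@{owner} {text}" if result == "fail" else text


# Assumed check names and results.
for check, result in [("lint", "pass"), ("test", "fail")]:
    print(ci_message(check, result, "leo"))
# lint: pass
# @leo test: fail
```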
Have Claude act on every new report
With Respond automatically on for the channel, Claude can act on new reports without a tag (standing work). Give the instruction once, and Claude tries to reproduce each new bug report. It then posts either a draft pull request or an account of what it tried.
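A rough sketch of the two outcomes, assuming for simplicity that a bug Claude reproduces also gets a fix. The `reproduce` and `open_draft_pr` callables and the message wording are hypothetical stand-ins, not a Claude Tag API.

```python
def handle_report(report, reproduce, open_draft_pr):
    """Hypothetical flow: return the message to post for one new report."""
    # reproduce is assumed to return (reproduced, list of steps attempted).
    reproduced, attempts = reproduce(report)
    if reproduced:
        # Assumption: a reproduced bug leads to a fix and a draft pull request.
        return f"Draft pull request: {open_draft_pr(report)}"
    return "Could not reproduce. Tried: " + "; ".join(attempts)


# Stand-in callables for a report that does not reproduce.
print(handle_report(
    "export fails",
    reproduce=lambda report: (False, ["ran the test suite", "exported a sample file"]),
    open_draft_pr=lambda report: "placeholder-link",
))
```

Either branch leaves something in the thread, so an engineer who picks up the report later can see what has already been tried.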
See what standing instructions the channel has
Claude lists a channel's standing instructions when asked, so you can change or stop one.
Ask for a diagnosis only
You decide how far Claude goes. Ask for the cause only, and Claude posts its findings in the thread without changing code or opening a pull request.
Tips
Give Claude the repository and a clear stopping point
Claude has no copy of your code when a thread starts. Once you name the repository in a message, Claude clones it. Tell it when to stop, such as once CI passes, so it knows when the fix is finished.
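A clear stopping point is one that has a yes or no answer. As a minimal sketch, "a draft PR is open and CI passes" could be written as the check below. The function, its parameters and the result labels are assumptions, not anything Claude Tag exposes.

```python
def is_finished(draft_pr_open, check_results):
    """Hypothetical stopping rule: a draft PR is open and every check passed."""
    # An empty list means CI has not reported yet, so it does not count as passing.
    ci_passed = bool(check_results) and all(result == "pass" for result in check_results)
    return draft_pr_open and ci_passed


# "pass" and "pending" are assumed labels for check results.
print(is_finished(True, ["pass", "pending"]))  # False
print(is_finished(True, ["pass", "pass"]))  # True
```

A request such as "make it better" cannot be written this way, which suggests it needs a sharper stopping point.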
Teach Claude your repository's conventions once
Claude can follow a repository's conventions, such as where files go or what a pull request must include, every time it works there (make repo conventions stick).
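Conventions tend to be easier to follow when they are specific enough to check. This sketch encodes two invented ones: test files live under `tests/`, and a pull request description includes Cause, Fix and Test sections. Both rules and the function name are hypothetical examples.

```python
from pathlib import PurePosixPath

# Hypothetical convention: labels every pull request description must contain.
REQUIRED_SECTIONS = ("Cause:", "Fix:", "Test:")


def convention_problems(changed_files, description):
    """Hypothetical check: list each convention the pull request breaks."""
    problems = []
    for path in map(PurePosixPath, changed_files):
        # Hypothetical convention: files named test_* belong under tests/.
        if path.name.startswith("test_") and path.parts[0] != "tests":
            problems.append(f"move {path} under tests/")
    for section in REQUIRED_SECTIONS:
        if section not in description:
            problems.append(f"add a {section} section")
    return problems


print(convention_problems(["src/test_export.py"], "Cause: unquoted commas\nFix: quote fields"))
# ['move src/test_export.py under tests/', 'add a Test: section']
```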
Related resources
- Learn more in the Introduction to Claude Tag course.
- Get started with Claude Tag: add @Claude to a channel and see what it can read there.
- Fix bugs: the Claude Tag docs page this use case is based on.