Set up
Connect your tools
Claude can do more when it works directly with your systems, and you control its permissions and access. Learn about tool access.
Add a connector for each tool you want Claude to use.
Set your working folder
Drag the files you'll use (the driver model, last quarter's assumptions memo, the headcount plan) into one folder on your machine, then give Claude access to it in the Claude desktop app. Claude reads from it and writes the extended model, scenario tabs, and memo back to it. If you'll re-forecast every month, create a project from that folder so the model, memory, and scheduled runs stay attached.
The prompt
Copy this into Claude
Pull the latest actuals into the driver model, extend it through the next four quarters, and run base, upside, and downside scenarios. For each scenario list the assumptions you changed and by how much, then write a one-page memo explaining what drives the difference between them in plain English for the leadership review.
Why this works
Start from the source data. "Pull the latest actuals into the driver model" rebases the forecast on the period that just closed, so every scenario starts from the same trued-up numbers and the planning cycle isn't waiting on a manual roll-forward.
Name the scenarios. Calling for base, upside, and downside in one run keeps the three cases on the same driver tree, so they differ only in assumptions you can defend.
Ask it to list its assumptions. "List the assumptions you changed and by how much" produces the audit trail leadership asks for first; the memo explains the why, the log shows the what.
Keep source files in the working folder. The driver model and prior memo sit in the working folder (or a connected spreadsheet), so the new periods and scenario tabs write back as working formulas next to the original.
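The points above can be sketched in a few lines of Python: one set of actuals, one driver tree, three scenarios, and a log of what changed and by how much. This is a minimal illustration of the logic, not what Claude runs. The two-driver revenue model, the names (Actuals, Drivers, extend, assumption_log), and all the numbers are hypothetical; your driver model will have its own structure.

```python
from dataclasses import dataclass, fields, replace


# Hypothetical: the latest closed quarter. Every scenario starts here.
@dataclass(frozen=True)
class Actuals:
    customers: float
    revenue_per_customer: float


# Hypothetical two-driver tree, as quarter-over-quarter growth rates.
@dataclass(frozen=True)
class Drivers:
    customer_growth: float
    price_growth: float


def extend(actuals, drivers, quarters=4):
    """Roll revenue forward from the actuals, one value per quarter."""
    customers, price = actuals.customers, actuals.revenue_per_customer
    revenue = []
    for _ in range(quarters):
        customers *= 1 + drivers.customer_growth
        price *= 1 + drivers.price_growth
        revenue.append(round(customers * price, 2))
    return revenue


def assumption_log(base, scenario):
    """Map each changed driver to (base value, scenario value, delta)."""
    changes = {}
    for field in fields(base):
        old, new = getattr(base, field.name), getattr(scenario, field.name)
        if old != new:
            changes[field.name] = (old, new, round(new - old, 4))
    return changes


# Illustrative numbers only.
latest = Actuals(customers=1000, revenue_per_customer=500)
base = Drivers(customer_growth=0.05, price_growth=0.01)
scenarios = {
    "base": base,
    "upside": replace(base, customer_growth=0.08),
    "downside": replace(base, customer_growth=0.02, price_growth=0.0),
}

forecasts = {name: extend(latest, d) for name, d in scenarios.items()}
logs = {name: assumption_log(base, d) for name, d in scenarios.items()}

for name in scenarios:
    print(name, forecasts[name], logs[name])
```

Because upside and downside are copies of the base case with a few drivers overridden, any gap between the forecasts traces back to an entry in the log.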
Get a better draft
Add an example to match. Drop an example you like into the folder and Claude matches its structure and voice.
Ask it to flag uncertainty. Add "flag anything you're not confident about" so you know where to look first when you review the draft.
Make Claude work for you
Tell Claude your own rules for this task, such as your scenario sensitivities and your memo format, then save what you've done as a skill of your own. It takes a few minutes of conversation, and the skill applies your standards from then on.
Make what we've done in this task so far into a skill called /forecast-scenarios.
Review the skill, and save it if Claude hasn't already.
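Rules are easier to review when each one names a driver, a direction, and a size. The sketch below shows one way to write down scenario sensitivities and a memo format, then turn them into plain-language rules you could paste into the conversation. It is not the skill file format. The driver names, percentage-point shifts, memo sections, and the rules_text helper are all hypothetical placeholders for your own standards.

```python
# Hypothetical sensitivities: percentage-point shifts relative to the base case.
SENSITIVITIES = {
    "upside": {"customer growth": 3.0},
    "downside": {"customer growth": -3.0, "price growth": -1.0},
}

# Hypothetical memo format: sections in the order they should appear.
MEMO_SECTIONS = ["Headline", "What drives the difference", "Assumptions changed"]


def rules_text(sensitivities, memo_sections):
    """Return one line per scenario, plus one line for the memo format."""
    lines = []
    for scenario, shifts in sensitivities.items():
        # The "+" format flag makes the direction of each shift explicit.
        parts = [f"{driver} {pts:+.1f} pts" for driver, pts in shifts.items()]
        lines.append(f"{scenario.capitalize()} vs. base: {', '.join(parts)}.")
    lines.append(f"Memo: one page, in this order: {'; '.join(memo_sections)}.")
    return "\n".join(lines)


rules = rules_text(SENSITIVITIES, MEMO_SECTIONS)
print(rules)
```

Stating each sensitivity as a shift from base, rather than as an absolute value, means the rule still applies after the base case is rebased on new actuals.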
Make it repeatable
Run it on a schedule
The re-forecast is due every month after actuals close, so schedule a weekly check for the new close. Ask Claude to set up a scheduled task, or open Scheduled in the sidebar. Once the task is in place, /forecast-scenarios rebases on the latest actuals and refreshes all three scenarios automatically.
Set up a scheduled task for every Monday at 9am: if new actuals have closed, run /forecast-scenarios against them, write the updated model and scenarios to Planning / FY-forecast, and save the assumptions memo alongside.
The task runs /forecast-scenarios when new actuals have closed and writes the refreshed model, three scenarios, and assumptions memo to Planning / FY-forecast.
To use a folder on your computer during a scheduled task, keep your computer on and awake with the Claude desktop app open so Claude can access it.
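A weekly check on a monthly close should do nothing on most Mondays. The sketch below shows one way the "if new actuals have closed" condition could work: remember the last period forecast and re-run only when a later one appears. It illustrates the condition, not how scheduled tasks are implemented. The marker file, the YYYY-MM period labels, and the refresh_if_new_close helper are assumptions.

```python
import tempfile
from pathlib import Path


def refresh_if_new_close(closed_periods, marker, run_forecast):
    """Hypothetical helper: run the forecast once per newly closed period.

    Assumes periods are "YYYY-MM" strings, which sort chronologically.
    Returns True if the forecast ran.
    """
    latest = max(closed_periods, default=None)
    last_run = marker.read_text().strip() if marker.exists() else None
    if latest is None or (last_run is not None and latest <= last_run):
        return False  # Nothing new has closed since the last run.
    run_forecast(latest)
    # Written only after run_forecast returns, so a failed run is retried.
    marker.write_text(latest)
    return True


# Simulate three Mondays; a new period closes before the third.
mondays = [["2025-01"], ["2025-01"], ["2025-01", "2025-02"]]
runs = []  # Stands in for the forecast: records which periods were run.

with tempfile.TemporaryDirectory() as folder:
    marker = Path(folder) / "last_forecast_period.txt"  # hypothetical name
    outcomes = []
    for closed in mondays:
        outcomes.append(refresh_if_new_close(closed, marker, runs.append))

print(outcomes)  # [True, False, True]
print(runs)      # ['2025-01', '2025-02']
```

Under these assumptions a missed Monday, for example because the computer was asleep, only delays the refresh: the next check still sees the unprocessed close.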
Share with your teammates
Your /forecast-scenarios skill now carries your driver tree, your scenario sensitivities, and your memo format. Share it so every FP&A partner runs the same model the same way, and leadership sees one consistent set of scenarios no matter who owns the number.