Generate an AI policy

Create an organization-specific AI usage policy covering data privacy, appropriate use cases, staff guidelines, and ethical considerations, tailored to your nonprofit's mission and beneficiary protection needs.

15 min · Claude

1. Describe the task

Claude's ability to research regulatory requirements and nonprofit-specific considerations, combined with your knowledge of your organization's mission and values, lets you create comprehensive AI governance policies without expensive consultants.

I need to develop an AI usage policy for our nonprofit that serves vulnerable populations. We're a mid-sized organization (75 staff, 200 volunteers) focused on youth mental health services. We're starting to use AI tools for administrative tasks, donor communications, and some program operations, and we need clear governance.

First, use Research to find examples of AI policies from other nonprofits, particularly those serving vulnerable populations or working with youth. I want to understand what governance frameworks are emerging in the sector and what specific protections other organizations are implementing.

Key context about our organization:

  • We work with minors (ages 12-18) receiving mental health support
  • We handle sensitive health information, family data, and personal stories
  • Our donors expect transparency about how we use technology
  • Staff skill levels with AI vary widely
  • We're concerned about bias in AI systems affecting vulnerable populations

I'm uploading our existing data privacy policy and code of ethics so the AI policy aligns with our current standards.

Create a comprehensive AI usage policy that includes:

Governance structure:

  • Who approves AI tool adoption
  • Risk assessment framework
  • Oversight responsibilities

Data privacy and protection:

  • What data can/cannot be used with AI tools
  • Beneficiary information safeguards
  • Donor data protections
  • Data retention and deletion protocols

Appropriate use cases:

  • Approved applications (administrative, communications, analysis)
  • Prohibited uses (clinical decisions, automated beneficiary assessments)
  • Gray areas requiring case-by-case review

Staff guidelines:

  • Training requirements
  • Verification responsibilities
  • When to escalate decisions to humans
  • Documentation requirements

Ethical considerations:

  • Bias detection and mitigation
  • Transparency with beneficiaries and donors
  • Mission alignment assessment
  • Community impact evaluation

I need a comprehensive policy document (Word) and a simpler version for our website (md). Make these professional and board-ready with sophisticated formatting.

2. Give Claude context

Provide your existing organizational policies and connect relevant tools so Claude creates a governance framework that fits your current infrastructure and aligns with your values.

Required context

Start by uploading any existing policies that should inform the AI governance framework, such as your data privacy policy, code of ethics, whistleblower policy, or donor bill of rights. These help Claude understand your organization's existing commitments and language.

These may include:

  • Existing data privacy or security policies
  • Organizational code of ethics or values statement
  • Donor privacy policies or stewardship agreements
  • Employee handbook sections on technology use
  • Any vendor management or procurement policies
  • Program overview or policy documents

Data Privacy and Security Policy (PDF)
Organizational Code of Ethics and Values Statement (PDF)

Optional context

Make sure web search is enabled to help Claude gather relevant context about nonprofit AI governance best practices, common policy frameworks, and sector-specific considerations before drafting your customized policy.

3. What Claude creates

Claude develops a complete AI governance system with two professional deliverables that work together.

Done! The Word document provides your comprehensive policy framework with executive summary, detailed policy sections covering data privacy and ethical use, staff guidelines with clear dos and don'ts, governance structure defining roles and responsibilities, implementation timeline, and appendices with templates and forms. The document uses sophisticated formatting with a professional color palette, clear hierarchy, and consulting-grade polish suitable for board presentation.

The Excel workbook becomes your implementation and tracking tool with tabs for: use case request intake and approval workflow, risk assessment matrix with scoring rubrics, training completion tracking with staff roster, vendor evaluation checklist for AI tool procurement, compliance monitoring with quarterly review schedule, and policy exception log. The workbook includes data validation dropdowns, conditional formatting highlighting risks, working formulas for scoring, frozen headers for navigation, and an executive dashboard summarizing governance status.

Both deliverables are immediately usable and require minimal editing.

The policy includes the following sections: Governance Framework, Data Privacy & Protection, Appropriate Use Cases, Staff Guidelines, Ethical Standards, and Implementation Plans.

The implementation workbook includes the following tabs: use case requests, risk assessment, training tracker, vendor evaluation, compliance monitoring, and exception log.

4. Follow-up prompts

Continue the conversation with Claude to refine, expand, or explore further.

Develop staff training materials

Give staff a high-level understanding of the AI policy and highlight the information that matters most to them.

Create training slides and handouts covering policy highlights, practical examples relevant to our work, common scenarios staff will encounter, and clear decision trees for when to use AI versus when to escalate to human judgment.

Add a board presentation deck

Create a PowerPoint presentation to introduce this policy to the board.

Create a PowerPoint presentation I can use to introduce this policy to our board. Focus on: why AI governance matters for nonprofits serving vulnerable populations, key policy provisions and rationale, implementation timeline, how this protects our mission, and how we'll measure compliance.

Develop a donor communication strategy

Draft messaging for donors explaining your approach to AI.

Help me draft messaging for donors explaining our approach to AI, emphasizing data protection, ethical use, and mission alignment. Include language for annual reports, website FAQs, and responses to direct questions.

5. Tricks, tips, and troubleshooting

Check the regulations in your jurisdiction

This policy template addresses common considerations like HIPAA for health information, but legal requirements vary significantly by location. Ask Claude to research regulations specific to your state or country: "What AI-related regulations apply to nonprofits in [your state/region]?" Then, before board adoption, have legal counsel review the policy to confirm it meets your jurisdiction's requirements.

Iterate on the policy to address your specific concerns

The first draft is a comprehensive foundation, but you know your organization's unique risks best. After reviewing it, ask Claude to strengthen specific sections: "Add more detail about volunteer use of AI tools," "Expand the section on handling images of minors," or "Include specific language about our advocacy work and AI-generated content."

Create role-specific policy summaries

Different staff need different levels of detail. Ask Claude to create condensed versions for specific roles: "Create a one-page summary for program staff focused on beneficiary data protection" or "Draft guidelines for development team covering donor communications and prospect research." This makes the policy more actionable.

Build in policy review triggers

The AI landscape changes rapidly. The policy includes an annual review schedule, but you should also add triggers for interim updates: when you adopt a new AI tool, when a policy violation occurs, when regulations change, or when new sector guidance is published. Ask Claude to add a "Policy Amendment Process" section if you want to formalize these triggers.

Start with approved use cases before restrictions

When presenting to staff, lead with what they can do with AI tools (donor communications, grant research, administrative tasks) before covering restrictions. This frames the policy as enabling responsible use rather than just limiting behavior. Claude can help you reorder sections if the default structure feels too restrictive.

6. Ready to try for yourself?

Create a framework that protects your mission, respects your community, and enables your team to use AI responsibly and effectively.