Generate project status reports

Pull status updates from your email, Slack channels, meeting notes, and project tools into a single tracker that shows who's working on what, what's blocked, and where things stand.

15 min · Claude.ai

1. Describe the task

Status reporting often means sifting through tools and messages to find updates and decisions. Claude simplifies this by querying multiple data sources at once, extracting information from different formats, and organizing it into a report. This turns hours of manual work into minutes.

Ask Claude to pull information from your connected tools and consolidate it into a tracker. The key is to be specific about what you need tracked and where to look, as in this example prompt:

I need to consolidate project status from multiple sources into a task tracker.

Pull information from:

  • Gmail (past 2 weeks, search "Project Hermes")
  • Slack #hermes-sprint channel
  • Google Drive "Project Hermes" folder
  • Recent calendar meetings

For each task, I need to see:

  • Who owns it and what they're working on
  • Current status (not started, in progress, blocked, done)
  • Any blockers and how long they've been stuck
  • Notes from their updates about plans and challenges

Create an Excel tracker and include these features: visual status indicators, cell comments with context from sources (so I can hover and see the details), dropdown menus for status and priority (to make updates easy), and data bars showing progress visually.

The tracker should make it obvious at a glance where the problems are and who needs help.
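
To make the four spreadsheet features in that prompt concrete, here is a minimal sketch of how they could be built with the openpyxl library. It is one possible approach, not necessarily how Claude builds the file. The column layout, colors, priority levels, the build_tracker helper, and the sample row are all assumptions made for illustration.

```python
from openpyxl import Workbook
from openpyxl.comments import Comment
from openpyxl.formatting.rule import CellIsRule, DataBarRule
from openpyxl.styles import Font, PatternFill
from openpyxl.worksheet.datavalidation import DataValidation

# The statuses come from the prompt; the colors and priorities are assumptions.
STATUS_COLORS = {
    "Not started": "D9D9D9",
    "In progress": "FFE699",
    "Blocked": "F4B6B6",
    "Done": "C6E0B4",
}
PRIORITIES = ["High", "Medium", "Low"]


def build_tracker(tasks):
    """Hypothetical helper: build a tracker from a non-empty list of task dicts."""
    wb = Workbook()
    ws = wb.active
    ws.title = "Tracker"
    ws.append(["Task", "Owner", "Status", "Priority", "Progress"])
    for cell in ws[1]:
        cell.font = Font(bold=True)

    for task in tasks:
        ws.append([task["task"], task["owner"], task["status"],
                   task["priority"], task["progress"]])
        row = ws.max_row
        # Cell comment: hovering over the status shows the source context.
        ws.cell(row=row, column=3).comment = Comment(task["context"], "Tracker")
        ws.cell(row=row, column=5).number_format = "0%"
    last = ws.max_row

    # Dropdown menus for status (column C) and priority (column D).
    for column, options in (("C", STATUS_COLORS), ("D", PRIORITIES)):
        dropdown = DataValidation(type="list",
                                  formula1='"' + ",".join(options) + '"',
                                  showErrorMessage=True)
        ws.add_data_validation(dropdown)
        dropdown.add(f"{column}2:{column}{last}")

    # Visual status indicators: the fill follows the cell value when it changes.
    for status, color in STATUS_COLORS.items():
        fill = PatternFill(start_color=color, end_color=color, fill_type="solid")
        ws.conditional_formatting.add(
            f"C2:C{last}",
            CellIsRule(operator="equal", formula=[f'"{status}"'], fill=fill))

    # Data bars on a fixed 0 to 1 scale so bar lengths compare across rows.
    ws.conditional_formatting.add(
        f"E2:E{last}",
        DataBarRule(start_type="num", start_value=0,
                    end_type="num", end_value=1, color="FF638EC6"))
    return wb


# Hypothetical sample row.
workbook = build_tracker([{
    "task": "Example task", "owner": "Example owner", "status": "Blocked",
    "priority": "High", "progress": 0.2,
    "context": "Slack: waiting on a dependency",
}])
```

Calling workbook.save("tracker.xlsx") writes the file. Using conditional formatting rather than fixed fills means the colors update when someone picks a new status from the dropdown.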

2. Give Claude context

Enable connectors and integrations so Claude can use your tools directly as live data sources instead of relying on pasted snippets.

Required context

Once you've connected Google Drive, Gmail, Google Calendar, and Slack, make sure they are toggled on in the chat bar settings.

Claude can then access your email threads, Drive file updates, calendar events, and Slack conversations to piece together what's actually happening with your project.

3. What Claude creates

Claude searches your connected tools, finds status updates across sources, reconciles them into a single view, and creates an Excel tracker with visual indicators and context in cell comments. Its response might look like this:

I've searched your connected tools for Project Hermes updates and created a consolidated tracker.

Found across your tools:

  • 147 Gmail messages mentioning Project Hermes
  • 312 Slack messages in #hermes-sprint
  • 23 documents in Google Drive /Project Hermes folder
  • 18 calendar meetings with "Hermes" in the title

Key insights from consolidation:

  • Sarah said "80% done" in Slack but mentioned complexity in her 1-on-1 notes, so I adjusted to 45% in the tracker
  • Mike's been blocked on API spec for 4 days (mentioned in Slack Nov 1, still blocked Nov 4)
  • Lisa's approval escalated to VP Engineering (email thread shows 3 escalation attempts)
  • Team consensus from standup: data migration is the highest-risk item

I've created a spreadsheet file with 25 tasks, visual indicators, and cell comments with context from all sources.
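
You can run simple checks of your own on the numbers in two of those insights. The sketch below assumes that blocked days are counted inclusively (Nov 1 through Nov 4 spans four calendar days) and that a large gap between reported and tracked progress is worth confirming with the owner. The year, the 20-point threshold, and both function names are hypothetical.

```python
from datetime import date


def days_blocked(first_mention, last_mention):
    """Hypothetical helper: count calendar days, including both endpoints."""
    return (last_mention - first_mention).days + 1


def needs_review(reported, tracked, threshold=20):
    """Hypothetical helper: flag progress values that differ by more than
    `threshold` percentage points (the default of 20 is an assumption)."""
    return abs(reported - tracked) > threshold


# The year is an assumption; the example only gives the month and day.
mike_days = days_blocked(date(2025, 11, 1), date(2025, 11, 4))
sarah_flag = needs_review(reported=80, tracked=45)

print(mike_days)   # 4
print(sarah_flag)  # True
```

Without the "+ 1", the same dates give three elapsed days, so it helps to tell Claude which counting convention your team uses.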

4. Follow-up prompts

Continue the conversation with Claude to refine, expand, or explore further.

Deep dive into blockers

Pull all related conversations about a blocker to understand the full context.

The tracker shows Lisa's been blocked on approval for 4 days. Find every mention of this blocker across Slack, email, and meeting notes. I need to see the complete escalation history and current status.
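
An escalation history is essentially a filter and a sort: keep the messages that mention the blocker, then order them by time regardless of source. Here is a rough sketch using plain keyword matching, which is cruder than the way Claude reads messages in context. The Mention record, the escalation_history helper, and the sample messages are invented for illustration.

```python
from dataclasses import dataclass
from datetime import datetime


@dataclass(frozen=True)
class Mention:
    """Hypothetical record for one message from any connected tool."""
    source: str
    timestamp: datetime
    text: str


def escalation_history(mentions, keywords):
    """Hypothetical helper: return mentions containing every keyword
    (case-insensitive), oldest first."""
    lowered = [keyword.lower() for keyword in keywords]
    matches = [m for m in mentions
               if all(keyword in m.text.lower() for keyword in lowered)]
    return sorted(matches, key=lambda m: m.timestamp)


# Invented sample messages, deliberately out of order.
mentions = [
    Mention("email", datetime(2025, 11, 3, 9, 0), "Lisa: escalating the approval"),
    Mention("slack", datetime(2025, 11, 1, 14, 30), "Lisa is waiting on approval"),
    Mention("notes", datetime(2025, 11, 2, 10, 0), "Standup: migration risk"),
]

history = escalation_history(mentions, ["Lisa", "approval"])
for m in history:
    print(f"{m.timestamp:%b %d} [{m.source}] {m.text}")
```

The last entry in the sorted history is the most recent mention, which is the natural starting point for the blocker's current status.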

Create a weekly status report

Generate an executive summary from the tracker data.

Using the task tracker data, create a one-page status report for leadership. Include: overall progress percentage, number of blockers, which workstreams are at risk, and the top 3 items that need executive attention.
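
Each figure in that report depends on a definition the prompt leaves open. As a minimal sketch, assume overall progress is an unweighted average, a workstream is at risk if any of its tasks is blocked, and the top items are the longest-blocked tasks. Those rules, the field names, the summarize helper, and the sample tasks are all assumptions.

```python
def summarize(tasks, top_n=3):
    """Hypothetical helper: compute report figures from a non-empty task list."""
    blocked = [t for t in tasks if t["status"] == "blocked"]
    # Assumption: the longest-blocked tasks need attention first.
    longest = sorted(blocked, key=lambda t: t["days_blocked"], reverse=True)
    return {
        # Assumption: every task counts equally toward overall progress.
        "overall_progress": sum(t["progress"] for t in tasks) / len(tasks),
        "blocker_count": len(blocked),
        # Assumption: one blocked task puts its workstream at risk.
        "at_risk": sorted({t["workstream"] for t in blocked}),
        "top_items": [t["task"] for t in longest[:top_n]],
    }


# Invented sample tasks.
tasks = [
    {"task": "A", "workstream": "Backend", "status": "in progress",
     "progress": 40, "days_blocked": 0},
    {"task": "B", "workstream": "Backend", "status": "blocked",
     "progress": 20, "days_blocked": 2},
    {"task": "C", "workstream": "Data", "status": "blocked",
     "progress": 60, "days_blocked": 5},
    {"task": "D", "workstream": "Frontend", "status": "done",
     "progress": 100, "days_blocked": 0},
]

summary = summarize(tasks)
print(summary["overall_progress"])  # 55.0
print(summary["top_items"])         # ['C', 'B']
```

If your team weights tasks by effort or defines risk differently, say so in the prompt so the numbers mean the same thing from week to week.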

5. Tricks, tips, and troubleshooting

Create a Skill for recurring reports

Create a custom skill that captures every step of generating a status report. You can then use it anywhere in Claude by referencing its name or description, which triggers Claude to run the workflow automatically.
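
As a rough sketch of what such a skill might contain, the script below packages the workflow from this guide. It assumes a skill is a folder holding a SKILL.md file with name and description fields in YAML front matter, uploaded as a ZIP archive; check the current skills documentation for the exact requirements. The skill name, its wording, and the package_skill helper are hypothetical.

```python
import zipfile
from pathlib import Path

# Hypothetical skill name and instructions.
SKILL_NAME = "project-status-report"
SKILL_MD = f"""---
name: {SKILL_NAME}
description: Builds an Excel status tracker from Gmail, Slack, Google Drive, and calendar updates. Use when asked for a project status report.
---

# Project status report

1. Search Gmail, Slack, Google Drive, and the calendar for the project.
2. For each task, record the owner, status, blockers, and notes.
3. Write "no progress documented" when a workstream has no updates.
4. Build an Excel tracker with status indicators, cell comments,
   dropdown menus, and data bars.
"""


def package_skill(out_dir):
    """Hypothetical helper: write a ZIP containing <name>/SKILL.md.
    The folder-inside-ZIP layout is an assumption about the upload format."""
    archive = Path(out_dir) / f"{SKILL_NAME}.zip"
    with zipfile.ZipFile(archive, "w", zipfile.ZIP_DEFLATED) as zf:
        zf.writestr(f"{SKILL_NAME}/SKILL.md", SKILL_MD)
    return archive
```

Calling package_skill(".") writes the archive to the current folder. Because Claude matches requests against the description, it helps to state both what the skill does and when to use it.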

Specify how to handle missing information

If Claude can't find certain information (maybe there's no Slack discussion, or Drive files haven't been updated), it's better for the report to say "no progress documented" than to smooth over the gap silently. In your prompt, you can specify: "If you don't find information for a workstream, note that explicitly rather than omitting it."
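
The idea is to drive the report from the full list of workstreams rather than from whatever updates turned up. A small sketch, with a hypothetical report_lines helper and invented workstream names:

```python
MISSING = "no progress documented"


def report_lines(workstreams, updates):
    """Hypothetical helper: emit one line per expected workstream, using a
    placeholder when the update is absent or empty."""
    return [f"{name}: {updates.get(name) or MISSING}" for name in workstreams]


# Invented sample data: nothing was found for "Frontend".
workstreams = ["Backend", "Frontend"]
updates = {"Backend": "in progress"}

lines = report_lines(workstreams, updates)
print("\n".join(lines))
# Backend: in progress
# Frontend: no progress documented
```

Looping over the updates instead would drop "Frontend" entirely, which is the silent gap to avoid. Listing your workstreams in the prompt gives Claude the same checklist to work from.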

Add visual polish

Claude may fall back on default fonts, colors, and styles. For a more distinctive result, request changes: "Choose a color scheme that's unique and aesthetically beautiful, and avoid standard blues and grays," or "Select typography that feels modern and confident, not generic corporate." Specificity drives better design.

6. Ready to try for yourself?

Work with Claude to consolidate information across your project tools so you can focus on making decisions instead of copying and pasting into documents.