Genomic data analysis

Analyze gene expression data to identify patterns and form testable hypotheses about biological mechanisms, with Claude as a research partner that handles the bioinformatics computation and literature synthesis.

1. Describe the task

Claude can process large datasets and search the scientific literature. Combined with your domain expertise, this lets you move from raw data to testable, literature-checked hypotheses in a fraction of the time it would take manually.

Share your genomic data with Claude and describe what you want to explore. Claude can analyze differential expression patterns, create visualizations, and search scientific databases to contextualize your findings.

My colleagues recently published the attached single-cell dataset that describes gene expression differences between adult and pediatric liver samples with a focus on the immune system. I would like to explore these samples but focus on the parenchymal cells and differences between adult and pediatric liver. Can you help me first go through the differentially expressed genes and create a heatmap and then also identify pathways or sets of genes that are enriched in each sample?

2. Give Claude context

To analyze your genomic data, Claude needs your datasets. You can also connect it to research databases.

Required context

Upload CSV or TSV files containing differential expression results, normalized counts, or other quantitative genomics data. Click the (+) button in the chat bar to browse your files, or drag and drop them into the chat box.
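A quick check before uploading can catch a wrong delimiter or a missing column. Here is a minimal sketch, assuming hypothetical column names (gene, log2FC, padj) and made-up rows; your differential expression tool may name these columns differently.

```python
import csv
import io

# Assumption: hypothetical column names; rename to match your export.
REQUIRED = ("gene", "log2FC", "padj")


def load_de_table(handle):
    """Read a CSV or TSV differential expression table into a list of dicts."""
    text = handle.read()
    # Treat the file as TSV if the header contains a tab, otherwise as CSV.
    delimiter = "\t" if "\t" in text.splitlines()[0] else ","
    reader = csv.DictReader(io.StringIO(text), delimiter=delimiter)
    missing = [col for col in REQUIRED if col not in reader.fieldnames]
    if missing:
        raise ValueError(f"missing columns: {missing}")
    # float() fails loudly on non-numeric cells such as "NA".
    return [
        {"gene": r["gene"], "log2FC": float(r["log2FC"]), "padj": float(r["padj"])}
        for r in reader
    ]


# Made-up two-gene table for illustration only.
example = "gene\tlog2FC\tpadj\nGENE_A\t2.5\t0.001\nGENE_B\t1.1\t0.04\n"
rows = load_de_table(io.StringIO(example))
print(len(rows), "genes;", len(example.splitlines()), "lines")  # 2 genes; 3 lines
```

A raw line count includes the header row, so it reads one higher than the gene count.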

Optionally, use connectors to give Claude access to research databases. You can browse tools from trusted partners built on the Model Context Protocol, or add custom ones. Some connectors are available only in Claude for Desktop.

Claude can then use your genomic data files to perform computational analysis and generate visualizations.

Differential expression data files (CSV)

3. What Claude creates

Claude examines your datasets, performs pathway enrichment analysis, creates visual representations of gene expression patterns, and identifies key biological processes enriched in each condition.
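One common way to prepare an expression heatmap is to take the top genes from each group and z-score each gene across samples, so that color shows relative rather than absolute expression. This is a sketch under that assumption, not necessarily the method Claude uses; the gene names, values, and function names are hypothetical.

```python
from statistics import mean, pstdev


def top_genes(log2fc, n):
    """Return the n genes with the largest log2 fold change."""
    return sorted(log2fc, key=log2fc.get, reverse=True)[:n]


def zscore(values):
    """Center on the mean and scale by the population standard deviation."""
    mu, sd = mean(values), pstdev(values)
    return [0.0 if sd == 0 else (v - mu) / sd for v in values]


def heatmap_matrix(expression, pediatric_fc, adult_fc, n):
    """Rows: top pediatric genes, then top adult genes. Columns: samples."""
    genes = top_genes(pediatric_fc, n) + top_genes(adult_fc, n)
    return genes, [zscore(expression[g]) for g in genes]


# Hypothetical log-normalized values: two pediatric, then two adult samples.
expression = {
    "PED_1": [9.0, 9.0, 1.0, 1.0],
    "PED_2": [5.0, 4.0, 3.0, 3.0],
    "ADULT_1": [2.0, 2.0, 6.0, 6.0],
}
genes, matrix = heatmap_matrix(
    expression, {"PED_1": 8.0, "PED_2": 1.5}, {"ADULT_1": 4.0}, n=1
)
print(genes)   # ['PED_1', 'ADULT_1']
print(matrix)  # [[1.0, 1.0, -1.0, -1.0], [-1.0, -1.0, 1.0, 1.0]]
```

Z-scoring needs per-sample expression values. If you upload only differential expression results, the heatmap can show fold changes but not sample-to-sample variation.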

I'd be happy to help you analyze these differentially expressed genes between adult and pediatric liver parenchymal cells! Let me start by examining the datasets you've uploaded.

Perfect! I can see we have two datasets:

  • Pediatric-enriched genes: 2,000 genes with positive log fold changes
  • Adult-enriched genes: 818 genes with positive log fold changes

Now let me create a comprehensive analysis including:

  1. A heatmap visualization of top differentially expressed genes
  2. Pathway enrichment analysis for both conditions

Excellent! I've completed a comprehensive analysis of the differentially expressed genes between adult and pediatric liver parenchymal cells. Here's what I found:

Key Findings:

Dataset Overview:

  • Pediatric-enriched: 1,999 genes with significantly higher expression
  • Adult-enriched: 817 genes with significantly higher expression

Top Pediatric-Enriched Genes:

The most striking pediatric markers show extremely high fold changes (8-25 log2FC):

  • KCNA5 (voltage-gated potassium channel) - 24.9 log2FC
  • HSPB7 (heat shock protein) - 24.7 log2FC
  • MYOZ1 (muscle development) - 24.3 log2FC
  • HAPLN2 (ECM proteoglycan) - 8.7 log2FC
  • CASQ2 (cardiac calcium sequestration) - 8.1 log2FC

Top Adult-Enriched Genes:

Adult liver shows moderate enrichment (3.6-5.3 log2FC) in mature metabolic functions:

  • APOA4 (lipid metabolism) - 5.3 log2FC
  • CYP2A7 (drug metabolism) - 4.6 log2FC
  • CHI3L1 (inflammatory marker) - 4.4 log2FC
  • F9 (coagulation factor IX) - 4.1 log2FC
  • CYP3A4 (primary drug-metabolizing enzyme) - 3.6 log2FC

Pathway Enrichment Analysis:

Strongly Pediatric-Biased (>75%):

  • Cardiac/Smooth Muscle (89% pediatric) - developmental contractile machinery
  • Muscle/Contractile proteins (86%) - cytoskeletal maturation
  • Extracellular Matrix (85%) - tissue remodeling
  • Chemokines/Cytokines (81%) - immune recruitment
  • Heat Shock Proteins (80%) - stress response/development
  • Coagulation/Blood (78%) - hemostasis development

Adult-Biased (>60%):

  • CYP450/Drug Metabolism (87% adult) - mature xenobiotic processing
  • Secreted Proteins (83%) - hepatic synthetic function
  • Lipid Metabolism (80%) - mature lipid homeostasis
  • Glucose Metabolism (67%) - gluconeogenesis capacity
  • Ion Channels/Transport (65%) - mature hepatocyte function

Biological Insights:

Pediatric liver is characterized by:

  • Strong developmental programs (muscle, ECM, contractile proteins)
  • Active tissue remodeling and growth
  • Elevated stress response (HSPs)
  • Immune system recruitment signatures
  • Immature metabolic capacity

Adult liver demonstrates:

  • Mature metabolic specialization (CYP450s, lipid/glucose metabolism)
  • Established synthetic functions (coagulation factors, complement)
  • Reduced developmental signaling
  • Functional hepatocyte differentiation

Files Generated:

  • Heatmap - Top 50 genes from each group
  • Pathway analysis - Pathway enrichment comparison
  • Detailed summary - Gene statistics
  • Full pathway analysis - Complete pathway details
  • Pathway summary table - Summary statistics
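The response does not say how the pathway percentages were computed. If they are each group's share of the pathway's matching genes (an assumption), the unequal list sizes matter: the pediatric list is more than twice as long, so an unbiased pathway would already look about 71% pediatric. The sketch below shows one way to adjust for list size; only the two list sizes come from the response, and the hit counts are hypothetical.

```python
# List sizes from the dataset overview above.
N_PEDIATRIC, N_ADULT = 1999, 817


def raw_share(ped_hits, adult_hits):
    """Assumed definition: fraction of a pathway's hits in the pediatric list."""
    return ped_hits / (ped_hits + adult_hits)


def size_adjusted_share(ped_hits, adult_hits):
    """Compare hit rates per list, so 50% means no bias toward either group."""
    ped_rate = ped_hits / N_PEDIATRIC
    adult_rate = adult_hits / N_ADULT
    return ped_rate / (ped_rate + adult_rate)


baseline = raw_share(N_PEDIATRIC, N_ADULT)
ped_hits, adult_hits = 39, 11  # hypothetical hit counts for one pathway
raw = raw_share(ped_hits, adult_hits)
adjusted = size_adjusted_share(ped_hits, adult_hits)
print(f"baseline {baseline:.0%}, raw {raw:.0%}, adjusted {adjusted:.0%}")
# baseline 71%, raw 78%, adjusted 59%
```

Under this reading, a raw 78% pediatric share is a modest bias, while an adult share of 65% stands well above its 29% baseline. Ask Claude which definition it used before ranking pathways by these numbers.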

4. Follow-up prompts

Continue the conversation with Claude to refine, expand, or explore further.

Literature validation

Claude can search PubMed to separate findings that are well documented in the literature from those that appear to be novel, helping you identify the most promising avenues for further research.

I'd like to focus on the extracellular matrix and its remodeling or function in the pediatric liver. I want to understand what is expected in these findings vs. what is new. Can you look at the ECM and remodeling proteins and explore the literature in PubMed to clarify citations of well-understood matrix proteins in the pediatric liver v. ECM components that do not currently have known functions in developmental or pediatric liver?
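A rough first pass at "expected vs. new" is to count PubMed records for each gene in a liver-development context. This minimal sketch builds a count query for NCBI's public E-utilities ESearch endpoint; the search terms, threshold, and labels are assumptions.

```python
from urllib.parse import urlencode

ESEARCH = "https://eutils.ncbi.nlm.nih.gov/entrez/eutils/esearch.fcgi"


def count_url(gene):
    """Build a URL that asks PubMed only for the number of matching records."""
    # Assumption: these title/abstract ([tiab]) terms capture the context.
    term = (
        f"{gene}[tiab] AND liver[tiab] "
        "AND (pediatric[tiab] OR development*[tiab])"
    )
    params = {"db": "pubmed", "term": term, "rettype": "count", "retmode": "json"}
    return f"{ESEARCH}?{urlencode(params)}"


def triage(record_count, threshold=10):
    """Label a gene by record count; the threshold of 10 is arbitrary."""
    if record_count == 0:
        return "no records found"
    return "well documented" if record_count >= threshold else "sparse"


url = count_url("HAPLN2")
print(url)
print([triage(n) for n in (0, 3, 40)])  # hypothetical counts
```

A zero count is a lead, not proof of novelty: older papers may use gene aliases or protein names that this query misses.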

5. Tricks, tips, and troubleshooting

Connect PubMed for real-time literature integration

When Claude is connected to PubMed, it can access actual papers, extract specific experimental details, and find citations you might miss. This turns literature review from a multi-day task into a conversation. Claude links to every article it mentions and points to the specific sections you can read in depth yourself.
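To spot-check those references in bulk, you could collect the PubMed IDs from a response and look them up in one request. A minimal sketch, assuming the links use the pubmed.ncbi.nlm.nih.gov/ID form and using NCBI's ESummary endpoint; the sample text and IDs are placeholders, not citations.

```python
import re
from urllib.parse import urlencode

ESUMMARY = "https://eutils.ncbi.nlm.nih.gov/entrez/eutils/esummary.fcgi"
# Assumption: references appear as standard PubMed article links.
PMID_LINK = re.compile(r"pubmed\.ncbi\.nlm\.nih\.gov/(\d+)")


def extract_pmids(text):
    """Return unique PubMed IDs in order of first appearance."""
    return list(dict.fromkeys(PMID_LINK.findall(text)))


def summary_url(pmids):
    """Build one request for the summary records of all IDs."""
    params = {"db": "pubmed", "id": ",".join(pmids), "retmode": "json"}
    return f"{ESUMMARY}?{urlencode(params, safe=',')}"


# Placeholder IDs for illustration only.
response = (
    "See https://pubmed.ncbi.nlm.nih.gov/111/ and "
    "https://pubmed.ncbi.nlm.nih.gov/222/ (also pubmed.ncbi.nlm.nih.gov/111)."
)
pmids = extract_pmids(response)
print(pmids)  # ['111', '222']
print(summary_url(pmids))
```

Compare the returned titles and authors with what the response attributes to each paper.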

Build your analysis incrementally

Start with exploratory data analysis and visualization, review the patterns, then dive deeper into specific pathways. This checkpoint approach lets you steer the analysis toward the most interesting findings rather than trying to do everything at once.
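One useful early checkpoint is to question extreme fold changes before building on them: a log2FC of 24.9 means a ratio of roughly 31 million. The sketch below flags such genes and shows how a gene that is undetected in one group can produce almost any value depending on the pseudocount. The fold changes come from the example response; the cutoff, expression means, and pseudocounts are assumptions.

```python
from math import log2


def log2fc(mean_a, mean_b, pseudocount):
    """Log2 ratio of group means; the pseudocount avoids division by zero."""
    return log2((mean_a + pseudocount) / (mean_b + pseudocount))


def flag_extreme(table, cutoff=10.0):
    """Return genes beyond the cutoff; 10 (about 1,000-fold) is arbitrary."""
    return [gene for gene, fc in table.items() if abs(fc) > cutoff]


reported = {"KCNA5": 24.9, "HSPB7": 24.7, "MYOZ1": 24.3, "HAPLN2": 8.7, "CASQ2": 8.1}
flagged = flag_extreme(reported)
print(flagged)  # ['KCNA5', 'HSPB7', 'MYOZ1']

# Hypothetical gene: mean 3.0 in one group, undetected (0.0) in the other.
print(round(log2fc(3.0, 0.0, pseudocount=1.0), 1))   # 2.0
print(round(log2fc(3.0, 0.0, pseudocount=1e-7), 1))  # 24.8
```

For flagged genes, ask Claude to report the fraction of cells expressing the gene in each group, if your files include it, before treating the fold change as an effect size.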

Ask Claude to show its computational methods

Ask Claude to "show me the code" or "explain your analytical approach" to verify that its statistical methods suit your data type. This builds confidence in the results and helps you explain your analysis to reviewers.
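For pathway enrichment, one standard method to compare against is over-representation analysis: a one-sided hypergeometric test per gene set, followed by Benjamini-Hochberg correction. This is a reference sketch with hypothetical genes and gene sets, not the code Claude ran.

```python
from math import comb


def enrichment_p(universe, gene_set, hits):
    """P(overlap >= observed) when hits are drawn at random from the universe."""
    gene_set, hits = gene_set & universe, hits & universe
    N, K, n = len(universe), len(gene_set), len(hits)
    k = len(gene_set & hits)
    tail = sum(comb(K, i) * comb(N - K, n - i) for i in range(k, min(K, n) + 1))
    return tail / comb(N, n)


def benjamini_hochberg(pvals):
    """Return FDR-adjusted p-values in the original order."""
    m = len(pvals)
    order = sorted(range(m), key=pvals.__getitem__)
    adjusted, running_min = [0.0] * m, 1.0
    # Walk from the largest p-value down, keeping the adjusted values monotone.
    for rank in range(m, 0, -1):
        i = order[rank - 1]
        running_min = min(running_min, pvals[i] * m / rank)
        adjusted[i] = running_min
    return adjusted


# Hypothetical data: 20 tested genes, 5 of them differentially expressed.
universe = {f"G{i}" for i in range(20)}
hits = {f"G{i}" for i in range(5)}
gene_sets = {
    "set_A": {"G0", "G1", "G2", "G3"},
    "set_B": {"G4", "G10", "G11", "G12"},
}
pvals = [enrichment_p(universe, s, hits) for s in gene_sets.values()]
qvals = benjamini_hochberg(pvals)
for name, p, q in zip(gene_sets, pvals, qvals):
    print(f"{name}: p={p:.4f} q={q:.4f}")
# set_A: p=0.0010 q=0.0021
# set_B: p=0.7183 q=0.7183
```

The choice of universe is worth checking in Claude's code: using all genes tested in your cells, rather than the whole genome, avoids inflating enrichment for genes that are simply expressed in liver.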

Continue working in your files

The files Claude creates are fully editable. Download the heatmaps, pathway comparisons, and summary documents to continue working in your preferred tools.

6. Ready to try for yourself?

Whether you're exploring differential expression, validating findings against literature, or designing follow-up experiments, Claude can handle the computational heavy lifting while you focus on the creative work of scientific discovery.