Reconcile headcount

Get the HRIS, the budget, and the GL to agree on who's on the books.

10 min · Finance · Claude Cowork

Set up

Connect your tools

Claude can do more when it works directly with your systems. You control permissions and access.

Add a connector for each tool you want Claude to use.

Gusto: Pull the active roster by cost center, employment type, and start date.
NetSuite: Read payroll postings to the GL by cost center for the period.
Google Drive (optional): Read the approved headcount plan from the FP&A planning folder.

Set your working folder

Drag the files you'll use (the Workday export, the headcount plan, the payroll register, and the cost-center map) into one folder and give Claude access to it in the Claude desktop app. Claude reads from the folder and writes the reconciliation back to it. Create a project from your headcount folder so the cost-center map and FTE-vs-contractor rules stay attached every month.

FY26-Close / Headcount / March
File                              Date            Size
workday-roster-2026-03-31.xlsx    Apr 1, 2026     410 KB
FY26-headcount-plan-v4.xlsx       Feb 11, 2026    88 KB
payroll-register-mar.xlsx         Apr 2, 2026     620 KB
cost-center-map.csv               Jan 5, 2026     6 KB

In Cowork’s chat bar: FY26-Close / Headcount / March

The prompt

Copy this into Claude

Reconcile March headcount across the Workday roster, the FY26 plan, and payroll in the GL. Match by cost center and employee ID, list every difference (unplanned hires, budgeted heads still open, roster entries with no payroll, contractors miscoded as FTE), and write the reconciliation by cost center to the close folder.

Working folder: FY26-Close / Headcount / March

Why this works

Prompt

Say how to match the records. Naming the three sources (HRIS roster, plan, and GL) and adding "by cost center and employee ID" tells Claude exactly how the three tables join.
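
To picture that match, here's a minimal sketch of a three-way join on cost center and employee ID. It isn't how Claude does the work. The column names (cost_center, employee_id), the function name, and the idea that an unfilled plan position has a blank employee ID are all assumptions.

```python
def join_sources(roster, plan, payroll):
    """Record which sources contain each (cost center, employee ID) pair."""
    # Assumption: rows are dicts with hypothetical "cost_center" and
    # "employee_id" columns.
    presence = {}
    sources = (("roster", roster), ("plan", plan), ("payroll", payroll))
    for name, rows in sources:
        for row in rows:
            # Assumption: an unfilled plan position has no employee ID to join on.
            if not row["employee_id"]:
                continue
            key = (row["cost_center"], row["employee_id"])
            # A set collapses repeated payroll postings for the same person.
            presence.setdefault(key, set()).add(name)
    return presence
```

Any key that isn't in all three sources is a difference to explain. Because cost center is part of the key, someone rostered in one cost center and paid from another shows up as two partial matches instead of a clean tie.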

Prompt

List the categories you want. Unplanned hires, open reqs, ghost roster entries (on the roster, no payroll), and miscoded contractors are the four answers your business partners need, so the recon comes back already tagged.
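
Each category boils down to one check. A rough sketch, assuming hypothetical column names and category labels, one plan row per budgeted head, and a contractor_ids set that stands in for your FTE-vs-contractor rules:

```python
def tag_breaks(roster, plan, payroll, contractor_ids):
    """Tag each difference with one of four (hypothetical) category labels."""
    def key(row):
        # Assumption: every source has these two hypothetical columns.
        return (row["cost_center"], row["employee_id"])

    planned = {key(p) for p in plan}
    paid = {key(p) for p in payroll}
    on_roster = {key(r) for r in roster}

    breaks = []
    for r in roster:
        if key(r) not in planned:
            breaks.append((*key(r), "unplanned_hire"))
        if key(r) not in paid:
            breaks.append((*key(r), "no_payroll"))
        # Assumption: contractor_ids comes from your own classification rules.
        if r["employment_type"] == "FTE" and r["employee_id"] in contractor_ids:
            breaks.append((*key(r), "miscoded_contractor"))
    # Assumption: one plan row per budgeted head, ID blank when unfilled.
    for p in plan:
        if key(p) not in on_roster:
            breaks.append((*key(p), "open_req"))
    return breaks
```

One person can carry more than one tag. A new hire who filled a req the plan still lists as blank would appear as both an unplanned hire and an open req, so those pairs are worth a look before you send the list.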

Prompt

Organize output for the reader. Asking for the reconciliation by cost center rolls it up the way budget owners are held accountable, so it's ready to forward.
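
That roll-up is one row per cost center and one column per break category. A minimal sketch, assuming each break is a (cost center, employee ID, category) tuple and using hypothetical category labels:

```python
from collections import Counter

# Assumption: hypothetical labels for the four break categories.
CATEGORIES = ("unplanned_hire", "open_req", "no_payroll", "miscoded_contractor")


def roll_up(breaks):
    """Count breaks per cost center, one column per category."""
    # Assumption: each break is (cost_center, employee_id, category).
    counts = Counter((cc, category) for cc, _, category in breaks)
    centers = sorted({cc for cc, _ in counts})
    # Counter returns 0 for missing keys, so empty cells show as zero.
    return [
        {"cost_center": cc, **{c: counts[cc, c] for c in CATEGORIES}}
        for cc in centers
    ]
```

Cost centers with no breaks don't appear here; add them from the plan if owners should see an explicit all-clear.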

Source

Put reference files in the folder. Your cost-center crosswalk (cost-center-map.csv) handles the cases where the HRIS and the GL use different codes for the same cost center.
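
The crosswalk has to be applied before matching, or a simple code mismatch looks like a missing head. A small sketch, assuming cost-center-map.csv has two columns named hris_code and gl_code (your headers may differ) and that roster rows carry a hypothetical cost_center column:

```python
import csv


def load_crosswalk(lines):
    """Read an open CSV file (or list of lines) into an HRIS-to-GL lookup."""
    # Assumption: hypothetical headers "hris_code" and "gl_code".
    return {row["hris_code"]: row["gl_code"] for row in csv.DictReader(lines)}


def to_gl_codes(roster, crosswalk):
    """Restate roster rows in GL codes; set aside rows with no mapping."""
    mapped, unmapped = [], []
    for row in roster:
        gl_code = crosswalk.get(row["cost_center"])  # hypothetical column
        if gl_code is None:
            unmapped.append(row)
        else:
            # Copy the row so the original export stays unchanged.
            mapped.append({**row, "cost_center": gl_code})
    return mapped, unmapped
```

Keeping unmapped rows in their own list makes a stale map visible instead of letting it inflate the break count.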

Get a better draft

Practice

Ask for cost impact. Adding "show the loaded-cost impact of each break" turns a count of differences into a cost figure leadership reacts to.
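
One simple way to price a break is base salary plus a flat burden rate, spread over twelve months. This sketch assumes that definition of loaded cost; the sign convention, category labels, and sample figures are made up for illustration, so swap in your own assumptions.

```python
from decimal import Decimal

# Assumption: positive means spend above plan, negative means below plan.
SIGN = {"unplanned_hire": 1, "open_req": -1}


def monthly_impact(category, base_salary, burden_rate):
    """Monthly loaded-cost impact versus plan, or None if it needs review."""
    sign = SIGN.get(category)
    if sign is None:
        # Missing payroll or miscoding: impact depends on how it's resolved.
        return None
    # Assumption: loaded cost = annual base * (1 + flat burden rate).
    loaded = base_salary * (1 + burden_rate)
    return (sign * loaded / 12).quantize(Decimal("0.01"))


# Illustrative figures only: 120,000 base with a 25% burden rate.
print(monthly_impact("unplanned_hire", Decimal("120000"), Decimal("0.25")))
# prints 12500.00
```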

Practice

Ask what changed. Add "compare to last month's recon and highlight new breaks" so you're chasing only what moved.
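
The month-over-month comparison is a difference between two break lists. A minimal sketch, assuming each break is a (cost center, employee ID, category) tuple; the function and key names are hypothetical.

```python
from collections import Counter


def compare_months(last_month, this_month):
    """Split breaks into new, cleared, and carried over."""
    # Assumption: breaks are (cost_center, employee_id, category) tuples.
    # Counting duplicates matters: two open reqs with no ID look identical.
    before, after = Counter(last_month), Counter(this_month)
    return {
        "new": list((after - before).elements()),
        "cleared": list((before - after).elements()),
        "carried": list((before & after).elements()),
    }
```

The new list is what you chase; the carried list shows what's aging.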

Make Claude work for you

Tell Claude your own rules for this task, such as your break categories and your loaded-cost assumptions, then save what you've done as a skill of your own. A few minutes of conversation and it runs with your standards from then on.

Make what we've done in this task so far into a skill called /headcount-recon.

Working folder: FY26-Close / Headcount

Review the skill, and save it if Claude hasn't already.

Make it repeatable

Run it on a schedule

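Headcount gets tied out on the same day every close, so it's easy to schedule. Ask Claude to set up a scheduled task, or open Scheduled in the sidebar, and /headcount-recon runs against the newest roster and payroll automatically. The prompt below checks weekly but only runs the recon when a new export has landed.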

Set up a scheduled task for every Monday at 9am: if a new Workday export is in FY26-Close/Headcount, run /headcount-recon on that export, the FY26 plan, and the payroll register, and write the by-cost-center recon there.

Working folder: FY26-Close / Headcount

Scheduled task (active): Headcount reconciliation

Runs /headcount-recon to tie the Workday roster, the FY26 plan, and the payroll register by cost center and writes the categorized break list to the close folder.

Every Monday at 9:00am

To use a folder on your computer during a scheduled task, keep your computer on and awake with the Claude desktop app open so Claude can access it.
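
The "if a new Workday export is in" condition is easiest to trust when the file names carry a date. Here's a sketch of that check, not how the scheduled task is implemented. It assumes exports keep the workday-roster-YYYY-MM-DD.xlsx pattern from the March folder and that you track the date last reconciled; the function name is hypothetical.

```python
import re
from datetime import date
from pathlib import Path

# Assumption: exports keep the workday-roster-YYYY-MM-DD.xlsx naming pattern.
EXPORT_NAME = re.compile(r"workday-roster-(\d{4}-\d{2}-\d{2})\.xlsx")


def newest_unprocessed(paths, last_reconciled):
    """Return the newest export dated after last_reconciled, or None."""
    candidates = []
    for path in map(Path, paths):
        match = EXPORT_NAME.fullmatch(path.name)
        if match:
            export_date = date.fromisoformat(match.group(1))
            if export_date > last_reconciled:
                candidates.append((export_date, path))
    # Tuples compare by date first, so max picks the latest export.
    return max(candidates)[1] if candidates else None
```

Reading the date from the name rather than the file's modified time means re-saving an old export doesn't trigger another run.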

Share with your teammates

Your /headcount-recon skill now carries your cost-center map, your break categories, and your loaded-cost assumptions. Share it so HR, FP&A, and Accounting all reconcile from the same definition of a head.

What changes for the headcount review