Draft the incident postmortem

Timeline, root cause, and action items from the incident channel.

10 min · Engineering · Claude Cowork

Set up

Try a plugin

The Engineering plugin ships with /incident-response and other incident-and-ops skills as a starting point, already structured to walk an incident channel and reconstruct a timeline. If your admin manages plugins and it's not available yet, skip this step. The prompt below works without it.

Engineering: Streamline engineering workflows (standups, code review, architecture decisions, incident response, and technical documentation). Works with your existing tools or standalone.
/incident-response: Run an incident response workflow (triage, communicate, and write the postmortem).
/standup: Generate a standup update from recent activity.

Connect your tools

Claude can do more when it works directly with your systems. You control permissions and access.

Add a connector for each tool you want Claude to use.

Slack: Read the incident channel end to end and pull every timestamp, decision, and status update.
PagerDuty: Pull the alert timeline, who was paged, and when the incident was acknowledged and resolved.
Datadog (optional): Attach the error-rate and latency graphs for the impact window.

Set your working folder

Drag the files you'll use (your postmortem template, the runbook, any log exports or graph screenshots) into one folder and point Claude at it. Claude reads the template from there and writes the draft, the timeline, and the action-item tracker back to it. Create a project from your incidents folder so your template, severity definitions, and blameless-language guide stay attached.

Incidents / 2026-04-22-checkout-5xx
postmortem-template.md · Jan 9, 2026 · 3 KB
checkout-service-logs.txt · Apr 22, 2026 · 1.4 MB
error-rate-graph.png · Apr 22, 2026 · 88 KB

In Cowork’s chat bar: Incidents / 2026-04-22-checkout-5xx

The prompt

Copy this into Claude

From #inc-2026-04-22-checkout-5xx, reconstruct the sequence of events with timestamps, write the customer impact summary, identify the root cause and contributing factors, and draft the postmortem in our template with owners on every action item. Be blameless: describe what the system did, not who made a mistake.

Working folder: Incidents / 2026-04-22-checkout-5xx

Why this works

Prompt: Reconstruct, don't summarize. Asking for the timestamped sequence means the timeline is built from evidence, not memory.

Prompt: Separate root cause from contributing factors. This forces a real causal chain instead of a single line that assigns blame.

Prompt: State the tone you want. Asking for a blameless draft keeps the language on system behavior, so the doc holds up in review.

Source: Provide your template as context. The output drops straight into your sections, your severity scale, and your action-item format.
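
To see what "built from evidence" means in practice, here is a minimal sketch of one way to merge events from several sources into a single timeline. It is an illustration, not how Claude does it. The Event type, the helper names, and the sample events are all hypothetical, and it assumes each export gives ISO 8601 timestamps with a UTC offset.

```python
from dataclasses import dataclass
from datetime import datetime, timezone


@dataclass(frozen=True)
class Event:
    """Hypothetical record shape; not a Slack or PagerDuty schema."""
    at: datetime  # always normalized to UTC
    source: str   # where the evidence came from
    text: str


def parse_event(raw_time: str, source: str, text: str) -> Event:
    """Parse an ISO 8601 timestamp (assumed format) and convert it to UTC."""
    at = datetime.fromisoformat(raw_time)
    if at.tzinfo is None:
        # A timestamp with no offset cannot be ordered safely against other sources.
        raise ValueError(f"timestamp has no UTC offset: {raw_time}")
    return Event(at.astimezone(timezone.utc), source, text)


def build_timeline(*sources: list[Event]) -> list[Event]:
    """Flatten every source into one list, ordered by time."""
    return sorted((e for src in sources for e in src), key=lambda e: e.at)


# Placeholder events, invented for illustration only.
slack = [parse_event("2026-04-22T10:07:00-04:00", "slack", "Incident declared")]
pagerduty = [
    parse_event("2026-04-22T14:03:00+00:00", "pagerduty", "Alert triggered"),
    parse_event("2026-04-22T14:05:00+00:00", "pagerduty", "Acknowledged"),
]
logs = [parse_event("2026-04-22T14:01:00+00:00", "logs", "First 5xx response")]

timeline = build_timeline(slack, pagerduty, logs)
for event in timeline:
    print(f"{event.at:%H:%M} UTC [{event.source}] {event.text}")
```

Two details carry over to reviewing any draft: every entry should name its source, and every time should be in one zone. Here the Slack entry reads 10:07 locally but sorts last, because it is 14:07 UTC.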

Get a better draft

Practice: Add an example to match. Drop a past postmortem you like into the folder, and Claude matches its structure and voice.

Practice: Ask it to flag uncertainty. Add "flag anything you're not confident about" so you know where to look first when you review the draft.
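
Part of that review can be mechanical. The prompt asks for an owner on every action item, and a short script can check that. This sketch assumes a hypothetical format in which action items are checkbox lines ending in "(owner: @name)"; the function name and sample items are invented, so adjust the patterns to your own template.

```python
import re

# Assumed format: "- [ ] Do the thing (owner: @name)". Your template may differ.
ACTION_ITEM = re.compile(r"^\s*- \[[ xX]\] (?P<text>.+)$")
OWNER = re.compile(r"\(owner:\s*@[\w.-]+\)")


def unowned_action_items(draft: str) -> list[str]:
    """Return the text of each action item that has no owner tag."""
    missing = []
    for line in draft.splitlines():
        match = ACTION_ITEM.match(line)
        if match and not OWNER.search(match.group("text")):
            missing.append(match.group("text"))
    return missing


# Placeholder draft, invented for illustration only.
draft = """Action items
- [ ] Add an alert on checkout error rate (owner: @example-owner)
- [ ] Update the rollback runbook
"""

print(unowned_action_items(draft))  # prints ['Update the rollback runbook']
```

An empty result only means every item names someone. Whether that is the right owner is still a question for the review.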

Make Claude work for you

A plugin skill is a starting point. Customize it with your own practices and expertise, or save what you've done as a skill of your own. A few minutes of conversation and it runs with your standards from then on.

Make what we've done in this task so far into a skill, or edit the /incident-response skill with my feedback.

Working folder: Incidents

Make it repeatable

Run it when the incident closes

The draft should exist before the review meeting is scheduled. Ask Claude to set up a scheduled task, or open Scheduled in the sidebar. On each run, the customized skill checks for resolved incidents and writes the first draft into the matching folder.

Set up a scheduled task for every weekday at 6pm: check PagerDuty for incidents resolved in the last 24 hours, run /incident-response on each one, and write the draft to Incidents/<incident-id>/incident-response-draft.md.

Incidents
Scheduled taskActive
Postmortem first draft

Daily at 6pm, finds incidents resolved in the last 24h, runs /incident-response against the channel and timeline, and writes the draft to the incident folder.

Every weekdays at 6:00pmOpen in Claude
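
The selection rule is worth a check, because a weekday schedule with a 24-hour lookback has a gap: Monday's run only reaches back to Sunday at 6pm. The sketch below compares that window with one that starts at the previous weekday run. It models the date logic only and does not call PagerDuty. The helper names and incident IDs are hypothetical, and it assumes all times are in UTC.

```python
from datetime import datetime, timedelta, timezone
from pathlib import PurePosixPath


def draft_path(incident_id: str) -> PurePosixPath:
    """Build the output path named in the scheduled-task prompt."""
    return PurePosixPath("Incidents") / incident_id / "incident-response-draft.md"


def resolved_between(incidents: dict[str, datetime], start: datetime, end: datetime) -> list[str]:
    """Return IDs resolved after start and no later than end."""
    return [iid for iid, resolved in incidents.items() if start < resolved <= end]


def previous_weekday_run(run: datetime) -> datetime:
    """Step back one day at a time, skipping Saturday (5) and Sunday (6)."""
    prev = run - timedelta(days=1)
    while prev.weekday() >= 5:
        prev -= timedelta(days=1)
    return prev


# Hypothetical incidents mapped to resolution times (assumed UTC).
incidents = {
    "example-saturday": datetime(2026, 4, 25, 9, 0, tzinfo=timezone.utc),
    "example-monday": datetime(2026, 4, 27, 11, 0, tzinfo=timezone.utc),
}
monday_run = datetime(2026, 4, 27, 18, 0, tzinfo=timezone.utc)

last_24h = resolved_between(incidents, monday_run - timedelta(hours=24), monday_run)
since_last_run = resolved_between(incidents, previous_weekday_run(monday_run), monday_run)

print(last_24h)        # prints ['example-monday']
print(since_last_run)  # prints ['example-saturday', 'example-monday']
for incident_id in since_last_run:
    print(draft_path(incident_id))
```

If your incidents can resolve over a weekend, consider changing "in the last 24 hours" to "since the previous weekday at 6pm" in the prompt, or running the task every day.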

Share with your teammates

Your customized /incident-response now carries your template, your severity definitions, and your blameless-language rules. Share it so every on-call engineer writes the doc the same way, and the review meeting starts at "is this right?" instead of "who's writing this up?"

What changes for incident review