Legal research

A structured memo with citations, not a list of links.

10 min · Legal · Claude Cowork

Set up

Try a plugin

Start with the Litigation Legal plugin, one of twelve practice-area plugins for legal teams. Its drafting skills, like /brief-section-drafter, tag every citation with the research source it came from and mark anything drawn from model knowledge alone as [verify], so you know what to confirm before anyone relies on the memo. Later on this page you'll save the way you run this memo as your own /research-memo skill. If your admin manages plugins and this one isn't available yet, skip this step. The prompt below works without it.
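
Because [verify] is a literal tag, you can pull every flagged line into a review checklist. Here is a minimal sketch in Python, assuming the memo has been exported to plain text. The function name and the sample memo are hypothetical, not the plugin's actual output.

```python
# Hypothetical sample.
SAMPLE_MEMO = """\
Proposition A.
Proposition B. [verify]
Proposition C.
"""


def find_verify_flags(memo_text: str) -> list[tuple[int, str]]:
    """Return (line number, text) for each line that carries a [verify] tag."""
    return [
        (number, line.strip())
        for number, line in enumerate(memo_text.splitlines(), start=1)
        if "[verify]" in line
    ]


for number, line in find_verify_flags(SAMPLE_MEMO):
    print(f"line {number}: {line}")  # line 2: Proposition B. [verify]
```

An empty list only means nothing was tagged. The sourced citations still need a lawyer's read.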

Litigation Legal
Manages the litigation portfolio (matters, deadlines, holds, demands, outside counsel) and does the work: claim charts (patent and civil), chronologies, depo prep, privilege logs, brief drafting. Adapts to how you work litigation: in-house, firm, or solo.

/brief-section-drafter
Draft a brief section in house style, consistent with the case theory: every fact cited, every case checked, every argument tied to the theory.

/chronology
Build or update a chronology from declared document sources and uploads, with dated events extracted, de-duped, and tagged by significance per the matter theory.

/cold-start-interview
House cold-start for the litigation plugin: branches by role (in-house, firm associate, solo) and side (plaintiff, defense, both), captures risk calibration, landscape, and house style, and writes the practice profile.

Connect your tools

Claude does more of the work when it connects directly to your systems: it can search for authority, pull prior memos, and save the finished draft. You control permissions and access.

Add a connector for each tool you want Claude to use.

CoCounsel Legal (Thomson Reuters)
Surface relevant case law and regulatory guidance from authoritative content so every citation is verifiable.

Microsoft 365
The memo lands as a Word doc in your house format and saves to SharePoint, not a chat reply you reformat.

iManage
Pull prior memos on the same question from the matter workspace so the answer builds on what the team already knows.

Set the working folder

Put the research request, the relevant facts, and a prior memo in your house format into one folder on your machine. Then, in the Claude desktop app, click + Add folder and select it. Claude reads from the folder and writes the memo back to it. Save it as a project so your memo format, instructions, and memory stay attached for the next question.

Research / Acme-Indemnification-Q
research-request-and-facts.docx · May 12, 2026 · 24 KB
memo-template-house-format.docx · Jan 8, 2026 · 38 KB

In Cowork’s chat bar: Research / Acme-Indemnification-Q
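
If your team sets up many of these folders, a quick check can confirm the inputs are in place before you run the prompt. This is a minimal sketch, assuming the two file names from the example folder. The missing_inputs helper is hypothetical and is not part of Claude or the plugin.

```python
import tempfile
from pathlib import Path

# File names taken from the example folder; swap in your own conventions.
EXPECTED = (
    "research-request-and-facts.docx",
    "memo-template-house-format.docx",
)


def missing_inputs(folder: Path) -> list[str]:
    """Hypothetical helper: list the expected files that are not in the folder."""
    return [name for name in EXPECTED if not (folder / name).is_file()]


# Demo in a throwaway directory that holds only the request file.
with tempfile.TemporaryDirectory() as tmp:
    folder = Path(tmp) / "Research" / "Acme-Indemnification-Q"
    folder.mkdir(parents=True)
    (folder / EXPECTED[0]).touch()
    print(missing_inputs(folder))  # ['memo-template-house-format.docx']
```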

The prompt

Copy this into Claude

Research this question. Surface the relevant case law and regulatory guidance via Thomson Reuters and draft a research memo: question presented, short answer, the discussion grouped by authority, and a list of open issues. Cite every proposition to the source you relied on.

Why this works

Prompt

Name the source. "Via Thomson Reuters" routes the search to authoritative content, so the citations are verifiable rather than merely plausible.

Prompt

Dictate the structure. Your readers expect question presented, short answer, discussion, and open issues, in that order, so you edit the draft instead of rewriting it.

Prompt

Require a citation for every proposition. This forces the memo to show its work, so you can spot an unsupported sentence at a glance.

Source

Let the working folder supply the facts. The request and the relevant facts sit in the folder, so the memo applies the law to your situation rather than restating it in the abstract.
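
A fixed structure and a citation per proposition also make the draft easy to check mechanically. The sketch below tests both, under a few assumptions of its own: the memo is plain text, each section heading sits on its own line, authority subheadings end with a colon, each proposition takes one line, and citations look like [source: ...]. The review_memo function and the sample text are hypothetical.

```python
import re

# Section order from the prompt.
SECTIONS = ["question presented", "short answer", "discussion", "open issues"]
# Assumed citation format; adjust to your house citation style.
CITATION = re.compile(r"\[source: [^\]]+\]")


def review_memo(text: str) -> tuple[bool, list[str]]:
    """Return (all sections present in order, uncited discussion lines)."""
    found: list[str] = []
    uncited: list[str] = []
    current = None
    for raw in text.splitlines():
        line = raw.strip()
        if line.lower() in SECTIONS:
            current = line.lower()
            found.append(current)
        elif current == "discussion" and line and not line.endswith(":"):
            # Blank lines and subheadings (assumed to end in ":") are skipped.
            if not CITATION.search(line):
                uncited.append(line)
    return found == SECTIONS, uncited


# Hypothetical memo with one unsupported proposition.
DRAFT = """\
Question presented
Placeholder question.
Short answer
Placeholder answer.
Discussion
Authority one:
Proposition A. [source: placeholder-1]
Proposition B.
Open issues
Placeholder issue.
"""

print(review_memo(DRAFT))  # (True, ['Proposition B.'])
```

The check finds missing citations, not wrong ones. Whether a source actually supports its proposition is still a judgment call for the reviewer.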

Get a better draft

Practice

Add an example to match. Drop a memo you like into the folder and Claude matches your structure, citation style, and voice.

Practice

Ask it to flag uncertainty. Add "flag anything you're not confident about" so you know where to look first when you review the draft.

Make Claude work for you

The plugin is a starting point. Save the way you just ran this memo as a skill of your own, with your practices and expertise built in. It takes a few minutes of conversation, and the skill applies your standards from then on.

Make what we've done in this task so far into a skill called /research-memo, with my house format, citation style, and jurisdictions built in.

Make it repeatable

Run it on every new question

A research request lands in the intake folder, the cited first draft should already be writing. Ask Claude to set up a scheduled task, or open Scheduled in the sidebar, and the customized skill runs whenever a new request is added.

Set up a scheduled task for weekdays at 9am: check Research/Intake for new requests and run /research-memo on each one, saving the memo to a subfolder named for the question.

Scheduled task · Active
First-draft research memo

Runs /research-memo on every new request in Research/Intake and saves the cited memo to a subfolder named for the question.

Every weekday at 9am
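
The task has to decide which requests count as new. One simple rule is sketched here: a request is new if no subfolder named for it exists yet. This is an illustration, not how Claude's scheduler works internally. It assumes requests are .docx files named for the question and that memo subfolders sit under Research. The pending_requests function and the Example-New-Q file are hypothetical.

```python
import tempfile
from datetime import date
from pathlib import Path


def pending_requests(research: Path, today: date) -> list[Path]:
    """Hypothetical helper: intake files with no memo subfolder yet, weekdays only."""
    if today.weekday() >= 5:  # 5 = Saturday, 6 = Sunday
        return []
    intake = research / "Intake"
    # Assumption: the memo subfolder shares the request file's name (minus extension).
    return sorted(
        request
        for request in intake.glob("*.docx")
        if not (research / request.stem).is_dir()
    )


# Demo: one request already has a subfolder, the other (hypothetical) does not.
with tempfile.TemporaryDirectory() as tmp:
    research = Path(tmp) / "Research"
    (research / "Intake").mkdir(parents=True)
    (research / "Intake" / "Acme-Indemnification-Q.docx").touch()
    (research / "Intake" / "Example-New-Q.docx").touch()
    (research / "Acme-Indemnification-Q").mkdir()

    tuesday = date(2026, 5, 12)
    print([p.name for p in pending_requests(research, tuesday)])  # ['Example-New-Q.docx']
```

Using the subfolder as the "done" marker means a second run skips requests that already have one, with no separate log to maintain.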

Share with your teammates

Your /research-memo skill now carries your house format, your citation style, and your jurisdictions. Share it so every memo the team produces reads the same way, and the requester gets a consistent first draft no matter who picks it up.

Going forward