Log sales calls to your CRM

Claude in Chrome can read your calendar, match attendees to Salesforce contacts, and draft activity logs for each call. You add notes and approve before anything gets created.

10 min · Sales · Claude in Chrome

1. Describe the task

Claude reads your Google Calendar, finds each meeting's attendees in Salesforce, and drafts activity logs. You provide notes on what was discussed and review everything before Claude creates the records.

This works for logging a single day or catching up on a backlog. Claude handles the cross-referencing and formatting; you add the context that makes the logs useful. Start with a prompt like this:

Log my calls from today in Salesforce.

Steps:

  1. Go to my Google Calendar and find today's external meetings (skip internal)
  2. For each meeting, look up the attendees in Salesforce
  3. Create an activity log for each call—I'll provide a quick summary of what was discussed
  4. Format each log with next steps included

Do not submit. Show me everything for review before saving to Salesforce.
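
Claude carries out this prompt in the browser, so you don't write any code. If it helps to see the logic of the first two steps spelled out, here is a minimal sketch, assuming that "external" means at least one attendee is outside your company's email domain and that contacts are matched by email address. The domain, the `Meeting` and `triage` names, and every address except alex@newco.io are hypothetical.

```python
from dataclasses import dataclass

# Assumption: your company's email domain (hypothetical value).
INTERNAL_DOMAIN = "mycompany.example"


@dataclass
class Meeting:
    """Hypothetical stand-in for a calendar event."""
    title: str
    attendees: list


def triage(meetings, contacts):
    """Return (title, matched names, status) for each external meeting.

    `contacts` is a hypothetical lookup from lowercase email to contact name.
    """
    rows = []
    for meeting in meetings:
        emails = [e.lower() for e in meeting.attendees]
        # Keep only attendees whose domain differs from the internal one.
        guests = [e for e in emails if e.rsplit("@", 1)[-1] != INTERNAL_DOMAIN]
        if not guests:
            continue  # Internal meeting: skip it.
        matched = [contacts[e] for e in guests if e in contacts]
        # Assumption: any unmatched guest means the call needs your input.
        status = "Ready to log" if len(matched) == len(guests) else "Needs input"
        rows.append((meeting.title, matched, status))
    return rows


meetings = [
    Meeting("Intro call - Acme Corp", ["me@mycompany.example", "sarah@acme.example"]),
    Meeting("Team standup", ["me@mycompany.example", "pat@mycompany.example"]),
    Meeting("Discovery - NewCo", ["me@mycompany.example", "alex@newco.io"]),
]
contacts = {"sarah@acme.example": "Sarah Chen"}

for row in triage(meetings, contacts):
    print(row)
```

If your team uses more than one email domain, say so in the prompt so that internal meetings aren't mistaken for customer calls.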

2. Give Claude context

Claude uses browser use to work across your calendar and CRM through your existing browser sessions. If you're logged into Google Calendar and Salesforce, Claude can read your meetings, look up contacts, and create activity records. No API configuration or IT tickets required.

Required context

Log into Google Calendar and Salesforce in Chrome before starting. Claude navigates between them using your existing sessions.

3. What Claude creates

Claude shows what it found on your calendar, matches attendees to Salesforce contacts, and drafts activity logs for your review.

External Meetings Today

5 found. Here's the status:

9:00 AM — Intro call - Acme Corp
- Salesforce match: Sarah Chen (VP Ops)
- Status: Ready to log

10:30 AM — Demo - TechStart
- Salesforce match: Marcus Johnson
- Status: Ready to log

1:00 PM — Follow-up - Blue Sky
- Salesforce match: Rachel Torres
- Status: Ready to log

2:30 PM — Pricing - Orion Systems
- Salesforce match: James Park
- Status: Ready to log

4:00 PM — Discovery - NewCo
- Salesforce match: No match found
- Status: Needs input

Ready to Log (4 calls)

Give me a quick summary for each and I'll format the activity log.

1. Acme Corp — Sarah Chen

You: "Good discovery call. Evaluating us vs Competitor X. Pain point is reporting—current tool takes 2 hours for what should take 5 minutes. Decision by end of Q1. Next step is technical demo with ops team."

Draft Activity Log:
- Subject: Discovery Call - Acme Corp
- Type: Call
- Related To: Acme Corp - New Business

Description:

Discovery call with Sarah Chen (VP Operations).

Discussion:
- Evaluating our solution against Competitor X
- Primary pain point: reporting inefficiency (2 hours for reports that should take 5 minutes)
- Decision timeline: End of Q1

Next Steps:
- Schedule technical demo with operations team
- Send competitive comparison materials

Needs Your Input

5. NewCo Discovery

No contact found matching the attendee email (alex@newco.io).

Options:
- Create a new contact record
- Log the activity against the Account only
- Skip this one

Once you confirm and give me the remaining summaries, I'll show the complete batch for final review.
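
The Acme Corp draft follows a fixed layout: a few header fields, a one-line description, discussion points, and next steps. A minimal sketch of that layout as a template, assuming your notes have already been split into points; the function and parameter names are hypothetical, and the function only builds text for review without saving anything to Salesforce.

```python
def draft_activity_log(subject, related_to, intro, discussion, next_steps):
    """Hypothetical helper: build the text of a draft call log for review."""
    # Assumption: the prompt asks for next steps, so an empty list is an error.
    if not next_steps:
        raise ValueError("Each log needs at least one next step")
    lines = [
        "Draft Activity Log:",
        f"- Subject: {subject}",
        "- Type: Call",
        f"- Related To: {related_to}",
        "",
        "Description:",
        "",
        intro,
        "",
        "Discussion:",
        *[f"- {point}" for point in discussion],  # One bullet per point.
        "",
        "Next Steps:",
        *[f"- {step}" for step in next_steps],  # One bullet per step.
    ]
    return "\n".join(lines)


draft = draft_activity_log(
    subject="Discovery Call - Acme Corp",
    related_to="Acme Corp - New Business",
    intro="Discovery call with Sarah Chen (VP Operations).",
    discussion=["Decision timeline: End of Q1"],
    next_steps=["Schedule technical demo with operations team"],
)
print(draft)
```

Keeping every log in the same shape makes a batch faster to review, because the next steps are always in the same place.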

4. Follow-up prompts

Continue the conversation with Claude to refine, expand, or explore further.

Update opportunity stages

While logging activities, update the opportunity records based on what you learned.

For Acme Corp, move the opportunity to "Demo Scheduled" and update the close date to end of Q1. Add Competitor X to the competitors field.

Catch up on the week

Process multiple days of calls at once before a pipeline review.

I've fallen behind on logging. Can you do this for all my external meetings from the past week? I'll review everything before our Monday pipeline meeting.
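
"The past week" can be read more than one way, so it can help to be explicit about the window. A minimal sketch, assuming it means the seven days ending today and that calls you already logged should be skipped; the `backlog` function, meeting IDs, and dates are hypothetical.

```python
from collections import defaultdict
from datetime import date, timedelta


def backlog(meetings, logged_ids, today):
    """Hypothetical helper: group unlogged meetings from the past week by day."""
    # Assumption: a seven-day window that includes today.
    start = today - timedelta(days=6)
    by_day = defaultdict(list)
    for meeting_id, day, title in meetings:
        # Skip meetings outside the window and ones that already have a log.
        if start <= day <= today and meeting_id not in logged_ids:
            by_day[day].append(title)
    return dict(sorted(by_day.items()))  # Oldest day first.


# Hypothetical data: (id, date, title).
meetings = [
    ("m1", date(2025, 1, 3), "Intro call - Acme Corp"),
    ("m2", date(2025, 1, 8), "Demo - TechStart"),
    ("m3", date(2025, 1, 6), "Follow-up - Blue Sky"),
    ("m4", date(2025, 1, 9), "Pricing - Orion Systems"),
]
pending = backlog(meetings, logged_ids={"m4"}, today=date(2025, 1, 10))
for day, titles in pending.items():
    print(day, titles)
```

If some of the week's calls are already in Salesforce, tell Claude to skip them so you don't end up with duplicate activities.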

Create missing contacts

Add new contacts when attendees don't exist in Salesforce yet. Claude can create them and link the activity in one step.

Go ahead and create a contact for Alex at NewCo. His title is Director of Partnerships—you can pull the rest from his email signature in the calendar invite. Then log the activity against that new record.

5. Tricks, tips, and troubleshooting

Drag Calendar and Salesforce into the same tab group

For cross-app workflows, drag both Google Calendar and Salesforce into Claude's tab group. The group highlights the tabs Claude can access, so Claude can read calendar attendees and look up Salesforce contacts without you switching tabs.

Before visiting a new site, Claude asks for permission. You can grant site-level permissions for websites you trust, which lets Claude work on those specific domains without repeated approvals.

Permissions before taking actions

Before clicking "send," "publish," "post," "submit," or similar action buttons, Claude asks for approval. This includes sending emails, posting to social media, submitting forms, and messaging others on your behalf.

Save your workflow as a shortcut

Once you have an activity log format that works, save the prompt as a shortcut by clicking the shortcut icon below a successful prompt. You can schedule when the workflow runs next, or trigger it manually by typing "/" and selecting the shortcut.

6. Ready to try for yourself?

Claude in Chrome is available to all users on paid plans. Install the extension, log into Google Calendar and Salesforce, and ask Claude to log today's calls. It works with your existing browser sessions, so there are no integrations to configure.
