Map your lit review mid-conversation to surface the underlying debate

Claude reads your stack of papers and draws the argument structure inline: clusters by claim, tension lines where camps disagree, and blind spots per group. The result is a reading of the debate you can test against your own as you work through the set.

15 min · Research · Claude

1. Describe the task

You've read the papers. Each made sense on its own. What gets hard around paper twelve is holding the shape of the whole literature in your head: which papers build on each other, which are in tension, and what each camp takes for granted. Claude can draw that shape inline as you work through the set: clusters by claim, tension lines where camps disagree, and a panel per cluster on what it's missing. The map is one reading of the debate, something to check against your own sense of where the papers sit. Where you'd cluster differently is often where your own argument starts taking shape.
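
If it helps to picture what a map like this holds, it can be thought of as a small graph: clusters are nodes, tension lines are edges. Here is a minimal sketch under that assumption. The class names, fields, camps, and paper IDs are all hypothetical, and this is not how Claude represents the map internally.

```python
from dataclasses import dataclass, field


@dataclass
class Cluster:
    """Hypothetical node: one camp, defined by its claim rather than its topic."""
    claim: str
    papers: set[str]
    blind_spots: list[str] = field(default_factory=list)


@dataclass
class ArgumentMap:
    """Hypothetical container: camps plus undirected tension lines."""
    clusters: dict[str, Cluster]
    tensions: set[frozenset[str]]  # each entry is an unordered pair of camp names

    def opponents(self, name: str) -> list[str]:
        """Return the camps that share a tension line with `name`."""
        return sorted(
            other
            for pair in self.tensions
            if name in pair
            for other in pair - {name}
        )


# Placeholder content, not real papers or claims.
debate = ArgumentMap(
    clusters={
        "camp_a": Cluster("claim A", {"P1", "P2"}, ["gap A"]),
        "camp_b": Cluster("claim B", {"P3"}),
        "camp_c": Cluster("claim C", {"P4"}),
    },
    tensions={frozenset({"camp_a", "camp_b"}), frozenset({"camp_a", "camp_c"})},
)

print(debate.opponents("camp_a"))  # ['camp_b', 'camp_c']
```

Storing each tension as an unordered pair reflects that a disagreement belongs to both camps at once.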

Here a grad student has read twenty papers on AI in K-12 and lost the thread. Claude draws five argument clusters with tension lines between them, and the blind-spot panels give the student something to check against their own sense of the literature.

I've read 20 papers on AI in K-12 and I've lost the thread. Can you map out who's actually agreeing with who and where the real disagreements are? I can't tell anymore which papers are building on each other and which are talking past each other. If I click into a group, give me the short version of what they've got and what they're missing.

2. Give Claude context

Attach the papers or your notes. The more of each paper Claude can see (abstract, claims, who's cited), the more the map reflects what's actually there rather than a generic reading of the field.

Required context

Papers or a consolidated notes file.

Paper notes (PDF)

3. What Claude creates

Claude clusters by argument, so the map is a picture of the debate, not a keyword tree. The blind-spot section in each cluster panel is Claude's reading of what that camp consistently undertheorizes, the kind of gap you stop seeing once you're inside a literature. Treat the map as a position to check: where it matches your sense of the field, you've confirmed something; where it doesn't, you've found either a place you're wrong or the beginning of your own reading.

Claude's response with an argument map of the literature: five clusters (AI literacy, AI-powered pedagogy, Student agency, Assessment & analytics, and Critical & equity) connected by tension lines, with an expanded panel for AI-powered pedagogy listing its core claim, key voices, what they agree on, and blind spots.
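
The difference between a keyword tree and an argument map comes down to what you group on. This small sketch groups the same four papers two ways. The camp names come from the example map; the paper IDs, topics, and camp assignments are made up, and the hard part (deciding which camp a paper argues for) is assumed to be done already.

```python
from collections import defaultdict

# Hypothetical papers; topic and camp labels are assigned by hand.
papers = [
    {"id": "P1", "topic": "assessment", "camp": "Assessment & analytics"},
    {"id": "P2", "topic": "assessment", "camp": "Critical & equity"},
    {"id": "P3", "topic": "tutoring", "camp": "AI-powered pedagogy"},
    {"id": "P4", "topic": "tutoring", "camp": "Critical & equity"},
]


def group_by(items: list[dict], key: str) -> dict[str, list[str]]:
    """Collect paper IDs under each distinct value of `key`."""
    groups = defaultdict(list)
    for item in items:
        groups[item[key]].append(item["id"])
    return dict(groups)


by_topic = group_by(papers, "topic")  # the keyword-tree view
by_camp = group_by(papers, "camp")    # the argument view

print(by_topic["assessment"])        # ['P1', 'P2']
print(by_camp["Critical & equity"])  # ['P2', 'P4']
```

Grouped by topic, P1 and P2 look like neighbors. Grouped by camp, they separate, and P2 lines up with P4 even though the two cover different subjects.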

4. Follow-up prompts

Continue the conversation with Claude to refine, expand, or explore further.

Click an element in the map to go deeper

Click any element in the map and Claude expands it: the map stays in place and the detail opens beneath it. Here, clicking a tension line surfaces which papers are involved.

Walk me through the assessment-vs-surveillance tension: which specific claims does the critical camp push back on, and do the analytics papers engage or talk past it?
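
One rough way to spot-check "engage or talk past" yourself is to look at who cites whom across the two camps. This is a sketch assuming citation is a loose proxy for engagement, which it isn't always; the paper IDs and citation links are hypothetical, and this is not Claude's method.

```python
# Hypothetical camp labels and citation links, for illustration only.
camp = {"A1": "analytics", "A2": "analytics", "C1": "critical", "C2": "critical"}
cites = {
    "A1": {"A2"},
    "A2": {"C1"},
    "C1": {"A1", "A2"},
    "C2": {"A1", "C1"},
}


def cross_citations(src: str, dst: str) -> list[tuple[str, str]]:
    """List (citing, cited) pairs that run from camp `src` to camp `dst`."""
    return sorted(
        (paper, cited)
        for paper, refs in cites.items()
        if camp[paper] == src
        for cited in refs
        if camp.get(cited) == dst
    )


print(len(cross_citations("critical", "analytics")))  # 3
print(cross_citations("analytics", "critical"))       # [('A2', 'C1')]
```

A lopsided count like this one suggests where to look, but you still have to read the citing passages to know whether they answer the critique or just name it.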

Ask Claude to write up what the map showed

Claude drafts the lit review section using the map as the outline (one paragraph per cluster, one per tension line), and you edit from there.

Draft the "state of the debate" section for my lit review from this map. One paragraph per cluster, then one per tension line.
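
The map fixes the skeleton of that draft: the number of paragraphs is the number of clusters plus the number of tension lines. A minimal sketch, using the five cluster names from the example map and assuming the assessment-vs-surveillance tension runs between the analytics and critical camps; the helper name is hypothetical.

```python
clusters = [
    "AI literacy",
    "AI-powered pedagogy",
    "Student agency",
    "Assessment & analytics",
    "Critical & equity",
]
# Assumption: only one tension line is listed; a real map may have more.
tensions = [("Assessment & analytics", "Critical & equity")]


def outline(clusters: list[str], tensions: list[tuple[str, str]]) -> list[str]:
    """Hypothetical helper: one slot per cluster, then one per tension line."""
    slots = [f"Cluster: {name}" for name in clusters]
    slots += [f"Tension: {a} vs. {b}" for a, b in tensions]
    return slots


plan = outline(clusters, tensions)
for slot in plan:
    print(slot)
```

Putting clusters first means each camp is introduced before it shows up in a disagreement.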

Tell Claude where you'd draw it differently and it redraws

Point to a boundary you'd move and Claude redraws the map around your correction.

I think the Williamson paper belongs between the analytics and critical camps, not inside analytics. Redraw with it as a bridge and show me what changes about the tension lines.
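
One way to think about a bridge is a paper that belongs to both camps instead of one. This sketch assumes that reading and shows what happens to the analytics-critical tension when Williamson moves; the other paper IDs and the helper are hypothetical.

```python
# Each paper maps to the set of camps it belongs to. A1 and C1 are placeholders.
membership = {
    "Williamson": {"analytics"},
    "A1": {"analytics"},
    "C1": {"critical"},
}


def describe_tension(members: dict[str, set[str]], a: str, b: str) -> dict[str, list[str]]:
    """Hypothetical helper: split papers into side a, side b, and bridges."""
    return {
        a: sorted(p for p, c in members.items() if a in c and b not in c),
        b: sorted(p for p, c in members.items() if b in c and a not in c),
        "bridge": sorted(p for p, c in members.items() if {a, b} <= c),
    }


before = describe_tension(membership, "analytics", "critical")

# Assumption: a bridge is modeled as membership in both camps.
redrawn = {**membership, "Williamson": {"analytics", "critical"}}
after = describe_tension(redrawn, "analytics", "critical")

print(before["analytics"])  # ['A1', 'Williamson']
print(after["bridge"])      # ['Williamson']
```

Building a new dictionary instead of editing the old one keeps both versions around, so you can compare before and after.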

5. Tricks, tips, and troubleshooting

How you word your prompt shapes what you get

Asking "who's actually agreeing with who and where the real disagreements are" tells Claude to cluster by argument, and that's what produces tension lines. A plain "organize these papers" tends to produce a topic tree instead of a map of the debate. Papers on the same subject can sit in opposite camps, and that's what you want to see.

Check the visual against your own understanding

The clusters are Claude's interpretation. If a paper you'd call a bridge ended up firmly in one camp, say so and watch the map adjust. Pay attention to where you disagree: either Claude's read is sharper than yours, or yours is sharper than Claude's, and the second case is an insight you can write up.
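
To make that check systematic, you could jot down your own grouping and compare it pair by pair: for any two papers, did both readings put them together or apart? A minimal sketch with hypothetical paper IDs and labels; the helper is illustrative, not a Claude feature.

```python
from itertools import combinations

# Hypothetical groupings; your labels don't need to match Claude's.
claude_map = {"P1": "analytics", "P2": "analytics", "P3": "critical", "P4": "critical"}
my_map = {"P1": "measurement", "P2": "bridge", "P3": "skeptics", "P4": "skeptics"}


def disagreements(a: dict[str, str], b: dict[str, str]) -> list[tuple[str, str]]:
    """Return paper pairs grouped together in one map but apart in the other."""
    shared = sorted(a.keys() & b.keys())  # only papers present in both maps
    return [
        (p, q)
        for p, q in combinations(shared, 2)
        if (a[p] == a[q]) != (b[p] == b[q])
    ]


print(disagreements(claude_map, my_map))  # [('P1', 'P2')]
```

Comparing pairs rather than labels means renaming a camp doesn't count as a disagreement; only moving a boundary does.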

What to do with the visual next

Ask Claude to turn the map into an artifact to keep it live: add a paper next week and redraw without re-uploading the rest. Or ask Claude to write the "state of the debate" section from the clusters. The map is an outline you've tested; the paragraphs come from what it shows.

6. Ready to try for yourself?

Try it on a literature that's stopped making sense as a whole: attach what you have and ask Claude to map the camps. Hover over the map for the option to copy it as an image, or ask Claude to turn it into an artifact if you want to keep iterating across the review.