Map your understanding and build lessons from the gaps

Claude Opus 5.5 traces your confusion to its source. It maps what you already understand, finds the specific misconception underneath, and builds personalized learning experiences around it.

20 min · Personal · Claude

1. Describe the task

Opus 5.5 maps what you already understand before trying to explain anything. It asks diagnostic questions, finds the specific point where your reasoning breaks, and builds the explanation from that gap.

From a single conversation, it produces three artifacts: an interactive lesson built around your misconception, a workbook that applies the concept to your own data, and a concept map that links it to the ideas you'll meet next. Describe the concept you're stuck on and what you do understand. The prompt below does three things worth copying: it pins down the exact step where understanding breaks, it says what a good explanation would let you do afterward, and it attaches the data the workbook will be built from.

I keep running into “Bayesian reasoning” in things I read—essays, podcasts, even conversations at work. People say “update your priors” or “you’re ignoring the base rate” and I nod along, but I can’t actually follow the logic when it gets specific. I understand basic probability fine. I can calculate odds, I know what a conditional probability is in the abstract. But when someone explains why a 99% accurate test doesn’t mean a 99% chance you’re sick, I lose the thread halfway through.

Help me understand this. A good explanation is one I could redo with different numbers on my own, so check my reasoning as we go and I’ll tell you what lands and what doesn’t. Then build me an interactive lesson, a workbook I can use to audit which signals in my hiring pipeline actually predict success, and a concept map connecting it to what I’ll encounter next. I’ve attached our hiring pipeline export, applications through 12-month retention, so you can work from our real numbers.

2. Give Claude context

The diagnostic works from conversation alone. Files come in only when you want the workbook built from your own numbers.

Required context

  • No files needed for the diagnostic itself. If you want a personalized workbook, attach a CSV or XLSX export of your data, the way the example prompt attaches a hiring pipeline export that runs from applications through 12-month retention. Opus 5.5 scans across the full dataset and builds the analysis around your actual figures.

Optional context

  • Your screening or pipeline data: a CSV or XLSX file with candidate records, interview scores, hiring decisions, and outcomes, or any data where you use a signal to screen or sort a population.
  • Extended Thinking: this gives Opus 5.5 space to reason step by step before responding. Finding a hidden misconception means working carefully through what you already know, so the extra reasoning makes the diagnostic more precise. You can also see Claude's thinking as it works through the problem.

3. What Claude creates

Claude asks diagnostic questions first, probing what you know until it identifies the specific misconception. Then it rebuilds the explanation from that gap and produces all three artifacts. Opus 5.5 stays on task through the entire sequence, and the explanation, lesson, workbook, and concept map share a consistent voice pitched to your actual level of understanding.

Let me figure out where your understanding is solid and where it breaks.

You said you understand basic probability and conditional probability in the abstract. Quick scenario: a disease affects 1 in 1,000 people. A test is 99% accurate. You test positive. What's the probability you actually have the disease?

[After your response]

You said about 99%. That's the exact misconception I was looking for.

The answer is about 9%. Imagine testing 1,000 people. One has the disease, and the test catches them. But of the 999 healthy people, 1% get false positives. That's about 10 people. So you have 11 positive results, and only 1 is actually sick.
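To redo this with different numbers, here is a minimal sketch of the same calculation. It assumes "99% accurate" means the test catches 99% of sick people (sensitivity) and clears 99% of healthy people (specificity). The function name `posterior` and the 10% comparison case are hypothetical, chosen for illustration.

```python
def posterior(base_rate: float, sensitivity: float, specificity: float) -> float:
    """Return P(disease | positive test). Hypothetical helper for illustration."""
    # Share of the population that is sick and tests positive.
    true_positives = base_rate * sensitivity
    # Share of the population that is healthy but tests positive anyway.
    false_positives = (1 - base_rate) * (1 - specificity)
    # Of everyone who tests positive, the fraction who are actually sick.
    return true_positives / (true_positives + false_positives)


# Assumption: "99% accurate" means sensitivity = specificity = 0.99.
print(f"{posterior(0.001, 0.99, 0.99):.1%}")  # 9.0%
# Same test, hypothetical disease affecting 1 in 10 people.
print(f"{posterior(0.1, 0.99, 0.99):.1%}")  # 91.7%
```

The test is identical in both calls. Only the base rate changes, and the meaning of a positive result changes with it.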

The core confusion: people treat the accuracy of a signal as the probability of the conclusion, without asking how common the thing they're looking for is. A hiring manager sees that 90% of successful hires had a certain trait, so they screen for it. But if 90% of all candidates have that trait, it predicts nothing.
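One way to see why is to write the hiring example as Bayes' theorem. The symbols are assumptions introduced for this sketch: $S$ means a candidate would succeed, $T$ means the candidate has the trait, and both are measured over the same candidate pool.

$$
P(S \mid T) = \frac{P(T \mid S)\,P(S)}{P(T)} = \frac{0.9 \cdot P(S)}{0.9} = P(S)
$$

Seeing the trait leaves the chance of success exactly where it started. It raises that chance only when $P(T \mid S)$ is larger than $P(T)$.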

Now let me build you three things you can keep.

Interactive lesson: Base rate explorer

[View the interactive lesson]

A simulator where you adjust base rates, test accuracy, and specificity across domains and watch how the ratio of true positives to false positives shifts in real time.
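The core of such a simulator could look like the sketch below, which is not the lesson's actual code. The function name `expected_counts`, the population of 100,000, and the list of base rates are all assumptions for illustration.

```python
def expected_counts(population, base_rate, sensitivity, specificity):
    """Return expected (true positives, false positives). Hypothetical helper."""
    affected = population * base_rate
    unaffected = population - affected
    return affected * sensitivity, unaffected * (1 - specificity)


# Assumed inputs: hold the test fixed at 99%/99% and sweep only the base rate.
for base_rate in (0.001, 0.01, 0.1, 0.5):
    tp, fp = expected_counts(100_000, base_rate, 0.99, 0.99)
    print(f"base rate {base_rate:.1%}: {tp:,.0f} true, {fp:,.0f} false, ratio {tp / fp:.2f}")
```

With these inputs, false positives outnumber true positives about ten to one at a 0.1% base rate, the two counts are equal at 1%, and true positives dominate from there.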

Signal audit workbook: your hiring pipeline

Since you uploaded your spreadsheet, I pulled your team's hiring data directly. Three tabs: your pipeline with base rates at each stage, a signal audit showing which interview criteria actually predict success (your technical assessment moves the needle from 8% to 34%; your culture fit score barely moves it), and a decision framework for evaluating any screening criterion.

[Download: signal-audit-workbook.xlsx]
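A signal audit comes down to comparing the overall success rate with the success rate among people who show the signal. Here is a minimal sketch, assuming yes/no signals and 12-month retention as the outcome. The function name, the column names, and the eight toy rows are hypothetical, not data from the workbook.

```python
def audit_signal(rows, signal, outcome):
    """Return (base rate, success rate among rows with the signal). Hypothetical helper."""
    base_rate = sum(row[outcome] for row in rows) / len(rows)
    flagged = [row for row in rows if row[signal]]
    # None means nobody showed the signal, so there is nothing to compare.
    signal_rate = sum(row[outcome] for row in flagged) / len(flagged) if flagged else None
    return base_rate, signal_rate


# Hypothetical toy data: 1 = yes, 0 = no.
columns = ("tech_pass", "culture_fit", "retained_12m")
raw = [(1, 1, 1), (1, 0, 1), (1, 0, 1), (1, 1, 0),
       (0, 1, 1), (0, 1, 0), (0, 0, 0), (0, 0, 0)]
hires = [dict(zip(columns, values)) for values in raw]

print(audit_signal(hires, "tech_pass", "retained_12m"))    # (0.5, 0.75)
print(audit_signal(hires, "culture_fit", "retained_12m"))  # (0.5, 0.5)
```

Retention is only observed for people who were hired, so these rates describe the hired group rather than every applicant.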

Concept map: how Bayesian reasoning connects forward

A one-page visual connecting base rate reasoning to signal detection theory, the prosecutor's fallacy, information gain, and why A/B tests need control groups. Each concept links to the reasoning chain that explains it.

[View the concept map]

4. Follow-up prompts

Each follow-up below builds on something the first conversation produced: the signal audit, the workbook, and the concept map.

Test it against your own data

The workbook gives you the baseline. Push on the signal you most want to believe. Opus 5.5 scans across large files and datasets before responding, so it handles messy real-world numbers without oversimplifying.

Walk me through which interview criteria actually predict success once you factor in the base rates. I especially want to know about our new case study exercise—we added it in Q3 and our hire quality seems better. Is the case study a real signal or are we seeing what we want to see?

Keep working in your spreadsheet

Open the workbook and continue the analysis with Claude in Excel. Claude works from a sidebar, where it can read your data, modify formulas, and build on the workbook while you stay in your spreadsheet.

I downloaded the signal audit workbook. Can you add a tab that checks whether any of our interview signals are redundant—measuring the same thing as another signal we already screen for? I want to cut the ones that aren’t adding new information.
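One simple way to run that check, offered as a sketch rather than the method Claude will necessarily use, is to hold the existing signal fixed and see whether the second signal still changes the success rate. The function name, column names, and counts below are hypothetical.

```python
from collections import defaultdict


def rates_by_cell(rows, existing, candidate, outcome):
    """Success rate per (existing, candidate) combination. Hypothetical helper."""
    cells = defaultdict(list)
    for row in rows:
        cells[(row[existing], row[candidate])].append(row[outcome])
    return {key: sum(values) / len(values) for key, values in cells.items()}


# Hypothetical toy counts: (tech_pass, take_home_pass, hires, retained).
counts = [(1, 1, 8, 6), (1, 0, 4, 3), (0, 1, 4, 1), (0, 0, 8, 2)]
rows = [
    # The first `retained` hires in each group get outcome 1, the rest get 0.
    {"tech_pass": tech, "take_home_pass": take_home, "retained_12m": int(i < retained)}
    for tech, take_home, hires, retained in counts
    for i in range(hires)
]

rates = rates_by_cell(rows, "tech_pass", "take_home_pass", "retained_12m")
print(rates)  # {(1, 1): 0.75, (1, 0): 0.75, (0, 1): 0.25, (0, 0): 0.25}
```

In this toy data the take-home looks predictive on its own (7 of 12 retained versus 5 of 12), but it changes nothing once you know the technical result, which is what a redundant signal looks like. Real exports will be noisier, so check how many people fall in each cell before cutting a step.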

Build a longer learning sequence

Work through the concept map one piece at a time. Opus 5.5 carries instructions through longer conversations without drifting, so the diagnostic context holds as you move through related topics.

Now that I understand base rates, I want to build out my understanding of the related concepts on the map—signal detection theory, information gain, and the prosecutor's fallacy. Can you create a learning sequence that covers them one at a time, with a workbook exercise for each?

5. Tricks, tips, and troubleshooting

Front-load what you know

Opus 5.5 works out how your knowledge fits together before trying to change it. The more clearly you describe where your understanding is solid, the faster Claude can locate where it breaks. What you get out mostly reflects what you put in, so spend your effort describing your starting point rather than hunting for the perfect phrasing. “I understand basic probability but I can’t follow base rate arguments” gives Claude more to work with than “I don’t understand statistics.” The gap between what clicks and what doesn’t is usually where the misconception lives.

Say it once

You don’t need to repeat your requirements or add “and remember to...” reminders. Opus 5.5 follows instructions precisely through the full diagnostic, the artifact construction, and any follow-ups. State what you want upfront and trust that it carries through.

Check the workbook against your own data

Before you change a screening step based on the signal audit, pick one figure from it, like the success rate behind your strongest signal, and recount it from the raw rows in your export. If your count matches, that is good evidence the tab is reading your data correctly. If it doesn't, tell Claude which number is off, and it will rebuild the calculation and show its work.
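If the export is too long to tally by hand, a short script can do the recount independently. This is a minimal sketch, assuming a CSV with yes/no values and a blank outcome for people who haven't reached 12 months. The function name, column names, and sample rows are hypothetical, so swap in your own.

```python
import csv
import io


def recount(csv_file, signal_col, outcome_col):
    """Return (successes, total) among rows showing the signal. Hypothetical helper."""
    successes = total = 0
    for row in csv.DictReader(csv_file):
        # Assumption: a blank outcome means "not known yet", so skip the row.
        if row[signal_col] != "yes" or not row[outcome_col]:
            continue
        total += 1
        successes += row[outcome_col] == "yes"
    return successes, total


# Hypothetical sample standing in for an opened CSV export.
sample = io.StringIO(
    "tech_pass,retained_12m\n"
    "yes,yes\nyes,no\nno,no\nyes,yes\nyes,\n"
)
successes, total = recount(sample, "tech_pass", "retained_12m")
print(f"{successes} of {total} = {successes / total:.1%}")  # 2 of 3 = 66.7%
```

Printing both counts, not just the percentage, makes a mismatch easier to trace, since it shows whether the successes or the total differ from the workbook.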

6. Ready to try for yourself?

Describe a concept you're stuck on and what you do understand. Claude builds the explanation from there.