After a project or customer call, someone usually writes up the decisions and action items and copies them into the tracker.
With Claude Tag, connect the tracker to the project channel where your call recorder posts transcripts, then give Claude Tag the job as a standing responsibility. With proactive replies on for the channel, Claude picks up each transcript post in which the recorder tags it, so no one on the team has to. Claude posts the decisions and action items in that post's thread, files the tickets, and publishes the notes there as a page. Anyone in the thread can then follow up to adjust Claude's output, for example to correct an owner or a date.
Set up
What to ask Claude, and what it does
Send the request once in your project channel. From then on, each time the recorder posts a transcript, Claude reads it and replies in that post's thread. Ask Claude to file tickets only if its tracker connection in this channel can create them, and name the board to use if there is more than one.
The following Wednesday, the recorder posted a transcript, and no person tagged Claude.
The recorder includes @Claude in each transcript post. With Respond automatically on, Claude replied without a person tagging it. The tickets are under Claude's name, and nothing was sent to the customer.
Before anyone starts on a ticket, read the action items against the transcript, and correct an owner or a date in the thread.
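If you want a quick first pass before that read-through, here is a minimal sketch, assuming you have copied the transcript and the action items out as plain text. It flags any item whose owner or due date never appears in the transcript. The names ActionItem and needs_review and the sample call are hypothetical, and nothing here uses a Claude Tag or tracker API.

```python
import re
from dataclasses import dataclass


@dataclass
class ActionItem:
    """Hypothetical record for one action item copied from the notes."""
    task: str
    owner: str
    due: str


def mentioned(value: str, transcript: str) -> bool:
    """True if value appears as a whole word or phrase, ignoring case."""
    pattern = rf"\b{re.escape(value)}\b"
    return re.search(pattern, transcript, re.IGNORECASE) is not None


def needs_review(items: list[ActionItem], transcript: str) -> list[tuple[str, list[str]]]:
    """Return (task, fields) for items whose owner or due date is not in the transcript."""
    flagged = []
    for item in items:
        missing = [
            field
            for field in ("owner", "due")
            if not mentioned(getattr(item, field), transcript)
        ]
        if missing:
            flagged.append((item.task, missing))
    return flagged


# Hypothetical sample data, not from a real call.
transcript = (
    "Sam: I'll send the revised quote by Friday. "
    "Priya: I can update the rollout plan."
)
items = [
    ActionItem("Send revised quote", "Sam", "Friday"),
    ActionItem("Update rollout plan", "Priya", "Monday"),
]
print(needs_review(items, transcript))  # [('Update rollout plan', ['due'])]
```

A word match only shows that a name or date was said on the call, not that it belongs to that task, so an item that passes still needs a person to read it.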
Follow-ups
Correct an owner in the thread
Anyone in the thread can correct Claude with a plain reply, and Claude updates the ticket and the page to match (reply in the thread to steer). For example, Sam, who was on the call, replies under the notes to correct an owner.
Ask for a decision doc instead
From the same thread, Claude writes whichever document you name, so when a call settled a single question, ask for a decision doc instead of notes (turn threads into docs).
File one more ticket from the thread
When someone in the thread raises a new task and names an owner, ask Claude to file it. Claude posts the ticket link in the thread.
Have Claude reply only when tagged
With Respond automatically off, Claude replies only when a person tags it, and it ignores posts from the recorder until someone in the channel turns the setting back on (quiet the whole channel).
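The reply behavior described on this page can be sketched as a small rule. This is a rough model for reasoning about the setting, not Claude Tag's actual logic: the function claude_replies and its parameters are hypothetical, and it assumes a post comes from either a person or the recorder. It returns None for the one case this page does not spell out, an untagged post while the setting is on.

```python
from typing import Optional


def claude_replies(
    from_person: bool, tags_claude: bool, respond_automatically: bool
) -> Optional[bool]:
    """Hypothetical model of whether Claude replies to a channel post."""
    if from_person and tags_claude:
        return True   # assumption: a person's tag gets a reply with the setting on or off
    if not respond_automatically:
        return False  # setting off: everything else, recorder posts included, is ignored
    if tags_claude:
        return True   # setting on: the recorder's @Claude is enough
    return None       # setting on, no tag: not specified here


# A recorder post that includes @Claude, with the setting on and then off.
print(claude_replies(False, True, True))   # True
print(claude_replies(False, True, False))  # False
```

The two calls differ only in the setting, which is why turning it off silences the recorder's posts even though they still include @Claude.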
Related resources
- Learn more in the Introduction to Claude Tag course.
- Get started with Claude Tag: add @Claude to a channel and see what it can read there.
- Turn threads into docs and tickets: the Claude Tag docs on documents, tickets and hosted pages from a thread.