In a direct message (DM) with Claude Tag, Claude reads your own calendar, email and documents, so it can brief you before each meeting and draft your recap on Friday.
Set up a routine in the DM by telling Claude once when to post and what to include. Claude then posts a prep note each morning for that day's meetings. Each Friday, it drafts the week's recap as a note you can forward. Only you can read the DM. Claude sends nothing for you, and changes your calendar only when you ask.
Set up
What to ask Claude, and what it does
Send one setup message in your DM with Claude. Each morning, Claude then posts a prep note in the DM for every meeting on your calendar that day, built from the event, your email and Slack threads with the attendees, and your documents. In the message, ask for whatever you want to know before a meeting.
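One way to word the setup message is sketched here. It covers the two things a routine needs: when to post and what to include. The wording, the posting time and the list of items are illustrative assumptions, not a required format.

```text
# Hypothetical wording. Replace the bracketed values and drop this line.
@Claude every morning at [8:00 am], post a prep note here for each
meeting on my calendar that day. For each meeting, include:
- who is attending
- what we last discussed in email or Slack
- open items, with the thread or email each one comes from
- any of my documents that relate to the meeting
```

Asking for the source of each open item gives you something to check before the meeting starts.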
Claude posts the prep notes each morning until you change or stop the routine.
Before you raise an open item in the meeting, open the thread or email the note cites, since the other person may have answered after the note was posted.
Follow-ups
Send follow-up requests in the same DM. The @-mention is optional there.
Get a Monday list of deadlines and threads at risk
With a second routine, Claude reads your calendar, deadlines and open threads on Monday morning and says which items are at risk and why.
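A message along these lines could set up the Monday routine. The wording and the time are illustrative assumptions, so adjust them to your week.

```text
# Hypothetical wording. Replace the bracketed value and drop this line.
Every Monday at [8:30 am], read my calendar, deadlines and open threads
for the week. List the items that are at risk, and give the reason
for each one.
```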
Have Claude block time on your calendar
With a calendar connector on your Claude account, Claude creates an event when you ask, and only then. For example, if Monday's post lists a security summary due on Wednesday, you can reply under it and ask Claude to block time for that work.
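A reply might look like the sketch here. The security summary and its Wednesday due date come from the Monday example; the duration, day and event title are illustrative assumptions.

```text
# Hypothetical wording. Replace the bracketed values and drop this line.
Block [two hours] on my calendar on [Tuesday afternoon] for the security
summary due Wednesday. Title the event "[Write security summary]".
```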
Get a Friday recap you can forward
Claude drafts the recap in the DM as a note (see artifacts) and does not send it, so you decide whether to forward it and to whom.
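A request for the recap could read as follows. The time and the three sections are illustrative assumptions; name whatever the people you forward it to need to see.

```text
# Hypothetical wording. Replace the bracketed values and drop this line.
Every Friday at [3:00 pm], draft a recap of my week as a note in this DM.
Cover [what I finished], [what is still open] and [what is due next week].
```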
See or stop the routines in your DM
When you ask, Claude lists the routines you set up in the DM. To change one, describe the change. To stop one, name it (see manage standing work).
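These three messages sketch one request of each kind, sent separately. The wording, the routine names and the new time are illustrative assumptions.

```text
# Hypothetical wording. Send only the message lines, with your own values.

# List
Which routines do I have set up in this DM?

# Change
Move the [morning prep note] to [7:30 am].

# Stop
Stop the [Monday at-risk list].
```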
Tips
Direct messages need your own Claude account
Direct messages with Claude use your own Claude account in the organization, and an Owner can turn them off for everyone. If Claude does not answer in a DM, ask your admin.
Use a channel of your own when someone else should see the posts
The same routines can run in a channel that starts with only you and Claude in it, so anyone you invite can read the posts (see work from your own channel). To use your own calendar, email or documents there, Claude asks your permission, accesses them as you, and lets you preview what it will post before it appears in the channel.
Related resources
- Learn more in the Introduction to Claude Tag course.
- Get started with Claude Tag: add @Claude to a channel and see what it can read there.
- How DMs differ: the Claude Tag docs on direct messages with Claude.