Slack and Teams message sweep

A topic-grouped sweep of your important channels.

10 min · Claude Cowork

Set up

Connect your tools

Claude can do more when it works directly with your systems. You control permissions and access.

Add a connector for each tool you want Claude to use. The sweep in this guide reads from Slack, Teams, and Gmail.

Microsoft 365
Sweep Teams chats and Outlook threads so the daily roundup covers the Microsoft side too.

Set your working folder

This task runs almost entirely through connectors, so the working folder holds very little. If you want each day's sweep saved as a file you can search later, give Claude access to a notes folder in the Claude desktop app; otherwise the sweep stays in the chat.

Claude can save drafts in Slack and Gmail. It can't save drafts in Teams, so Teams replies stay in the chat. If you run the sweep daily, create a project so your channel list and reply preferences stay attached.

Notes / Inbox-Sweeps
sweep-2026-04-24.md · Apr 24, 2026 · 3 KB
sweep-2026-04-23.md · Apr 23, 2026 · 2 KB
In Cowork’s chat bar: Notes / Inbox-Sweeps
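
One dated file per day is what makes old sweeps easy to search. Here is a minimal sketch of that layout, assuming the sweep-YYYY-MM-DD.md pattern suggested by the two file names in the folder listing. The helper names and sample text are hypothetical, and this is not how Claude itself writes the files.

```python
import tempfile
from datetime import date
from pathlib import Path


def save_sweep(folder: Path, day: date, text: str) -> Path:
    """Hypothetical helper: write one day's sweep to a dated file."""
    folder.mkdir(parents=True, exist_ok=True)
    # Assumption: the name pattern is inferred from the folder listing.
    path = folder / f"sweep-{day.isoformat()}.md"
    path.write_text(text, encoding="utf-8")
    return path


def search_sweeps(folder: Path, term: str) -> list[str]:
    """Hypothetical helper: names of sweeps mentioning term, newest first."""
    # ISO dates sort correctly as text, so a reverse name sort is newest first.
    files = sorted(folder.glob("sweep-*.md"), reverse=True)
    return [
        p.name for p in files
        if term.lower() in p.read_text(encoding="utf-8").lower()
    ]


# Demo in a throwaway folder with made-up contents.
with tempfile.TemporaryDirectory() as tmp:
    notes = Path(tmp) / "Inbox-Sweeps"
    save_sweep(notes, date(2026, 4, 23), "Q2 budget: needs a reply")
    save_sweep(notes, date(2026, 4, 24), "Offsite: FYI. Q2 budget: done")
    hits = search_sweeps(notes, "q2 budget")

print(hits)  # ['sweep-2026-04-24.md', 'sweep-2026-04-23.md']
```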

The prompt

Copy this into Claude

Sweep my unread Slack DMs and mentions, Teams activity feed, and Gmail inbox from the last 24 hours. Group everything by topic, not by app. For each topic, tell me whether it needs a reply from me, needs reading, or is just FYI. Draft a reply for everything in the first bucket and keep each to three sentences or fewer.

Why this works

Prompt

Say how to group the results. The same conversation often spans a Slack thread, a Teams ping, and an email; "by topic, not by app" collapses them into one item so you reply once instead of three times.
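
To see the collapse in miniature, here is a sketch that groups four made-up messages by topic. It assumes each message already carries a topic label; in the real sweep Claude has to work out the topic from the content. The field names and the helper are hypothetical.

```python
from collections import defaultdict

# Hypothetical messages. Assumption: "topic" is already filled in.
messages = [
    {"app": "Slack", "topic": "Q2 budget", "text": "Can you check line 4?"},
    {"app": "Teams", "topic": "q2 budget", "text": "Pinging on the budget"},
    {"app": "Gmail", "topic": "Q2 Budget", "text": "Budget sheet attached"},
    {"app": "Slack", "topic": "Offsite", "text": "Venue is booked"},
]


def group_by_topic(items: list[dict]) -> dict[str, list[dict]]:
    """Hypothetical helper: collect messages under a normalized topic key."""
    groups = defaultdict(list)
    for msg in items:
        # Ignore the app entirely; only the topic decides the group.
        groups[msg["topic"].strip().lower()].append(msg)
    return dict(groups)


groups = group_by_topic(messages)
print({topic: len(msgs) for topic, msgs in groups.items()})
# {'q2 budget': 3, 'offsite': 1}
```

Grouped by app, the budget conversation would show up under all three apps. Grouped by topic, it is one item with one reply.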

Prompt

Sort by the action needed. Separating "needs a reply" from "needs reading" and "FYI" means Claude drafts only where you'd actually type a response, and you can skim the rest.
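
The three buckets can be sketched as a simple rule: a topic takes the most demanding action any of its messages calls for. That rule, the two flags, and the sample topics are all assumptions for illustration; Claude makes this call by reading the messages.

```python
def bucket(msgs: list[dict]) -> str:
    """Hypothetical helper: pick one action for a whole topic."""
    # Assumption: the most demanding message decides the bucket.
    if any(m["asks_me"] for m in msgs):
        return "reply"
    if any(m["affects_my_work"] for m in msgs):
        return "read"
    return "fyi"


# Made-up topics with hypothetical per-message flags.
topics = {
    "Q2 budget": [
        {"asks_me": False, "affects_my_work": True},
        {"asks_me": True, "affects_my_work": True},
    ],
    "New expense policy": [{"asks_me": False, "affects_my_work": True}],
    "Offsite venue": [{"asks_me": False, "affects_my_work": False}],
}

sorted_topics = {name: bucket(msgs) for name, msgs in topics.items()}
# Only the "reply" bucket gets a draft.
to_draft = [name for name, b in sorted_topics.items() if b == "reply"]
print(to_draft)  # ['Q2 budget']
```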

Prompt

Set a length limit. "Three sentences or fewer" keeps each reply short enough to sound like you and to edit and send quickly, instead of a paragraph you'd never write yourself.
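
A countable limit is also easy to check. This rough sketch assumes a sentence ends with a period, question mark, or exclamation point followed by a space, so an abbreviation such as "e.g." would be overcounted. The helper name and drafts are hypothetical.

```python
import re


def within_limit(draft: str, limit: int = 3) -> bool:
    """Hypothetical helper: True if the draft has at most `limit` sentences."""
    # Assumption: split on whitespace that follows ., ! or ?
    sentences = [s for s in re.split(r"(?<=[.!?])\s+", draft.strip()) if s]
    return len(sentences) <= limit


short = "Thanks for sending this. The numbers look right. I'll sign off by noon."
wordy = "Hi! Thanks so much. I had a look. It all seems fine to me."

print(within_limit(short))  # True
print(within_limit(wordy))  # False
```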

Source

Let the connected tools supply context. Slack, Teams, and Gmail are read live through the connectors, so the sweep reflects what's actually sitting unread right now, not a stale export.
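
The prompt's scope comes down to two checks made at the moment the sweep runs: still unread, and sent within the last 24 hours. A minimal sketch with made-up messages and hypothetical field names, not a connector's actual data format:

```python
from datetime import datetime, timedelta, timezone


def in_scope(msgs: list[dict], now: datetime) -> list[str]:
    """Hypothetical helper: ids of unread messages from the last 24 hours."""
    cutoff = now - timedelta(hours=24)
    return [m["id"] for m in msgs if m["unread"] and m["sent"] >= cutoff]


now = datetime(2026, 4, 24, 8, 0, tzinfo=timezone.utc)
# Assumption: each message exposes an unread flag and a send time.
inbox = [
    {"id": "a", "unread": True, "sent": now - timedelta(hours=2)},
    {"id": "b", "unread": False, "sent": now - timedelta(hours=1)},  # already read
    {"id": "c", "unread": True, "sent": now - timedelta(hours=30)},  # too old
]

print(in_scope(inbox, now))  # ['a']
```

Both checks depend on current state. An export taken earlier could still mark message "b" as unread and put it back on your list.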

Get a better draft

Practice

Add an example to match. Drop an example you like into the working folder and Claude matches its structure and voice.

Practice

Ask it to flag uncertainty. Add "flag anything you're not confident about" so you know where to look first when you review the draft.

Make Claude work for you

Tell Claude your own rules for this task, such as which channels to include and which messages to skip, then save what you've done as a skill of your own. After a few minutes of conversation, the sweep follows your rules on every run.

Make what we've done in this task so far into a skill called /message-sweep.

Review the skill, and save it if Claude hasn't already.
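
When you review, check that your include and skip rules combine the way you meant. This sketch shows one reading: a message must come from a listed channel and must not match a skip rule. The channel names, sender names, and that precedence are assumptions, and this is not the format Claude saves a skill in.

```python
# Hypothetical rules; swap in your own channels and senders.
INCLUDE_CHANNELS = {"#finance", "#launch"}
SKIP_SENDERS = {"deploy-bot"}


def keep(msg: dict) -> bool:
    """Hypothetical helper: True if the message belongs in the sweep."""
    # Assumption: a skip rule wins even inside an included channel.
    if msg["sender"] in SKIP_SENDERS:
        return False
    return msg["channel"] in INCLUDE_CHANNELS


# Made-up messages covering the three cases.
messages = [
    {"id": 1, "channel": "#finance", "sender": "dana"},
    {"id": 2, "channel": "#launch", "sender": "deploy-bot"},  # skipped sender
    {"id": 3, "channel": "#random", "sender": "lee"},  # channel not listed
]

kept = [m["id"] for m in messages if keep(m)]
print(kept)  # [1]
```

If you want an exception, such as keeping a bot message that mentions you, state it when you give Claude your rules.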

Make it repeatable

Run it every weekday at 8am

The sweep should be waiting before you open Slack. Ask Claude to set up a scheduled task, or create one from Scheduled in the sidebar. Either way, /message-sweep then runs every weekday morning against your live connectors.

Set up a scheduled task: run /message-sweep every weekday at 8:00am against Slack, Teams, and Gmail, and post the topic-grouped sweep with drafts to me as a Slack DM.

Scheduled task · Active
Morning message sweep

Runs /message-sweep across Slack, Teams, and Gmail and DMs you the topic-grouped list with reply drafts.

Every weekday at 8:00am
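
To know when to expect the next DM, here is a small sketch of what "every weekday at 8:00am" works out to. It assumes weekdays are Monday through Friday in your local time; the helper is hypothetical and is not how Claude's scheduler is built.

```python
from datetime import datetime, timedelta


def next_run(now: datetime) -> datetime:
    """Hypothetical helper: the next weekday 8:00am strictly after now."""
    run = now.replace(hour=8, minute=0, second=0, microsecond=0)
    if run <= now:
        run += timedelta(days=1)  # today's slot has already passed
    # Assumption: skip Saturday (5) and Sunday (6).
    while run.weekday() >= 5:
        run += timedelta(days=1)
    return run


# April 24, 2026 is a Friday.
print(next_run(datetime(2026, 4, 24, 7, 0)))  # 2026-04-24 08:00:00
print(next_run(datetime(2026, 4, 24, 9, 0)))  # 2026-04-27 08:00:00
```

Note the three-day gap from Friday to Monday. With a 24-hour window, Monday's sweep would miss anything sent between Friday's run and Sunday morning, so you may want to ask for a longer window on Mondays.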

Share with your teammates

Your /message-sweep skill now carries your channel list and your skip rules. Share it so teammates who follow the same channels get the same sorted sweep each morning, and new joiners inherit the channel list on day one.

Going forward