Metrics deep-dive to narrative

What moved, why, and which release caused it.

10 min · Product · Claude Cowork

Set up

Try a plugin

The Product Management plugin ships with /metrics-review and other analysis skills as a starting point, already structured to find the anomaly, segment to the driver, and write the story. If your admin manages plugins and it's not available yet, skip this step. The prompt below works without it.

Product Management: Write feature specs, plan roadmaps, and synthesize user research faster. Keep stakeholders updated and stay ahead of the competitive landscape.
/metrics-review: Review and analyze product metrics with trend analysis and actionable insights.
/stakeholder-update: Generate a stakeholder update tailored to audience and cadence.

Connect your tools

Claude is more powerful when it works directly with your systems. You control permissions and access.

Add a connector for each tool you want Claude to use.

Amplitude
Databricks: Query the metrics tables directly so the narrative cites the same numbers as the dashboards.

Set your working folder

Drag the files you'll use (the Amplitude or Mixpanel CSV export, last week's narrative for comparison, the changelog if it's a flat file) into one folder on your machine, then point Claude at it. Claude reads from it and writes the narrative and chart images back to it. If you write this every week, create a project from that folder so your metric definitions, instructions, and memory stay attached.

Product / metrics / wk17

File                                    Date           Size
amplitude-activation-funnel-wk17.csv    Apr 24, 2026   2.4 MB
looker-retention-by-plan.csv            Apr 24, 2026   880 KB
changelog-apr.md                        Apr 23, 2026   9 KB
narrative-wk16.md (optional)            Apr 17, 2026   6 KB

In Cowork’s chat bar: Product / metrics / wk17

The prompt

Copy this into Claude

Find the anomaly in this week's activation funnel. Segment by plan, platform, and signup source until you've isolated the driver, check it against what shipped in the same window, and write the "what happened and why" narrative with the two charts that prove it.

Working folder: Product / metrics / wk17

Why this works

Prompt

Start from the anomaly, not a metric. Opening with "find the anomaly" lets Claude scan the whole funnel for the step that actually moved instead of anchoring on the metric you happened to notice first.
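
To make "the step that actually moved" concrete, here is a minimal sketch of one way to scan a funnel: compare each step's conversion rate with its own recent baseline using a z-score. The step names, counts, and function names are hypothetical, and the z-score is just one plausible technique, not necessarily what Claude or /metrics-review does.

```python
from statistics import mean, stdev

# Hypothetical funnel steps and weekly user counts, for illustration only.
STEPS = ["signup", "verify_email", "create_project", "invite_teammate"]
history = [
    [1000, 800, 480, 240],
    [1100, 891, 528, 259],
    [1050, 830, 504, 257],
    [950, 770, 456, 223],
]
current = [1000, 805, 400, 201]


def conversion_rates(counts):
    """Share of users at each step who reached the next step."""
    return [after / before for before, after in zip(counts, counts[1:])]


def find_anomaly(steps, past_weeks, this_week):
    """Return (step, z) for the step furthest from its own baseline."""
    past_rates = [conversion_rates(week) for week in past_weeks]
    scores = {}
    for i, rate in enumerate(conversion_rates(this_week)):
        baseline = [week[i] for week in past_rates]
        # Floor the spread so a perfectly flat history cannot divide by zero.
        spread = max(stdev(baseline), 1e-6)
        # Rate i is the conversion into steps[i + 1].
        scores[steps[i + 1]] = (rate - mean(baseline)) / spread
    step = max(scores, key=lambda name: abs(scores[name]))
    return step, scores[step]


anomaly_step, z_score = find_anomaly(STEPS, history, current)
print(anomaly_step)  # create_project
```

In this made-up data the last step's count is the drop you would likely notice first, but its conversion rate is normal. The loss happens one step earlier, which is why scanning every step matters.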

Prompt

Name the segments to try. "Plan, platform, and signup source" gives the isolation a search order, so the narrative points to the one segment that explains most of the move rather than a grid of every cut.
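
A minimal sketch of what an ordered search like this could look like: split the change in the overall activation rate into per-segment contributions, try each dimension in turn, and stop at the first segment that explains most of the move. The rows, field names, function names, and the 80% cutoff are all assumptions for illustration.

```python
from collections import defaultdict

# Hypothetical rows: plan, platform, source, users, activated users.
FIELDS = ("plan", "platform", "source", "users", "activated")
before = [dict(zip(FIELDS, row)) for row in [
    ("free", "ios", "organic", 200, 120),
    ("free", "android", "ads", 200, 120),
    ("free", "android", "organic", 100, 60),
    ("pro", "ios", "ads", 300, 180),
    ("pro", "android", "organic", 200, 120),
]]
after = [dict(zip(FIELDS, row)) for row in [
    ("free", "ios", "organic", 200, 120),
    ("free", "android", "ads", 200, 80),
    ("free", "android", "organic", 100, 40),
    ("pro", "ios", "ads", 300, 180),
    ("pro", "android", "organic", 200, 80),
]]


def rate_parts(rows, dimension):
    """Each segment's activated users as a share of all users."""
    total = sum(row["users"] for row in rows)
    parts = defaultdict(float)
    for row in rows:
        parts[row[dimension]] += row["activated"] / total
    return parts


def find_driver(old_rows, new_rows, dimensions, cutoff=0.8):
    """Return (dimension, segment, share) for the first segment whose share
    of the overall rate change reaches the (assumed) cutoff, else None."""
    for dimension in dimensions:
        old = rate_parts(old_rows, dimension)
        new = rate_parts(new_rows, dimension)
        # Segment deltas within one dimension sum to the overall change.
        deltas = {seg: new[seg] - old[seg] for seg in set(old) | set(new)}
        overall = sum(deltas.values())
        if abs(overall) < 1e-12:
            return None  # nothing moved, so there is no driver to find
        segment = max(deltas, key=lambda seg: deltas[seg] / overall)
        share = deltas[segment] / overall
        if share >= cutoff:
            return dimension, segment, share
    return None


driver = find_driver(before, after, ["plan", "platform", "source"])
print(driver[0], driver[1])  # platform android
```

Here plan explains only 60% of the drop, so the search moves on to platform. A contribution mixes rate changes with shifts in segment size, and a very large segment can win on volume alone, so check the segment's own conversion rate before calling it the driver.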

Source

Check it against what changed. Comparing the move with the changelog (and Linear, if you track work there) over the same window turns a chart that went down into a causal hypothesis the team can act on.
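
As a rough sketch of that cross-check, the snippet below keeps only changelog entries dated inside the window and lists the ones that mention the affected segment first. The "- YYYY-MM-DD: text" line format, the sample entries, and the function name are assumptions; your changelog will likely need its own pattern.

```python
import re
from datetime import date

# Hypothetical changelog text in an assumed "- YYYY-MM-DD: text" format.
CHANGELOG = """\
- 2026-04-09: Refresh pricing page copy
- 2026-04-20: Web dashboard: faster exports
- 2026-04-21: Android onboarding: new project-creation screen
"""
ENTRY = re.compile(r"^- (\d{4}-\d{2}-\d{2}): (.+)$")


def candidate_causes(text, start, end, keyword):
    """Entries dated start..end (inclusive), keyword matches listed first."""
    hits = []
    for line in text.splitlines():
        match = ENTRY.match(line)
        if not match:
            continue  # skip headings and anything else off-format
        shipped = date.fromisoformat(match.group(1))
        if start <= shipped <= end:
            mentions = keyword.lower() in match.group(2).lower()
            hits.append((shipped, match.group(2), mentions))
    # False sorts before True, so "not mentions" puts matches on top.
    return sorted(hits, key=lambda hit: (not hit[2], hit[0]))


candidates = candidate_causes(
    CHANGELOG, date(2026, 4, 20), date(2026, 4, 26), "android"
)
print(candidates[0][1])  # Android onboarding: new project-creation screen
```

A matching date and keyword only nominate a candidate. The narrative should still present it as a hypothesis until someone confirms it.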

Prompt

Set a chart limit. "Two charts that prove it" keeps the output to the before/after and the segment split that carry the argument, instead of a dashboard dump.

Get a better draft

Practice

Add an example to match. Drop an example you like into the folder and Claude matches your structure and voice.

Practice

Ask it to flag uncertainty. Add "flag anything you're not confident about" so you know where to look first when you review the draft.

Make Claude work for you

A plugin skill is a starting point. Customize it with your own practices and expertise, or save what you've done as a skill of your own. A few minutes of conversation and it runs with your standards from then on.

Make what we've done in this task so far into a skill, or edit the /metrics-review skill with my feedback.

Working folder: Product / metrics

Make it repeatable

Run it every Monday morning

The "why did the number move" question comes every week whether or not you've had time to dig. Ask Claude to set up a scheduled task, or open Scheduled in the sidebar, and the customized skill writes the narrative before standup.

Set up a scheduled task for every Monday at 7am: run /metrics-review for the prior week, write the narrative and charts to Product/metrics/<week>, and flag anything that moved more than 10% week over week.

Working folder: Product / metrics

Scheduled task (active): Weekly metrics narrative

Runs /metrics-review against the prior week's data, isolates the driver, and writes the what-happened-and-why with charts to the week's folder.

Every Monday at 7:00am
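
Two details in that schedule are worth pinning down: which folder <week> resolves to, and what "more than 10%" means. A minimal sketch, assuming ISO week numbers for folder names like wk17 and reading 10% as a relative change rather than percentage points. The metric names, values, and function names are hypothetical.

```python
from datetime import date, timedelta
from pathlib import PurePosixPath


def prior_week_folder(run_day):
    """Folder for the week before run_day, assuming ISO week numbering."""
    week = (run_day - timedelta(days=7)).isocalendar()[1]
    return PurePosixPath("Product/metrics") / f"wk{week:02d}"


def flag_moves(previous, current, threshold=0.10):
    """Metrics whose relative week-over-week change exceeds the threshold."""
    flagged = {}
    for name, old in previous.items():
        if name not in current or old == 0:
            continue  # relative change is undefined without both values
        change = (current[name] - old) / old
        if abs(change) > threshold:
            flagged[name] = change
    return flagged


# Hypothetical metric values, for illustration only.
last_week = {"signups": 1000, "activation_rate": 0.60, "retention_rate": 0.40}
this_week = {"signups": 1040, "activation_rate": 0.50, "retention_rate": 0.45}

folder = prior_week_folder(date(2026, 4, 27))  # a Monday
flagged = flag_moves(last_week, this_week)
print(folder)           # Product/metrics/wk17
print(sorted(flagged))  # ['activation_rate', 'retention_rate']
```

The reading matters for rates: 40% to 45% is a 12.5% relative move but only 5 percentage points. If your team means points, say so in the prompt.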

Share with your teammates

Your customized /metrics-review now carries your metric definitions, your segment order, and your narrative format. Share it so any PM can answer "why did this move" in your structure, and the weekly readout stays consistent no matter whose number it is.

Going forward