Daily bookends

A briefing to start the day and a wrap to close it.

10 min · Claude Cowork

Set up

Try a plugin

The Productivity plugin ships with /start and /update as a starting point. Both are already structured to read your calendar and channels and rank what matters. If your admin manages plugins and this one isn't available yet, skip this step. The prompt below works without it.

Productivity: Skills for inbox sweeps, daily rundowns, meeting prep, and decision logs
/start: Read calendar, inbox, and channels and write a one-page start-of-day briefing
/update: Log what landed, what slipped, and queue tomorrow's opener

Connect your tools

Claude is more powerful when it works directly with your systems. You control permissions and access. Learn about tool access.

Add a connector for each tool you want Claude to use, such as Calendar, Slack, and Gmail.

Set your working folder

Create a Daily folder and point Claude at it. Each morning briefing and evening wrap writes there as YYYY-MM-DD.md, so the evening run reads what the morning run set out to do, and Monday's briefing can look back over last week. Create a project from that folder so your priorities, mute list, and tone stay attached.

Daily
File            Date           Size
2026-04-28.md   Apr 28, 2026   3 KB
2026-04-27.md   Apr 27, 2026   4 KB
priorities.md   Apr 20, 2026   1 KB

In Cowork’s chat bar: Daily
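
The YYYY-MM-DD.md names are what make the Monday look-back easy. Here is a minimal sketch of that selection, assuming "last week" means the previous Monday through Sunday. The helpers daily_name and last_week_files are hypothetical and only illustrate the convention; they are not how Claude reads the folder.

```python
from datetime import date, timedelta


def daily_name(day: date) -> str:
    """Hypothetical helper: the YYYY-MM-DD.md file name for a given day."""
    return f"{day.isoformat()}.md"


def last_week_files(names: list[str], today: date) -> list[str]:
    """Hypothetical helper: dated files from last week, oldest first."""
    # Assumption: a week runs Monday through Sunday (weekday() is 0 on Monday).
    this_monday = today - timedelta(days=today.weekday())
    start = this_monday - timedelta(days=7)
    wanted = {daily_name(start + timedelta(days=i)) for i in range(7)}
    # Undated files such as priorities.md never match, so they drop out.
    return sorted(wanted.intersection(names))


folder = ["2026-04-28.md", "2026-04-27.md", "priorities.md"]
print(last_week_files(folder, date(2026, 5, 4)))
# ['2026-04-27.md', '2026-04-28.md']
```

Because the year comes first and every field is zero-padded, sorting the names alphabetically also sorts them by date.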

The prompt

Copy this into Claude

Run my morning briefing. Tell me what's on fire, what's due, who's waiting on me, and the three things I should do first. Keep it under a page. Tonight I'll ask you to run /update and you'll write the wrap: what got done, what slipped, and what tomorrow opens with.

Folder: Daily
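
The prompt asks for four sections and a length cap, both concrete enough to check. This is a rough sketch of such a check, assuming each section label sits on its own line and that a page is about 500 words. The labels, the word limit, the sample text, and check_briefing are all assumptions for illustration.

```python
# Assumption: the briefing uses these four labels, each on its own line.
SECTIONS = ["On fire", "Due", "Waiting on me", "Top three"]
# Assumption: "under a page" is read as at most 500 words.
PAGE_WORDS = 500


def check_briefing(text: str) -> list[str]:
    """Hypothetical helper: list the ways a briefing misses the requested shape."""
    # Normalize each line so "Due:" and "due" both count as the label.
    labels = {line.strip().rstrip(":").lower() for line in text.splitlines()}
    problems = [f"missing section: {s}" for s in SECTIONS if s.lower() not in labels]
    words = len(text.split())
    if words > PAGE_WORDS:
        problems.append(f"too long: {words} words")
    return problems


# Placeholder draft with one section left out.
draft = "On fire:\n- item A\nDue:\n- item B\nTop three:\n- item C\n"
print(check_briefing(draft))
# ['missing section: Waiting on me']
```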

Why this works

Prompt

Name the sections you want. On fire, due, waiting on me, top three: a fixed shape you can scan in thirty seconds.

Prompt

Set a length limit. A briefing you'll actually read, not another inbox.

Prompt

Connect each run to the next. The wrap feeds tomorrow's briefing, so carry-over never drops.

Source

Let prior runs supply the context. Each run reads yesterday's file, so context compounds without you re-explaining.
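
The hand-off from wrap to briefing comes down to two steps: find the most recent earlier file, then pull out what slipped. Here is one way to sketch it, assuming the wrap lists slipped items as bullets under a "## Slipped" heading. That heading, the sample wrap, and both helper names are hypothetical.

```python
import re
from datetime import date
from typing import Optional

DATED = re.compile(r"^\d{4}-\d{2}-\d{2}\.md$")


def previous_run(names: list[str], today: date) -> Optional[str]:
    """Hypothetical helper: the newest dated file before today, or None."""
    cutoff = f"{today.isoformat()}.md"
    # ISO-dated names compare chronologically as plain strings.
    earlier = [n for n in names if DATED.match(n) and n < cutoff]
    return max(earlier, default=None)


def carry_over(wrap: str, heading: str = "Slipped") -> list[str]:
    """Hypothetical helper: bullet items under the given "## " heading."""
    items, inside = [], False
    for line in wrap.splitlines():
        if line.startswith("## "):
            # Assumption: sections in the wrap are level-2 Markdown headings.
            inside = line[3:].strip() == heading
        elif inside and line.startswith("- "):
            items.append(line[2:].strip())
    return items


names = ["2026-04-30.md", "2026-05-01.md", "priorities.md"]
wrap = "## Done\n- task A\n## Slipped\n- task B\n## Tomorrow\n- task C\n"
print(previous_run(names, date(2026, 5, 4)))  # 2026-05-01.md
print(carry_over(wrap))  # ['task B']
```

Picking the newest earlier file, rather than subtracting one day, lets Monday's briefing pick up Friday's wrap across the weekend.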

Get a better draft

Practice

Add an example to match. Drop a briefing you like into the folder and Claude matches its structure and voice.

Practice

Ask it to flag uncertainty. Add "flag anything you're not confident about" so you know where to look first when you review the draft.
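
Flags are easiest to review when they use one consistent marker. This small sketch assumes you also ask Claude to tag uncertain lines with [unsure]; the marker, the sample text, and flagged_lines are hypothetical.

```python
MARKER = "[unsure]"  # Assumption: the tag you asked Claude to use.


def flagged_lines(text: str) -> list[tuple[int, str]]:
    """Hypothetical helper: (line number, text) for each flagged line."""
    return [
        (number, line.strip())
        for number, line in enumerate(text.splitlines(), start=1)
        if MARKER in line
    ]


briefing = "Due:\n- item A\n- item B [unsure]\n"
print(flagged_lines(briefing))
# [(3, '- item B [unsure]')]
```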

Make Claude work for you

A plugin skill is a starting point. Customize it with your own practices and expertise, or save what you've done as a skill of your own. A few minutes of conversation and it runs with your standards from then on.

Make what we've done in this task so far into a skill, or edit the /start skill with my feedback.

Folder: Daily

Make it repeatable

Run it at 8am and 6pm

The briefing should be waiting when you sit down. Ask Claude to set up a scheduled task, or open Scheduled in the sidebar, and the customized skills run on their own at the start and end of every workday.

Set up a scheduled task: run /start every weekday at 8:00am and /update every weekday at 6:00pm, both writing to Daily/<today>.md.

Folder: Daily

Scheduled task (Active): Daily bookends

Runs /start at 8am and /update at 6pm against Calendar, Slack, and Gmail and appends both to today's file in Daily.

Every weekday at 8:00am and 6:00pm
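
To make the schedule concrete, this sketch works out which run comes next and appends each run to that day's file. It assumes local time, treats Monday through Friday as weekdays, and ignores holidays. The functions next_run and append_run and the heading format are hypothetical, not how Cowork's scheduler is built.

```python
import tempfile
from datetime import datetime, time, timedelta
from pathlib import Path

# The two daily runs, in time order.
SCHEDULE = [(time(8, 0), "/start"), (time(18, 0), "/update")]


def next_run(now: datetime) -> tuple[datetime, str]:
    """Hypothetical helper: the next weekday run strictly after now."""
    day = now.date()
    while True:
        if day.weekday() < 5:  # Assumption: Monday (0) through Friday (4).
            for at, command in SCHEDULE:
                candidate = datetime.combine(day, at)
                if candidate > now:
                    return candidate, command
        day += timedelta(days=1)


def append_run(folder: Path, when: datetime, command: str, body: str) -> Path:
    """Hypothetical helper: append one run's output to that day's file."""
    path = folder / f"{when.date().isoformat()}.md"
    # Mode "a" creates the file if needed and keeps what is already there.
    with path.open("a", encoding="utf-8") as f:
        f.write(f"## {command} at {when:%H:%M}\n{body}\n\n")
    return path


# Friday evening rolls over to Monday morning.
when, command = next_run(datetime(2026, 5, 1, 19, 0))
print(when, command)  # 2026-05-04 08:00:00 /start

# A temporary directory stands in for the Daily folder.
with tempfile.TemporaryDirectory() as tmp:
    append_run(Path(tmp), datetime(2026, 5, 4, 8, 0), "/start", "briefing text")
    path = append_run(Path(tmp), datetime(2026, 5, 4, 18, 0), "/update", "wrap text")
    contents = path.read_text(encoding="utf-8")
print(contents)
```

Appending rather than overwriting keeps the morning plan in the file, so the evening wrap can be read against it.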

Share with your teammates

Your customized /start and /update now carry your channel list, your priority rules, and your tone. Share them so anyone on your team starts and ends the day with the same one-page rhythm, and nobody's asking "what did I miss" in standup.

What changes for your day