Write in my voice

A profile of how you write, saved as a skill.

10 min · Claude Cowork

Set up

Try a plugin

The Productivity plugin ships with /memory-management so Claude can save what it learns about how you work; you'll build your own /my-voice on top. If your admin manages plugins and it's not available yet, skip this step. The prompt below works without it.

Productivity: Manage tasks, plan your day, and build up memory of important context about your work. Syncs with your calendar, email, and chat to keep everything organized and on track.

/memory-management: Two-tier memory system that makes Claude a true workplace collaborator.

/update: Sync tasks and refresh memory from your current activity.

Connect your tools

Claude can do more when it works directly with your systems, and you control its permissions and access.

Add a connector for each tool you want Claude to use. The prompts on this page read your sent mail and Slack messages.

Set your working folder

This workflow runs almost entirely through connectors, so the working folder is optional. If you'd rather not connect mail, export a folder of writing samples (sent emails, docs you're proud of) and point Claude at that instead. Either way, create a project so the voice profile and your later corrections stay together.

Personal / Writing-Samples
my-voice-profile.md · Apr 26, 2026 · 4 KB
all-hands-update-feb.docx · Feb 12, 2026 · 22 KB

In Cowork’s chat bar: Personal / Writing-Samples
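
If you go the export route, here is one way to fill that folder. This is a minimal sketch, assuming your mail client can export sent mail as an mbox file. The function name export_samples and the sample-NNNN.txt naming are hypothetical, not something Cowork requires.

```python
import mailbox
from email import message_from_bytes, policy
from pathlib import Path


def export_samples(mbox_path, out_dir):
    """Hypothetical helper: write each message's plain-text body to its own file."""
    out = Path(out_dir)
    out.mkdir(parents=True, exist_ok=True)
    # Assumption: the sent-mail export is in mbox format.
    box = mailbox.mbox(str(mbox_path), create=False)
    written = 0
    try:
        for key in box.keys():
            msg = message_from_bytes(box.get_bytes(key), policy=policy.default)
            body = msg.get_body(preferencelist=("plain",))
            if body is None:
                continue  # skip messages with no plain-text part
            # Drop ">"-quoted lines so other people's words stay out of the sample.
            lines = [ln for ln in body.get_content().splitlines()
                     if not ln.startswith(">")]
            text = "\n".join(lines).strip()
            if text:
                written += 1
                path = out / f"sample-{written:04d}.txt"
                path.write_text(text + "\n", encoding="utf-8")
    finally:
        box.close()
    return written
```

Call it as export_samples("sent.mbox", "Writing-Samples") with your own paths, then skim the folder and delete anything you don't want Claude to read.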

The prompt

Copy this into Claude

Read my sent messages and tell me about my tone and writing style.

Working folder: Personal / Writing-Samples

Why this works

Prompt: Start simple. A short, open ask gets you a quick first read on your voice, which you can sharpen from there.

Source: Your real writing is the corpus. Because Claude reads what you actually sent, not a curated best-of, the profile catches your everyday habits.
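
To see why the everyday messages matter, consider that a habit is simply something you repeat. The rough sketch below counts openers, sign-offs, and sentence length; it illustrates the idea and is not how Claude builds the profile. The function style_snapshot and the three messages are made up, and it assumes the first line is the greeting and the last line is the sign-off.

```python
import re
from collections import Counter


def style_snapshot(messages):
    """Hypothetical helper: tally a few surface habits across messages."""
    openers, signoffs, lengths = Counter(), Counter(), []
    for text in messages:
        lines = [ln.strip() for ln in text.splitlines() if ln.strip()]
        if not lines:
            continue
        # Assumption: first line = greeting, last line = sign-off.
        openers[lines[0]] += 1
        signoffs[lines[-1]] += 1
        body = " ".join(lines[1:-1])
        # Crude sentence split: whitespace after ., !, or ?
        for sentence in re.split(r"(?<=[.!?])\s+", body):
            if sentence:
                lengths.append(len(sentence.split()))
    average = sum(lengths) / len(lengths) if lengths else 0.0
    return openers, signoffs, average


# Made-up messages for illustration only.
samples = [
    "Hi folks,\nCan you review the deck by Friday? It ships Monday.\nJ",
    "Hi folks,\nPlease sign off today.\nJ",
    "Dear all,\nBudget is approved.\nJordan",
]
openers, signoffs, avg_words = style_snapshot(samples)
print(openers.most_common(1))   # [('Hi folks,', 2)]
print(signoffs.most_common(1))  # [('J', 2)]
print(avg_words)                # 4.25
```

If you had hand-picked only the formal third message, the "Hi folks," opener and the one-letter sign-off would never show up.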

Get a better draft

Add an example to match. Drop a piece you like into the folder and Claude matches its structure and voice.

Ask it to flag uncertainty. Add "flag anything you're not confident about" so you know where to look first when you review the draft.

Make Claude work for you

The first profile is a snapshot; your voice keeps moving. Every time you edit a draft Claude wrote and think "I wouldn't say it like that," feed the correction back. Tell Claude to add the rule to /my-voice, or just say "remember that" in the moment and Claude writes it into the skill's memory. Over a few weeks the profile tightens until the drafts barely need editing.

Update /my-voice with what I just changed in that draft: I never open with "Hope you're well," I use "folks" not "team," I lead with the ask before the context, and I sign off with just my first initial on internal mail. Save those as rules in the skill and add this edited draft to the examples so future drafts match it.

Working folder: Personal
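
Corrections work best when they are specific enough to check. As a sketch, three of the four rules in that prompt can be tested mechanically. The function check_draft, the initial "J", and the draft are hypothetical, and this is not how the skill applies its rules.

```python
import re


def check_draft(draft, initial, internal=True):
    """Hypothetical helper: list which of the example rules a draft breaks."""
    lines = [ln.strip() for ln in draft.splitlines() if ln.strip()]
    problems = []
    # Assumption: the "opening" is the greeting plus the line after it.
    opening = " ".join(lines[:2])
    if re.search(r"hope you['\u2019]re well", opening, re.IGNORECASE):
        problems.append("opens with 'Hope you're well'")
    if re.search(r"\bteam\b", draft, re.IGNORECASE):
        problems.append("uses 'team' instead of 'folks'")
    # The initial-only sign-off applies to internal mail only.
    if internal and (not lines or lines[-1] != initial):
        problems.append("sign-off is not just the initial")
    return problems


# Made-up draft that breaks all three checks.
draft = "Hi team,\nHope you're well.\nCan you review the deck?\nThanks, Jordan"
for problem in check_draft(draft, initial="J"):
    print(problem)
```

The fourth rule, leading with the ask, takes judgment rather than pattern matching. The prompt also saves the edited draft as an example so future drafts match it.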

Make it repeatable

Refresh the profile monthly

Your writing shifts as your role does. Ask Claude to schedule the refresh, or open Scheduled in the sidebar, and Claude re-reads the last 90 days each month and merges what's new into the skill without losing the rules you've added by hand.

Set up a scheduled task for every Sunday at 6pm: re-read my sent mail and Slack from the last 90 days, update the /my-voice profile with anything new, and keep every rule I've added manually intact.

Working folder: Personal

Scheduled task (Active): Refresh /my-voice

Re-reads the last 90 days of sent mail and Slack and merges anything new into /my-voice, preserving your hand-added rules.

Every Sunday at 6:00pm
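
The refresh boils down to two steps: keep only messages inside the 90-day window, then merge new observations without overwriting manual rules. Here is a minimal sketch, assuming each rule is tagged with where it came from. The data layout, the "manual" and "observed" tags, and both function names are hypothetical, not the skill's actual storage format.

```python
from datetime import date, timedelta


def in_window(messages, today, days=90):
    """Hypothetical helper: keep (sent_date, text) pairs from the last `days` days."""
    cutoff = today - timedelta(days=days)
    return [(sent, text) for sent, text in messages if sent >= cutoff]


def merge_profile(profile, observed):
    """Hypothetical helper: add or update observed habits, leave manual rules alone."""
    merged = dict(profile)
    for key, value in observed.items():
        # Assumption: every rule carries a "source" tag.
        if merged.get(key, {}).get("source") == "manual":
            continue  # hand-added rules always win
        merged[key] = {"value": value, "source": "observed"}
    return merged


# Made-up data for illustration only.
recent = in_window(
    [(date(2026, 4, 20), "Hi folks, ..."), (date(2025, 11, 3), "Dear all, ...")],
    today=date(2026, 4, 26),
)
profile = {
    "group_word": {"value": "folks", "source": "manual"},
    "length": {"value": "long", "source": "observed"},
}
updated = merge_profile(profile, {"group_word": "team", "length": "short"})
print(len(recent))                     # 1
print(updated["group_word"]["value"])  # folks
print(updated["length"]["value"])      # short
```

Letting manual rules win means a stray "team" in a recent message can't undo a correction you made on purpose.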

Share with your teammates

/my-voice is personal by design, but the pattern is worth spreading. Teammates can build their own the same way, or you can share your version with an executive assistant or communications partner who drafts on your behalf.

Going forward