NDA triage at scale

Standard NDAs routed for signature; only exceptions hit counsel.

10 min · Legal · Claude Cowork

Set up

Try a plugin

The Commercial Legal plugin ships with /review and other commercial-contracting skills as a starting point. It is already structured to screen an NDA against your playbook and sort it green, yellow, or red, so standard paper is separated from the exceptions. It's one of twelve practice-area plugins for legal teams. If your admin manages plugins and this one isn't available yet, skip this step. The prompt below works without it.

Commercial Legal: Reviews vendor agreements, NDAs, and SaaS subscriptions against your sales-side or purchasing-side playbook, tracks renewals and cancel-by deadlines before they’re missed, routes escalations to the right approver, and translates reviews into summaries business stakeholders will actually read.

/review: Review a vendor agreement, NDA, or SaaS subscription against your playbook.
/stakeholder-summary: Translate a contract review into a summary the business stakeholder will actually read.
/cold-start-interview: Run the cold-start interview to learn your commercial contracts practice and write your team practice profile.

Connect your tools

Claude can do more of the work when it connects directly to your systems. You control permissions and access.

Add a connector for each tool you want Claude to use.

Google Drive
Microsoft 365
DocuSign (optional)

Set the working folder

Put your standard mutual template, your NDA playbook, and the inbound NDA in one folder on your machine. Then, in the Claude desktop app, click + Add folder and select it. Save it as a project so your playbook and template are loaded once and every inbound NDA runs against the same project knowledge. Claude reads from the folder and writes the triage card back to it.

NDAs / Intake

File                        Date           Size
mutual-nda-northwind.docx   Apr 24, 2026   64 KB
nda-playbook.pdf            Jan 6, 2026    318 KB
standard-mutual-nda.docx    Nov 20, 2025   48 KB

In Cowork’s chat bar: NDAs / Intake

The prompt

Copy this into Claude

Triage this NDA against our NDA playbook. For each criterion in the playbook, mark whether this paper meets our standard. If everything passes, mark it cleared and route for signature. If anything is off-standard, list only the exceptions with a one-line reason each so counsel reviews just those.

Working folder: NDAs / Intake

Why this works

Prompt

Check against your playbook. "Each criterion in the playbook" turns triage into your team's fixed checklist, so every NDA is screened the same way against positions you've already taken.

Prompt

Define the two outcomes. "Mark it cleared and route for signature" or "list only the exceptions" gives Claude a binary decision to make, which is what lets standard paper move without a lawyer touching it.

Prompt

Set a length limit. "One-line reason each" means the exception list is a scan, not a memo, so counsel opens the file already knowing which clause to go to.

Source

Let the working folder supply context. Your mutual template and NDA playbook sit in the working folder, so "our standard" means your positions on term, governing law, and carve-outs, not a generic checklist.
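
The decision the prompt asks for can be written out as a minimal Python sketch: a fixed checklist, two outcomes, and one line per exception. It illustrates the logic only and is not how Claude or /review works internally. The Criterion type, the triage function, the field names, and every playbook position (3-year term, Delaware or New York law, two required carve-outs) are hypothetical, and the sketch assumes the NDA's terms have already been extracted.

```python
from dataclasses import dataclass
from typing import Callable


@dataclass(frozen=True)
class Criterion:
    """One playbook position (hypothetical structure)."""
    name: str
    passes: Callable[[dict], bool]  # True when the NDA meets the standard
    reason: str                     # one-line template filled from the NDA's terms


# Assumption: placeholder positions; real ones come from your playbook.
REQUIRED_CARVE_OUTS = {"public domain", "independently developed"}
PLAYBOOK = [
    Criterion("Term", lambda nda: nda["term_years"] <= 3,
              "{term_years}-year term exceeds the 3-year maximum"),
    Criterion("Governing law", lambda nda: nda["law"] in {"Delaware", "New York"},
              "{law} is not an approved jurisdiction"),
    Criterion("Carve-outs", lambda nda: REQUIRED_CARVE_OUTS <= nda["carve_outs"],
              "a required carve-out is missing"),
]


def triage(nda: dict) -> tuple[str, list[str]]:
    """Return ("cleared", []) or ("exceptions", one-line reasons)."""
    # Every criterion is checked, but only failures are reported.
    exceptions = [f"{c.name}: {c.reason.format(**nda)}"
                  for c in PLAYBOOK if not c.passes(nda)]
    return ("exceptions" if exceptions else "cleared", exceptions)


# Hypothetical extracted terms with one off-standard clause.
sample = {"term_years": 5, "law": "Delaware",
          "carve_outs": {"public domain", "independently developed"}}
print(triage(sample))
# ('exceptions', ['Term: 5-year term exceeds the 3-year maximum'])
```

A single failed criterion is enough to send the NDA to counsel, and the criteria that passed stay off the list.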

Get a better draft

Practice

Add an example to match. Drop a triage card you like into the folder and Claude matches its structure and voice.

Practice

Ask it to flag uncertainty. Add "flag anything you're not confident about" so you know where to look first when you review the draft.
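
One way to use those flags is to put them at the top of what you review. This is a minimal sketch, assuming each criterion comes back with a pass or fail mark and a confidence flag. The Finding type, the review_order function, and the [UNSURE] tag are hypothetical, as is the rule that an unsure pass still goes to a reviewer.

```python
from dataclasses import dataclass


@dataclass(frozen=True)
class Finding:
    """Result for one playbook criterion (hypothetical structure)."""
    criterion: str
    passed: bool
    confident: bool
    note: str


def review_order(findings: list[Finding]) -> list[str]:
    """List what a reviewer should read, least certain items first."""
    # Assumption: an unsure pass is reviewed just like a failure.
    to_review = [f for f in findings if not f.passed or not f.confident]
    # False sorts before True, so unsure items lead; the stable sort
    # keeps playbook order within each group.
    to_review.sort(key=lambda f: f.confident)
    return [f"{'' if f.confident else '[UNSURE] '}{f.criterion}: {f.note}"
            for f in to_review]


# Hypothetical findings for one NDA.
findings = [
    Finding("Term", True, True, "within the standard term"),
    Finding("Governing law", False, True, "jurisdiction not approved"),
    Finding("Carve-outs", True, False, "unusual wording"),
]
for line in review_order(findings):
    print(line)
# [UNSURE] Carve-outs: unusual wording
# Governing law: jurisdiction not approved
```

Treating an unsure pass as reviewable is the cautious choice: it sends a little more paper to counsel, but nothing doubtful is cleared unseen.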

Make Claude work for you

A plugin skill is a starting point. Customize it with your own practices and expertise, or save what you've done as a skill of your own. After a few minutes of conversation, the skill runs with your standards from then on. Ask Claude:

Make what we've done in this task so far into a skill, or edit the /review skill with my feedback.

Working folder: NDAs

Make it repeatable

Run it on every new NDA

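NDAs arrive throughout the day, so batch them into one morning run. Ask Claude to set up a scheduled task, or open Scheduled in the sidebar. Each weekday morning the task checks NDAs/Intake and runs your customized /review on any new files before your day starts. The prompt below routes to DocuSign and posts to Slack, so Claude needs access to both.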

Set up a scheduled task for weekdays at 9am: run /review on every file in NDAs/Intake that wasn't there on the last run. Route cleared NDAs to DocuSign for signature and move them to NDAs/Processed. For anything with exceptions, write the triage card to NDAs/Exceptions and post the list to #legal-nda-review in Slack so counsel picks it up.

Working folder: NDAs

Scheduled task (active): NDA intake triage

Each weekday morning, runs /review on files added to NDAs/Intake since the last run. Cleared paper routes to DocuSign and moves to NDAs/Processed (the executed copy lands wherever your DocuSign envelope settings already send it); exceptions get a triage card in NDAs/Exceptions and a Slack post to #legal-nda-review for counsel.

Every weekday at 9:00 AM: checks NDAs/Intake for new files
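
The routing in one run of that task can be sketched in Python. This is an illustration under stated assumptions, not how scheduled tasks are implemented. The folder names and the two reference files come from this page. The run_intake function, the seen.json state file, the card filename, and the review, send_for_signature, and notify callables (stand-ins for /review, DocuSign, and Slack) are hypothetical.

```python
import json
import shutil
from pathlib import Path
from typing import Callable

# The playbook and template live in Intake but are not NDAs to triage.
REFERENCE_FILES = {"nda-playbook.pdf", "standard-mutual-nda.docx"}


def run_intake(
    root: Path,                                  # the NDAs folder
    review: Callable[[Path], list[str]],         # hypothetical stand-in for /review
    send_for_signature: Callable[[Path], None],  # hypothetical stand-in for DocuSign
    notify: Callable[[str], None],               # hypothetical stand-in for Slack
) -> list[str]:
    """Triage files that were not in Intake on the last run; return their names."""
    intake, processed, flagged = root / "Intake", root / "Processed", root / "Exceptions"
    processed.mkdir(exist_ok=True)
    flagged.mkdir(exist_ok=True)

    # Assumption: names left in Intake after the last run are stored in seen.json.
    state = root / "seen.json"
    seen = set(json.loads(state.read_text())) if state.exists() else set()

    current = sorted(p for p in intake.iterdir()
                     if p.is_file() and p.name not in REFERENCE_FILES)
    new = [p for p in current if p.name not in seen]

    for path in new:
        exceptions = review(path)
        if exceptions:
            # Off-standard: write the triage card and alert counsel.
            (flagged / f"{path.stem}-triage.txt").write_text("\n".join(exceptions))
            notify(f"{path.name}: " + "; ".join(exceptions))
        else:
            # Cleared: send for signature, then move out of Intake.
            send_for_signature(path)
            shutil.move(str(path), str(processed / path.name))

    # Record only files listed at the start that are still in Intake, so a
    # file that arrives mid-run counts as new next time.
    state.write_text(json.dumps([p.name for p in current if p.exists()]))
    return [p.name for p in new]
```

Here NDAs with exceptions stay in Intake, so the saved list is what keeps them from being reviewed and posted again the next morning. Skipping the reference files matters most on the first run, when every file in the folder counts as new.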

Share with your teammates

Your customized /review now carries your full playbook checklist, your approved jurisdictions, and your escalation triggers. Share it so every requester and paralegal screens NDAs the same way and counsel sees only the paper that needs their review.

Going forward