Offer process

Candidate email, offer fields, and a screenshare-ready deck.

10 min · HR · Claude Cowork

1. Set up

Try a plugin

The Human Resources plugin ships with /draft-offer and other recruiting skills as a starting point, already structured to draft the offer letter and negotiation guidance for the hiring manager. If your admin manages plugins and it's not available yet, skip this step. The prompt below works without it.

Human Resources: 9 skills for recruiting, onboarding, performance reviews, comp analysis, and org health reporting
/draft-offer: Draft the offer letter with comp details and terms
/comp-analysis: Benchmark a proposed offer against your comp bands

Connect your tools

Claude can do more of this task when it works directly with your systems. You control permissions and access.

Add a connector for each tool you want Claude to use.

Set your working folder

Drag the files you'll use (the candidate summary, your offer letter template, the comp approval, the benefits one-pager) into one folder on your machine, then give Claude access to it in the Claude desktop app. Claude reads from the folder and writes the filled offer, the email draft, and the HTML deck back to it. If you run offers regularly, create a project from the role's offers folder so your templates and tone stay attached.

Hiring / Senior-PM-Growth / offers

File                            Date           Size
offer-letter-template.docx      Jan 12, 2026   54 KB
candidate-summary-ARivera.pdf   Apr 22, 2026   88 KB
comp-approval.xlsx              Apr 23, 2026   22 KB
benefits-overview-2026.pdf      Feb 3, 2026    410 KB

In Cowork’s chat bar: Hiring / Senior-PM-Growth / offers
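
If you want to confirm the folder is complete before prompting, a small check is enough. This is a minimal sketch, assuming your files follow the naming in the example folder; the wildcard patterns and the missing_inputs helper are hypothetical and not part of Claude or the plugin.

```python
import tempfile
from pathlib import Path

# Assumption: patterns generalized from the example file names.
REQUIRED_INPUTS = {
    "offer letter template": "offer-letter-template.docx",
    "candidate summary": "candidate-summary-*.pdf",
    "comp approval": "comp-approval*.xlsx",
    "benefits one-pager": "benefits-overview-*.pdf",
}


def missing_inputs(folder: Path) -> list[str]:
    """Hypothetical helper: return labels with no matching file in folder."""
    return [
        label
        for label, pattern in REQUIRED_INPUTS.items()
        if not any(folder.glob(pattern))
    ]


# Demo: a temporary folder with everything except the comp approval.
with tempfile.TemporaryDirectory() as tmp:
    demo = Path(tmp)
    for name in (
        "offer-letter-template.docx",
        "candidate-summary-ARivera.pdf",
        "benefits-overview-2026.pdf",
    ):
        (demo / name).touch()
    result = missing_inputs(demo)

print(result)  # ['comp approval']
```

The check only confirms that a file exists, not that it is the current version.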

2. The prompt

Copy this into Claude

Put together the offer package for our finalist. Fill out the offer fields for my review, draft a warm email to the candidate that sets up the call, and build a short HTML presentation I can screenshare on the offer call covering the role, the numbers, and why we're excited about them.

Working folder: Hiring / Senior-PM-Growth / offers

Why this works

Prompt: Ask for related outputs together. Naming the email, the filled offer, and the deck in one prompt means the three artifacts agree on title, numbers, and start date because they were written together.

Prompt: Say the output is for review. "Fill out the offer fields for my review" makes the output a draft you approve, so nothing goes to the candidate or to signature until a person has checked the numbers.

Prompt: Ask for personalized content. "Why we're excited about them" pulls specifics from the candidate summary into the screenshare, so the call opens on what they bring rather than a generic pitch.

Source: Put your source files in the folder. The offer template, the approved numbers, and the benefits one-pager sit in the working folder, so the filled offer and the deck quote your real terms and land back next to them.
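
Part of your review is confirming that the three artifacts match the approved terms. One way to sketch that check, assuming you have already extracted plain text from each file, is a normalized substring match. The field names, the values, and the find_mismatches helper are hypothetical placeholders, not real offer terms.

```python
# Placeholder values for illustration only; use your comp approval's terms.
APPROVED = {
    "title": "Senior PM, Growth",
    "base salary": "$100,000",
    "start date": "June 1, 2026",
}

# Assumption: the email only sets up the call, so it need not state numbers.
EXPECTED_FIELDS = {
    "offer": ["title", "base salary", "start date"],
    "deck": ["title", "base salary", "start date"],
    "email": ["title"],
}


def normalize(text: str) -> str:
    """Lowercase and collapse whitespace so line breaks do not hide a match."""
    return " ".join(text.split()).lower()


def find_mismatches(artifacts: dict[str, str]) -> list[tuple[str, str]]:
    """Hypothetical helper: list (artifact, field) pairs missing the approved value."""
    return [
        (name, field)
        for name, fields in EXPECTED_FIELDS.items()
        for field in fields
        if normalize(APPROVED[field]) not in normalize(artifacts[name])
    ]


drafts = {
    "offer": "Senior PM, Growth. Base $100,000. Start June 1, 2026.",
    "deck": "Senior PM, Growth | $100,000 | June 8, 2026",  # wrong date
    "email": "We'd love to talk about the Senior PM, Growth role.",
}
print(find_mismatches(drafts))  # [('deck', 'start date')]
```

An exact match will also flag harmless differences such as "$100K" versus "$100,000", which is an acceptable tradeoff when a person makes the final call.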

Get a better draft

Practice: Add an example to match. Drop a past offer email or deck you like into the folder, and Claude matches its structure and voice.

Practice: Ask it to flag uncertainty. Add "flag anything you're not confident about" so you know where to look first when you review the draft.
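
Flags are easier to find if they share one format. As a sketch, assume you also ask Claude to write each flag as [CHECK: reason]; that marker is a hypothetical convention chosen for this example, not a default behavior. A short script can then list every flag with its line number.

```python
import re

# Assumption: the prompt asked for flags in the form [CHECK: reason].
FLAG = re.compile(r"\[CHECK:\s*(.+?)\]")


def list_flags(text: str) -> list[tuple[int, str]]:
    """Hypothetical helper: return (line number, reason) for each flag."""
    return [
        (number, match.group(1))
        for number, line in enumerate(text.splitlines(), start=1)
        for match in FLAG.finditer(line)
    ]


# Placeholder draft text.
draft = (
    "Title: Senior PM, Growth\n"
    "Start date: TBD [CHECK: not in comp approval]\n"
    "Benefits: see attached overview\n"
)
print(list_flags(draft))  # [(2, 'not in comp approval')]
```

An empty list before sending also confirms that no flag text is left in the candidate's copy.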

3. Make Claude work for you

Tell Claude your own rules for this task, such as your email tone and your branded deck layout, then save what you've done as a skill of your own. After a few minutes of conversation, the skill applies your standards every time it runs.

Make what we've done in this task so far into a skill called /offer-package.

Working folder: Hiring / Senior-PM-Growth / offers

Review the skill, and save it if Claude hasn't already.
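
When reviewing, look for each rule you gave Claude in the skill's instructions. This rough sketch treats the review as a keyword checklist. The sample skill text, the keywords, and the unaddressed_rules helper are all hypothetical; the skill Claude writes for you will differ.

```python
# Hypothetical skill text, written for this example only.
SAMPLE_SKILL = """\
---
name: offer-package
description: Build the offer package for a finalist.
---
Fill the offer letter template for review. Do not send anything.
Draft a warm email that sets up the call.
Build a short HTML deck using the branded layout.
"""

# Assumption: one keyword stands in for each rule you care about.
CHECKLIST = {
    "uses the offer template": "template",
    "keeps output as a draft": "review",
    "sets the email tone": "warm",
    "builds the deck": "html",
    "marks uncertainty": "flag",
}


def unaddressed_rules(skill_text: str) -> list[str]:
    """Hypothetical helper: return rules whose keyword never appears."""
    text = skill_text.lower()
    return [rule for rule, keyword in CHECKLIST.items() if keyword not in text]


print(unaddressed_rules(SAMPLE_SKILL))  # ['marks uncertainty']
```

A keyword hit does not prove the rule is stated correctly, so read the skill through as well.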

4. Make it repeatable

Run it on a schedule

Ask Claude to set up a scheduled task, or create one from Scheduled in the sidebar, so that /offer-package runs every weekday morning. The task checks the hiring folder for candidates who moved to Offer overnight, so the package is ready before you open the folder.

Set up a scheduled task for weekdays at 9am: check the hiring folder for candidates who moved to Offer overnight, run /offer-package for each, and write the email draft, filled offer, and HTML deck to Hiring/<role>/offers.

Working folder: Hiring

Scheduled task (Active): Offer package on stage change

Runs /offer-package each weekday morning for any candidate who moved to Offer overnight and writes the email, filled offer, and deck to the role's offers folder.

Weekdays at 9am · checks the hiring folder for new Offer-stage candidates

To use a folder on your computer during a scheduled task, keep your computer on and awake with the Claude desktop app open so Claude can access it.
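
"Overnight" needs care on a weekday schedule: Monday's run should also cover the weekend. The selection step might look like this sketch, which assumes stage changes are recorded in a CSV with role, candidate, stage, and moved_at columns. That file format, the sample rows, and both helpers are hypothetical and do not describe how Claude implements the task.

```python
import csv
import io
from datetime import datetime, time, timedelta
from pathlib import Path


def previous_run(now: datetime) -> datetime:
    """Hypothetical helper: 9am on the most recent weekday before today."""
    day = now.date() - timedelta(days=1)
    while day.weekday() >= 5:  # 5 = Saturday, 6 = Sunday
        day -= timedelta(days=1)
    return datetime.combine(day, time(9, 0))


def new_offers(csv_text: str, now: datetime) -> list[tuple[str, Path]]:
    """Hypothetical helper: (candidate, output folder) for new Offer moves."""
    since = previous_run(now)
    return [
        (row["candidate"], Path("Hiring") / row["role"] / "offers")
        for row in csv.DictReader(io.StringIO(csv_text))
        if row["stage"] == "Offer"
        and since < datetime.fromisoformat(row["moved_at"]) <= now
    ]


# Assumed tracker format with placeholder rows.
STAGES = """\
role,candidate,stage,moved_at
Senior-PM-Growth,ARivera,Offer,2026-04-24T16:30
Senior-PM-Growth,candidate-b,Interview,2026-04-25T10:00
Senior-PM-Growth,candidate-c,Offer,2026-04-22T11:00
"""

monday_run = datetime(2026, 4, 27, 9, 0)
for candidate, folder in new_offers(STAGES, monday_run):
    print(candidate, folder.as_posix())  # ARivera Hiring/Senior-PM-Growth/offers
```

If the computer sleeps through a run, a fixed window like this skips those candidates. Recording the time of the last successful run and starting the window there avoids the gap.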

5. Share with your teammates

Your /offer-package skill now carries your offer template, your email tone, and your branded deck layout. Share it so every recruiter and hiring manager produces offer packages of the same quality, and candidates get a consistent experience no matter which team is closing them.

Going forward