Create on-brand content

Blog, landing page, email, and ad copy in your voice.

10 min · Marketing · Claude Cowork

Set up

Try a plugin

The Marketing plugin ships with /draft-content and other content-production skills as a starting point, already structured to write from a brief and follow a voice guide. If your admin manages plugins and this one isn't available yet, skip this step. The prompt below works without it.

Marketing: Create content, plan campaigns, and analyze performance across marketing channels. Maintain brand voice consistency, track competitors, and report on what’s working.

/draft-content: Draft blog posts, social media, email newsletters, landing pages, press releases, and case studies with channel-specific formatting and SEO recommendations.

/brand-review: Review content against your brand voice, style guide, and messaging pillars.

Connect your tools

Claude can do more when it works directly with your systems. You control permissions and access.

Add a connector for each tool you want Claude to use.

Set your working folder

Drag the files you'll use (the campaign brief, the brand guidelines, and two or three best-performing past pieces) into one folder on your machine, then point Claude at it. Claude reads from that folder and writes each asset back to it as a separate file. If you'll produce content across multiple campaigns, create a project from the parent Content folder so the brand guide and voice rules stay attached.

Content / Spring-Launch
campaign-brief.docx · Apr 24, 2026 · 34 KB
brand-guidelines-2026.pdf · Jan 8, 2026 · 2.1 MB
top-performing-examples.docx · Mar 18, 2026 · 52 KB

In Cowork’s chat bar: Content / Spring-Launch
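
If you set up folders like this often, a quick local check can confirm the inputs are in place before you point Claude at them. This is a minimal sketch, assuming the three file names from the example folder; missing_inputs is a hypothetical helper, not part of Cowork or the plugin.

```python
from pathlib import Path

# Assumption: these names come from the example folder; swap in your own.
EXPECTED = [
    "campaign-brief.docx",
    "brand-guidelines-2026.pdf",
    "top-performing-examples.docx",
]


def missing_inputs(folder):
    """Hypothetical helper: list expected files not present in the folder."""
    return [name for name in EXPECTED if not (Path(folder) / name).is_file()]


if __name__ == "__main__":
    # An empty list means every expected input is in the folder.
    print(missing_inputs(Path("Content") / "Spring-Launch"))
```
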

The prompt

Copy this into Claude

Draft the content set for this campaign: a blog post, landing page copy, a three-email sequence, and ad copy in three lengths. Hold our voice and the approved messaging exactly, and note anywhere the brief was thin so I know what to fill.

Working folder: Content / Spring-Launch

Why this works

Prompt

Ask for every piece in one prompt. When all the assets are listed together, each one pulls from the same brief and the message stays consistent.

Prompt

Tell it the guidelines are non-negotiable. "Hold our voice and the approved messaging exactly" treats the brand guide as a constraint, not inspiration, so review is about fit, not rewriting tone.

Prompt

Ask it to flag what's missing. "Note anywhere the brief was thin" turns missing inputs into an explicit list instead of invented copy you'd have to hunt down later.

Source

Put your references in the working folder. With the brief, guidelines, and best-performing examples in one place, every asset is written against your real references and saved back next to them.

Get a better draft

Practice

Add an example to match. Drop a piece you like into the folder and Claude matches its structure and voice.

Practice

Ask for options. Add "draft three versions with different angles" and pick the one that works best.

Make Claude work for you

A plugin skill is a starting point. Customize it with your own practices and expertise, or save what you've done as a skill of your own. A few minutes of conversation and it runs with your standards from then on.

Make what we've done in this task so far into a skill, or edit the /draft-content skill with my feedback.

Working folder: Content

Make it repeatable

Run it on every approved brief

Once scheduled, the customized skill runs every weekday at 9am, checking the Content folder for new briefs and drafting the full content set for each. To set it up, ask Claude to create a scheduled task, or open Scheduled in the sidebar.

Set up a scheduled task for every weekday at 9am: check Content for new briefs and run /draft-content on each, writing the full content set to a campaign subfolder.

Working folder: Content

Scheduled task (Active): On-brand content set

Every weekday at 9am, checks Content for new briefs and runs /draft-content on each, writing the blog, landing page, emails, and ad copy to a campaign subfolder.
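
The task depends on what counts as a "new" brief, so it helps to have an explicit rule. Here is one possible rule as a minimal sketch, assuming each campaign folder holds a file named campaign-brief.docx and finished assets land in a subfolder called drafts. The drafts name and the find_new_briefs helper are hypothetical; this illustrates the rule rather than how Claude's scheduler works internally.

```python
from pathlib import Path


def find_new_briefs(content_root, brief_name="campaign-brief.docx",
                    output_dir="drafts"):
    """Hypothetical helper: return briefs whose campaign has no output yet."""
    root = Path(content_root)
    if not root.is_dir():
        return []
    new_briefs = []
    # Look one level down: Content/<campaign>/<brief_name>.
    for brief in sorted(root.glob(f"*/{brief_name}")):
        # Assumption: a "drafts" subfolder marks a brief as already handled.
        if not (brief.parent / output_dir).is_dir():
            new_briefs.append(brief)
    return new_briefs


if __name__ == "__main__":
    for brief in find_new_briefs("Content"):
        print(f"Needs a content set: {brief.parent.name}")
```

Keying on the output folder means a repeat run skips campaigns that already have drafts. If you want that behavior, state the same rule in plain words in the scheduled task prompt.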

Share with your teammates

Your customized /draft-content now carries your voice rules, your CTA library, and your standard asset list. Share it so every writer and campaign owner produces from the same brand baseline, and review becomes about the idea, not the tone.

Going forward