On-call handoff brief

Everything that happened on your shift, written before you log off.

10 min · Engineering · Claude Cowork

Set up

Try a plugin

The Engineering plugin ships with /standup and other incident-and-ops skills as a starting point, already structured to summarize a shift from the alert stream. If your admin manages plugins and it's not available yet, skip this step. The prompt below works without it.

Engineering: Streamline engineering workflows (standups, code review, architecture decisions, incident response, and technical documentation). Works with your existing tools or standalone.
/standup: Generate a standup update from recent activity.
/incident-response: Run an incident response workflow (triage, communicate, and write the postmortem).

Connect your tools

When Claude Cowork is connected directly to your systems, it can pull the shift's pages, messages, and deploys itself. You control permissions and access.

Go to Customize → Connectors in Cowork to set up each tool.

PagerDuty
Pull every page from your shift with ack time, resolution, and the alert that fired.
Slack
Read the incident channels and #support-escalations for what CS raised during the week.
GitHub (optional)
List every production deploy that shipped during your shift, with the change summary.

Set your working folder

Drag the files you'll use (your handoff template, last week's brief, the runbook index) into one folder and point Cowork at it. Cowork reads the template from there and writes the brief and the watch-list back to it. Create a Cowork project from your on-call folder so the template, channel list, and severity definitions stay attached every rotation.

Platform / Oncall / 2026-W17
handoff-template.md · Jan 12, 2026 · 2 KB
handoff-2026-W16.md · Apr 20, 2026 · 6 KB
runbook-index.md · Mar 30, 2026 · 11 KB

In Cowork’s chat bar: Platform / Oncall / 2026-W17

The prompt

Copy this into Claude Cowork

Write the on-call handoff for my shift. Cover pages and incident channels from the last 7 days, CS escalations from #support-escalations, and production deploys. For each, note status (resolved, monitoring, still open), the one-line cause if known, and what the next on-call should watch. Write it to the on-call folder and post it to #oncall.

Working folder: Platform / Oncall / 2026-W17
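
To make the requested shape concrete, here is a minimal sketch of the brief this prompt describes: three sources, with a status, a cause, and a watch note for each item. The three status labels come from the prompt. The Item class, render_brief, the section titles, the line layout, and the sample entry are hypothetical, not Cowork's implementation or output.

```python
from dataclasses import dataclass

# Section titles are assumed wording for the sources the prompt names.
SOURCES = ("Pages and incidents", "CS escalations", "Production deploys")
# Status labels are taken from the prompt.
STATUSES = ("resolved", "monitoring", "still open")


@dataclass
class Item:
    """Hypothetical record for one entry in the handoff."""
    source: str
    title: str
    status: str
    watch: str
    cause: str = "unknown"  # the prompt asks for a cause only "if known"

    def __post_init__(self):
        # Reject unknown values so an item cannot silently miss its section.
        if self.source not in SOURCES:
            raise ValueError(f"unknown source: {self.source}")
        if self.status not in STATUSES:
            raise ValueError(f"unknown status: {self.status}")


def render_brief(items):
    """Hypothetical helper: return the brief as text, one section per source."""
    lines = []
    for source in SOURCES:
        lines.append(f"## {source}")
        matching = [item for item in items if item.source == source]
        if not matching:
            lines.append("- none")  # state a quiet section explicitly
        for item in matching:
            lines.append(
                f"- {item.title} [{item.status}] "
                f"cause: {item.cause}; watch: {item.watch}"
            )
    return "\n".join(lines)


# Made-up sample entry, for illustration only.
brief = render_brief([
    Item("Pages and incidents", "Disk usage high", "monitoring",
         watch="free space on the log volume", cause="log rotation stalled"),
])
print(brief)
```

Printing "none" for an empty section lets the next on-call tell a quiet week apart from a source that was never checked.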

Why this works

Prompt

Name every source you need. Pages, CS escalations, and deploys are the three things that wake the next person up; naming all three means nothing falls between systems.

Prompt

Specify the fields for each item. Status, cause, and what to watch are exactly what the next shift needs to triage at 2am, and the brief comes back already shaped that way.

Prompt

Say where the output should go. The brief is saved to the folder for the record and posted to #oncall so the next engineer actually sees it.

Source

Include last week's brief for context. Anything marked "monitoring" last rotation carries forward instead of getting dropped.
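
The carry-forward rule can be sketched in a few lines, assuming each item has a stable identifier that matches across weeks. The carry_forward function, the id and carried fields, and the sample items are hypothetical; the sketch illustrates the rule, not how Cowork applies it.

```python
def carry_forward(previous, current, keep=("monitoring",)):
    """Hypothetical helper: append last rotation's watched items that saw no update."""
    # Assumption: "id" identifies the same issue in both briefs.
    seen = {item["id"] for item in current}
    carried = [
        {**item, "carried": True}  # copy and flag, leaving the old brief unchanged
        for item in previous
        if item["status"] in keep and item["id"] not in seen
    ]
    return current + carried


# Made-up sample data, for illustration only.
last_week = [
    {"id": "disk-usage", "status": "monitoring"},
    {"id": "cert-expiry", "status": "resolved"},
    {"id": "queue-lag", "status": "monitoring"},
]
this_week = [{"id": "queue-lag", "status": "resolved"}]

merged = carry_forward(last_week, this_week)
print([item["id"] for item in merged])  # ['queue-lag', 'disk-usage']
```

This week's entry wins when an item appears in both briefs, so a resolved issue does not come back as "monitoring". Passing keep=("monitoring", "still open") would carry open items forward too.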

Get a better draft

Practice

Ask for the noisy alerts. Add "list any alert that fired more than 3 times so we can tune it" and the handoff doubles as the alert-hygiene backlog.

Practice

Ask it to link runbooks. Add "for anything still open, link the relevant runbook" so the next on-call has the fix one click away.
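
Both additions come down to simple filters. A minimal sketch, assuming each page records the alert that fired and its status, and that the runbook index can be read as a map from alert name to link. The function names, field names, alert names, and runbook paths are hypothetical.

```python
from collections import Counter


def noisy_alerts(pages, threshold=3):
    """Hypothetical helper: alerts that fired more than `threshold` times, noisiest first."""
    counts = Counter(page["alert"] for page in pages)
    return [(alert, n) for alert, n in counts.most_common() if n > threshold]


def runbook_links(pages, index):
    """Hypothetical helper: map each still-open alert to its runbook, or None if missing."""
    return {
        page["alert"]: index.get(page["alert"])
        for page in pages
        if page["status"] == "still open"
    }


# Made-up sample data; the field names and paths are assumptions.
pages = (
    [{"alert": "disk-usage", "status": "resolved"}] * 4
    + [{"alert": "api-latency", "status": "still open"}] * 3
    + [{"alert": "queue-lag", "status": "still open"}]
)
index = {"api-latency": "runbooks/api-latency.md"}

print(noisy_alerts(pages))  # [('disk-usage', 4)]
print(runbook_links(pages, index))
```

"More than 3 times" is a strict comparison, so an alert that fired exactly three times stays off the list. A None in the links marks an open issue with no runbook in the index.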

Make Cowork work for you

A plugin skill is a starting point. Customize it with your own practices and expertise, or save what you've done as a skill of your own. A few minutes of conversation and it runs with your standards from then on.

Make what we've done in this task so far into a skill, or edit the /standup skill with my feedback.

Working folder: Platform / Oncall

Make it repeatable

Run it at rotation change

Handoff happens at the same hour every week. Type /schedule in the prompt, or open Scheduled in the Cowork sidebar, and the customized skill writes the brief at the end of every rotation, whether you remembered or not.

/schedule Every Monday at 9am, run /standup over the prior 7 days of pages, #support-escalations, and prod deploys, write the handoff to Platform/Oncall/<week>.md, and post it to #oncall.

Working folder: Platform / Oncall

Scheduled task (Active)
Weekly on-call handoff

Runs /standup over the week's pages, CS escalations, and deploys, writes the brief to the on-call folder, and posts it to #oncall.

Every Monday at 9:00am
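
A Monday run covers the week that just ended, so the label in the file name is worth pinning down. A minimal sketch, assuming <week> is an ISO week label in the 2026-W17 style and that it names the week covered rather than the week of the run. That reading, the handoff_window function, and the run date are assumptions, not documented /schedule behavior.

```python
from datetime import datetime, timedelta


def handoff_window(run_at):
    """Hypothetical helper: return (start, end, label) for the prior 7 days."""
    start = run_at - timedelta(days=7)
    # Assumption: the label is the ISO week containing the start of the window.
    year, week, _ = start.isocalendar()
    return start, run_at, f"{year}-W{week:02d}"


# Example run date (a Monday at 9am), chosen for illustration.
start, end, label = handoff_window(datetime(2026, 4, 27, 9, 0))
path = f"Platform/Oncall/{label}.md"
print(path)  # Platform/Oncall/2026-W17.md
```

Taking the year from isocalendar() instead of the calendar date keeps the label correct around New Year, when the ISO year and the calendar year can differ.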

Share with your teammates

Your customized /standup now carries your channel list, your status labels, and your team's handoff template. Share it so every engineer in the rotation produces the same brief, and nobody starts a shift blind because the last person was too tired to write it up.

What changes for the rotation