Open a new role

A consistent role spec without the kickoff meeting.

10 min · HR · Claude Cowork

1. Set up

Try a plugin

The Human Resources plugin ships with /recruiting-pipeline and other recruiting skills as a starting point, already structured to ask the intake questions in order and write to a spec template. If your admin manages plugins and it's not available yet, skip this step. The prompt below works without it.

Human Resources: 9 skills for recruiting, onboarding, performance reviews, comp analysis, and org health reporting
/recruiting-pipeline: Run the hiring-manager intake and produce a complete role specification
/interview-prep: Draft the external job description from an approved role spec

Connect your tools

Claude Cowork can do more when it works directly with your systems. You control permissions and access.

To set up a connection, go to Customize → Connectors in Cowork.

Set your working folder

Drag the files you'll use (your role spec template, the leveling guide, the team charter) into one folder on your machine, then point Cowork at it. Cowork reads from it during the intake and writes the finished spec back to it. If you open roles regularly, create a Cowork project from the parent Hiring folder so your templates and instructions stay attached.

Hiring / Senior-PM-Growth
File                        Date            Size
role-spec-template.docx     Jan 9, 2026     42 KB
leveling-guide-2026.pdf     Feb 2, 2026     318 KB
growth-team-charter.docx    Mar 18, 2026    61 KB

In Cowork’s chat bar: Hiring / Senior-PM-Growth
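
If you open roles often, you could script the folder setup instead of dragging files each time. Here is a minimal sketch, assuming your master copies live together in one source directory. The file names come from the example folder; the function name set_up_role_folder and its parameters are hypothetical and not part of Cowork.

```python
import shutil
from pathlib import Path

# File names taken from the example working folder.
SOURCE_FILES = [
    "role-spec-template.docx",
    "leveling-guide-2026.pdf",
    "growth-team-charter.docx",
]


def set_up_role_folder(source_dir, hiring_dir, role):
    """Hypothetical helper: create hiring_dir/role and copy the source files in."""
    source = Path(source_dir)  # assumption: all master copies sit in one directory

    # Stop before creating anything if a master copy is missing.
    missing = [name for name in SOURCE_FILES if not (source / name).is_file()]
    if missing:
        raise FileNotFoundError(f"missing source files: {', '.join(missing)}")

    role_dir = Path(hiring_dir) / role
    role_dir.mkdir(parents=True, exist_ok=True)
    for name in SOURCE_FILES:
        target = role_dir / name
        # Leave existing copies alone so edits made in the role folder survive.
        if not target.exists():
            shutil.copy2(source / name, target)
    return role_dir
```

Calling set_up_role_folder("Templates", "Hiring", "Senior-PM-Growth"), where Templates is a placeholder for your own source directory, would give you a folder to point Cowork at.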

2. The prompt

Copy this into Claude Cowork

I'm opening a new role on my team. Walk me through the intake: what this person will own, the must-have versus nice-to-have skills, the level and reporting line, and what good looks like at 90 days. Push back where I'm vague. Then write the role spec in our standard format and list what's still open for the recruiter.

Working folder: Hiring / Senior-PM-Growth

Why this works

Prompt

Ask to be interviewed before it drafts. "Walk me through the intake" makes the conversation the deliverable, so the spec is built from your answers rather than guessed from a job title.

Prompt

Give permission to push back. "Push back where I'm vague" lets Cowork do what a good recruiter does: notice when "strong communicator" needs to become a testable signal.

Prompt

List open questions separately. Asking for "what's still open for the recruiter" keeps undecided comp bands or location flex out of the spec and on a short list for the live sync.

Source

Put your templates in the working folder. With your spec template and leveling guide there, "our standard format" and the level definition mean the same thing for every manager who runs this.
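
The split between the spec and the recruiter's open list can be pictured as a simple sort of your intake answers. This is a rough sketch of the idea, not how Cowork works internally. It assumes an undecided item is recorded as None; the function split_intake, the field names, and the sample answers are all hypothetical.

```python
def split_intake(answers):
    """Hypothetical helper: separate decided answers from open questions."""
    spec = {}
    open_questions = []
    for field, answer in answers.items():
        # Assumption: None marks an item the hiring manager has not decided.
        if answer is None:
            open_questions.append(field)
        else:
            spec[field] = answer
    return spec, open_questions


# Placeholder answers for illustration only.
intake = {
    "ownership": "sample ownership statement",
    "must-have skills": ["sample skill A"],
    "nice-to-have skills": [],
    "level": "sample level",
    "reporting line": "sample manager",
    "good at 90 days": "sample outcome",
    "comp band": None,
    "location flex": None,
}

spec, open_questions = split_intake(intake)
print(open_questions)  # ['comp band', 'location flex']
```

An empty answer (no nice-to-have skills) still counts as a decision and stays in the spec. Only the undecided items go to the live sync.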

Get a better draft

Practice

Add an example to match. Drop a role spec you like into the folder, and Cowork matches its structure and voice.

Practice

Ask it to flag uncertainty. Add "flag anything you're not confident about" so you know where to look first when you review the draft.

3. Make Cowork work for you

A plugin skill is a starting point. Customize it with your own practices and expertise, or save what you've done as a skill of your own. A few minutes of conversation and it runs with your standards from then on.

Make what we've done in this task so far into a skill, or edit the /recruiting-pipeline skill with my feedback.

Working folder: Hiring

4. Make it repeatable

Run it whenever headcount is approved

When a new req is approved, the intake should be waiting for the hiring manager. Type /schedule in the prompt, or open Scheduled in the Cowork sidebar, and the customized skill starts the conversation at the next scheduled run after a new role folder appears under Hiring.

/schedule Weekdays at 9am, check Hiring for any new subfolder, run /recruiting-pipeline in each one, and save the intake transcript and finished role spec there.

Working folder: Hiring

Scheduled task (Active): New role intake

Runs /recruiting-pipeline in every new subfolder under Hiring and writes the intake transcript and finished spec to that role's folder.

Every weekday at 9am
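
The check behind this task can be sketched as two questions: is it time to run, and which folders still need an intake? This is a minimal illustration, not Cowork's scheduler. It assumes "new" means a subfolder with no finished spec yet; the file name role-spec.docx and both function names are hypothetical.

```python
from datetime import datetime
from pathlib import Path

SPEC_NAME = "role-spec.docx"  # assumption: name of the finished spec file


def is_due(now: datetime) -> bool:
    """Hypothetical helper: True during the 9am hour, Monday to Friday."""
    return now.weekday() < 5 and now.hour == 9  # Monday is 0, Friday is 4


def pending_role_folders(hiring_dir) -> list:
    """Hypothetical helper: subfolders that have no finished spec yet."""
    return sorted(
        folder
        for folder in Path(hiring_dir).iterdir()
        if folder.is_dir()
        and not folder.name.startswith(".")  # skip hidden folders
        and not (folder / SPEC_NAME).exists()
    )
```

The /schedule prompt leaves "new" undefined, so it may help to spell out a rule like this one in your own wording. Keying on the saved spec means a role that has finished its intake is not picked up again the next morning.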

5. Share with your teammates

Your customized /recruiting-pipeline now carries your intake questions, your leveling guide, and your spec template. Share it so every hiring manager runs the same intake, and recruiting receives a complete spec before the first call instead of after it.

Going forward