1. Describe the task
Grant Claude access to your desktop. It sees the same chaos you do: scattered screenshots, project folders with cryptic names, downloads you never moved. It reads through everything and sorts it into a clean folder structure.
Come back to a tidy desktop and a summary of what went where.
Please help organize my desktop. Evaluate all of the scattered files and organize based on the contents inside of them.
2. Give Claude context
To organize files on your computer, start the task in Claude Desktop and grant it access to your desktop or a folder. Claude reaches those files through the desktop app, and only while the app is open.
Required context
To get started:
- Download Claude Desktop and start a new task
- Grant desktop or folder access when prompted
- Mention anything Claude shouldn't touch, like the folder for a project you're in the middle of
3. What Claude creates
Claude scans your desktop, categorizes each file, and creates a folder structure. You'll see progress updates as it works and a summary of what changed.
I'd be happy to help organize your desktop! Let me first take a look at what's currently there.
Running command...
That's quite a cluttered desktop! I can see you have a mix of project folders, screenshots, photos, and documents scattered around. Let me sort through these.
Before: 180+ items scattered across your desktop
After: 5 clean folders
- Screenshots — 19 screenshots
- Photos — 53 photos
- Videos — 18 video files
- Documents — 24 items (notes, CSVs, forms)
- Projects — 75 code project folders
Cleaned up
- Removed 3 empty junk files
- Removed 4 empty folders
- Consolidated backup folders into Documents
Your desktop should now be much easier to navigate!
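To make the scan, categorize, and summarize steps concrete, here is a minimal sketch of a rule-based version. It is not how Claude works: it only looks at names and extensions, not at file contents. The extension lists, the screenshot naming rule, the function names, and the sample files are all assumptions for illustration.

```python
import tempfile
from collections import Counter
from pathlib import Path

# Assumption: hypothetical extension lists; extend them for your own files.
PHOTO_EXTS = {".jpg", ".jpeg", ".png", ".heic"}
VIDEO_EXTS = {".mp4", ".mov"}


def categorize(name: str, is_dir: bool) -> str:
    """Pick one of the five folders using only the item's name and type."""
    if is_dir:
        # Backup folders go to Documents; any other folder counts as a project.
        return "Documents" if "backup" in name.lower() else "Projects"
    path = Path(name)
    suffix = path.suffix.lower()
    if suffix in PHOTO_EXTS:
        # Assumption: screenshots keep a default name starting with "Screenshot".
        if path.stem.lower().startswith(("screenshot", "screen shot")):
            return "Screenshots"
        return "Photos"
    if suffix in VIDEO_EXTS:
        return "Videos"
    return "Documents"  # notes, CSVs, forms, and anything unrecognized


def summarize(desktop: Path) -> Counter:
    """Count how many top-level items would land in each folder. Moves nothing."""
    return Counter(categorize(p.name, p.is_dir()) for p in desktop.iterdir())


# Demo on a throwaway folder with hypothetical contents.
with tempfile.TemporaryDirectory() as tmp:
    desk = Path(tmp)
    for name in ["Screenshot 1.png", "beach.jpg", "clip.mov", "notes.txt"]:
        (desk / name).write_text("x")
    for name in ["my-app", "backup_old"]:
        (desk / name).mkdir()
    summary = summarize(desk)

print(dict(sorted(summary.items())))
# {'Documents': 2, 'Photos': 1, 'Projects': 1, 'Screenshots': 1, 'Videos': 1}
```

Rules like these break down on cryptic names: a scanned form saved as a .jpg would land in Photos. Sorting by what's inside each file avoids that.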
4. Follow-up prompts
Continue the conversation with Claude to refine, expand, or explore further.
Reorganize by your own logic
Apply your own categories instead of the defaults. If you organize by client, by date, or by project phase, tell Claude and it will restructure.
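Programming language is one such category. As a rough sketch of what that rule involves (not Claude's method), the code below labels a project folder by its most common source file type. The extension map, the skipped folders, the function name, and the sample projects are assumptions.

```python
import tempfile
from collections import Counter
from pathlib import Path

# Assumption: hypothetical extension map and list of folders to ignore.
LANG_BY_EXT = {".py": "Python", ".js": "JavaScript", ".jsx": "JavaScript"}
SKIP_DIRS = {"node_modules", ".git", ".venv", "venv"}


def detect_language(project: Path) -> str:
    """Return the most common known language in a project, or 'misc'."""
    counts = Counter()
    for path in project.rglob("*"):
        # Skip dependencies and version-control data so they don't skew the count.
        if SKIP_DIRS.intersection(path.relative_to(project).parts):
            continue
        lang = LANG_BY_EXT.get(path.suffix.lower())
        if lang and path.is_file():
            counts[lang] += 1
    return counts.most_common(1)[0][0] if counts else "misc"


# Demo on a throwaway Projects folder with hypothetical files.
with tempfile.TemporaryDirectory() as tmp:
    root = Path(tmp)
    files = [
        "scraper/main.py",
        "scraper/node_modules/a.js",
        "scraper/node_modules/b.js",
        "site/index.js",
        "cli/main.go",
    ]
    for rel in files:
        target = root / rel
        target.parent.mkdir(parents=True, exist_ok=True)
        target.write_text("")
    groups = {p.name: detect_language(p) for p in sorted(root.iterdir())}

print(groups)  # {'cli': 'misc', 'scraper': 'Python', 'site': 'JavaScript'}
```

Counting extensions is a blunt heuristic: a Go project with one helper .py script would be labeled Python. With Claude, you describe the split in a sentence: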
"Actually, split the Projects folder by language — Python projects in one folder, JavaScript in another, and everything else in misc."
Find something you lost
Claude remembers what it moved and where. If you're hunting for a file in the new structure, ask.
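One way to picture this is a record of old names and new locations that tolerates a half-remembered name. The sketch below assumes a hypothetical move log and uses substring matching with a fuzzy fallback from Python's difflib; it is an illustration, not a description of how Claude tracks moves.

```python
import difflib
import re
from pathlib import Path

# Assumption: hypothetical move log mapping original name -> new location.
MOVES = {
    "Q3-Budget.xlsx": "Documents/Q3-Budget.xlsx",
    "beach.jpg": "Photos/beach.jpg",
    "meeting notes.txt": "Documents/meeting notes.txt",
}


def normalize(text: str) -> str:
    """Lowercase and drop punctuation so 'Q3_budget' matches 'Q3-Budget'."""
    return re.sub(r"[^a-z0-9]", "", text.lower())


def find_moved(query: str, moves: dict[str, str]) -> list[str]:
    """Return new locations whose original name resembles the query."""
    key = normalize(query)
    entries = [(normalize(Path(name).stem), dest) for name, dest in moves.items()]
    hits = [dest for stem, dest in entries if key in stem]
    if hits:
        return hits
    # No substring hit: fall back to approximate matching to catch typos.
    close = difflib.get_close_matches(key, [stem for stem, _ in entries])
    return [dest for stem, dest in entries if stem in close]


print(find_moved("Q3_budget", MOVES))  # ['Documents/Q3-Budget.xlsx']
```

In conversation, an approximate name is enough: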
"Where did that budget spreadsheet end up? I think it was called Q3_budget or something like that."
Create an ongoing system
Set up folder conventions you can maintain. One cleanup helps, but a system keeps things tidy going forward.
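A convention can be as small as a table of file types and destinations. Here is a minimal sketch that files new downloads by extension without overwriting anything. The routing table, function names, and sample files are assumptions, and the system Claude proposes for you may look different.

```python
import shutil
import tempfile
from pathlib import Path

# Assumption: hypothetical routing table from extension to destination folder.
ROUTES = {".pdf": "Documents", ".csv": "Documents", ".jpg": "Photos", ".mp4": "Videos"}


def free_path(target: Path) -> Path:
    """Append ' (1)', ' (2)', ... until the name is not already taken."""
    candidate, n = target, 1
    while candidate.exists():
        candidate = target.with_name(f"{target.stem} ({n}){target.suffix}")
        n += 1
    return candidate


def file_downloads(downloads: Path, root: Path) -> dict[str, str]:
    """Move routable files under root and return a log of where they went."""
    moves = {}
    for item in sorted(downloads.iterdir()):
        folder = ROUTES.get(item.suffix.lower())
        if folder is None or not item.is_file():
            continue  # no rule: leave it in Downloads for a human to decide
        dest_dir = root / folder
        dest_dir.mkdir(parents=True, exist_ok=True)
        dest = free_path(dest_dir / item.name)
        shutil.move(str(item), str(dest))
        moves[item.name] = dest.relative_to(root).as_posix()
    return moves


# Demo on a throwaway folder where Documents already holds a form.pdf.
with tempfile.TemporaryDirectory() as tmp:
    root = Path(tmp)
    (root / "Downloads").mkdir()
    (root / "Documents").mkdir()
    (root / "Documents" / "form.pdf").write_text("old")
    (root / "Downloads" / "form.pdf").write_text("new")
    (root / "Downloads" / "setup.dmg").write_text("x")
    log = file_downloads(root / "Downloads", root)
    left = sorted(p.name for p in (root / "Downloads").iterdir())

print(log)   # {'form.pdf': 'Documents/form (1).pdf'}
print(left)  # ['setup.dmg']
```

Leaving unknown types in place keeps a wrong guess from hiding a file. To have Claude design conventions around your own habits, ask: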
"Set up a Downloads folder too, and show me a simple system for where new files should go so this doesn't pile up again."
5. Tricks, tips, and troubleshooting
Where Claude works on your files
Claude reaches only the folders you've connected, with the permissions you've set. A task that runs in the cloud reads and writes those files through the Claude Desktop app, so start it from the desktop app and keep the app open.
Start with one area if you're nervous
If granting full desktop access feels like too much, give Claude access to just your Downloads or Documents folder first. You can always expand access once you see how it works.
Be specific about what you want to keep
Claude will ask before deleting anything that looks important, but if you know certain file types are always junk (like .tmp files or duplicate downloads), mention that upfront. What you get back depends on what you put in: the clearer your rules, the more Claude can do without checking in.
When the summary appears, give it a quick check before you call the job done: confirm the "Cleaned up" list only removed real junk, and open a file or two in the new folders to make sure they landed where you'd look for them. Match the check to the stakes: a skim is enough for screenshots, but a tax form or a contract deserves a closer look.
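To see what a clear junk rule looks like, here is a minimal sketch that flags .tmp files, empty files, and byte-for-byte duplicates (compared by SHA-256 hash) and deletes nothing. Keeping the copy with the shortest name, the function name, and the sample files are assumptions, not Claude's behavior.

```python
import hashlib
import tempfile
from pathlib import Path

JUNK_EXTS = {".tmp"}  # Assumption: list only types you are sure are disposable.


def find_junk(folder: Path) -> dict[str, str]:
    """Map each suspected junk file to a reason. Read-only: removes nothing."""
    junk = {}
    seen = {}  # content hash -> name of the copy being kept
    # Assumption: the shortest name is the original, so it is visited first.
    files = sorted(
        (p for p in folder.iterdir() if p.is_file()),
        key=lambda p: (len(p.name), p.name),
    )
    for path in files:
        if path.suffix.lower() in JUNK_EXTS:
            junk[path.name] = "junk extension"
        elif path.stat().st_size == 0:
            junk[path.name] = "empty file"
        else:
            digest = hashlib.sha256(path.read_bytes()).hexdigest()
            if digest in seen:
                junk[path.name] = f"duplicate of {seen[digest]}"
            else:
                seen[digest] = path.name
    return junk


# Demo on a throwaway folder with hypothetical files.
with tempfile.TemporaryDirectory() as tmp:
    folder = Path(tmp)
    (folder / "draft.tmp").write_text("x")
    (folder / "empty.txt").write_text("")
    (folder / "invoice.pdf").write_text("abc")
    (folder / "invoice (1).pdf").write_text("abc")
    report = find_junk(folder)

for name, reason in report.items():
    print(f"{name}: {reason}")
# draft.tmp: junk extension
# empty.txt: empty file
# invoice (1).pdf: duplicate of invoice.pdf
```

Comparing contents rather than names matters: two files called invoice.pdf and invoice (1).pdf may be different invoices.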
Start another task while this one runs
Organizing a full desktop takes a while. In the meantime, start another task from the sidebar to keep working. The dot or icon beside the cleanup task in the sidebar changes when it needs your attention.
6. Ready to try for yourself?
The next time your desktop gets cluttered, open Claude and let it handle the sorting.