Organize files in Google Drive

Claude in Chrome sorts through your Drive, creates a folder structure, moves files where they belong, and flags duplicates and old files for you to review. You approve the changes instead of doing the sorting yourself.

15 min | Personal | Claude in Chrome

1. Describe the task

Years of files pile up in Google Drive: downloads you never sorted, documents people shared with you, old project folders mixed with random screenshots. Organizing it all feels endless, so it never happens. Claude in Chrome can navigate your Drive, create a folder structure, and move files where they belong while you do something else.

Tell Claude what kind of organization you want, or let it figure out a structure based on what's there. You review the results instead of doing the sorting yourself.

I need to organize my Google Drive by reviewing all files and creating a logical folder structure.

What to do:

  • Scan through my Drive including Downloads, Shared with me, and the root level
  • Create appropriately named folders based on what you find (e.g., by project, file type, or year)
  • Move files into the folders you create
  • Flag anything you're unsure about or think I should delete

Before moving files: Show me your proposed folder structure and any files you're uncertain about. I'll review before you finalize.

2. Give Claude context

Claude works directly in your Google Drive through the browser, using the same interface you would. It can see your files, create folders, and move things around without downloading or uploading anything.

Required context

Log in to Google Drive before starting. If you have specific folders you want to preserve or a naming convention you prefer, mention them in your prompt.

If your Drive is very large, consider asking Claude to start with one section, such as your Downloads or files from the past year. You can expand from there.

3. What Claude creates

Claude reports what it organized, what it moved, and what needs your decision before going further.

Drive Organized

847 files sorted | 12 folders created | 23 items need your review

I went through everything in your Drive and created a structure based on what I found. Here's the new layout:

New Folder Structure

Folder         | Files | What's in it
Work           | 156   | Documents with company names, meeting notes, presentations
Finance        | 89    | Tax docs, receipts, bank statements, invoices
Photos         | 234   | Images and screenshots, organized by year
Personal       | 67    | Travel docs, medical records, insurance
Projects       | 145   | Grouped by project name where I could identify one
Reference      | 52    | Manuals, guides, saved articles
Shared With Me | 73    | Files owned by others (can't move these, but grouped the view)
Archive        | 0     | Empty for now; waiting for your approval on old files

Needs Your Review

Duplicates Found (8 sets)

  • Budget_2023.xlsx — 3 versions, newest is from October 2023
  • Resume.pdf — 4 versions across folders
  • Project_Proposal.docx — 2 identical copies

I haven't deleted anything. Say the word and I'll keep the newest version of each.

Old Files to Consider Archiving (12 files)

  • 6 documents last opened in 2021 or earlier
  • 4 spreadsheets from a project that looks finished
  • 2 PDFs that appear to be outdated versions of current docs

Couldn't Categorize (3 files)

  • Document (3).docx — Appears to be meeting notes but no clear project
  • Untitled.gdoc — Blank document
  • scan0042.pdf — Scanned document, can't determine content

Everything Else

Sorted and in place.

Want me to handle the duplicates, move the old files to Archive, or rename the unclear ones?

4. Follow-up prompts

Continue the conversation with Claude to refine, expand, or explore further.

Remove the duplicates

Clean up redundant copies once you've confirmed which version to keep. Claude can move them to the trash in bulk or one at a time.

Go ahead and move the duplicate files you found to the trash. Keep the most recent version of each.
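
To see what "keep the most recent version" means as a rule, here is a minimal sketch. It is an illustration, not how Claude works internally, and it never touches Google Drive. The function split_duplicates, the record fields, and the sample folders and dates are hypothetical, and it assumes that files with the same name are duplicates.

```python
from collections import defaultdict
from datetime import date


def split_duplicates(files):
    """Return (keep, trash): the newest file per name, and all older copies."""
    # Assumption: files that share a name count as duplicates.
    groups = defaultdict(list)
    for f in files:
        groups[f["name"]].append(f)

    keep, trash = [], []
    for group in groups.values():
        # Sort newest first, so index 0 is the copy to keep.
        group.sort(key=lambda f: f["modified"], reverse=True)
        keep.append(group[0])
        trash.extend(group[1:])
    return keep, trash


# Hypothetical sample records, not real Drive data.
files = [
    {"folder": "Downloads", "name": "Budget_2023.xlsx", "modified": date(2023, 3, 14)},
    {"folder": "Finance", "name": "Budget_2023.xlsx", "modified": date(2023, 10, 5)},
    {"folder": "Personal", "name": "Resume.pdf", "modified": date(2022, 1, 20)},
]

keep, trash = split_duplicates(files)
print([f["folder"] + "/" + f["name"] for f in trash])
# ['Downloads/Budget_2023.xlsx']
```

Two files can share a name and still hold different content, and the newest copy is not always the one you want, so confirm each set before anything goes to the trash.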

Archive old files

Move untouched files out of your main view without deleting them. Useful for anything you might need later but don't want cluttering your folders.

Move everything that hasn't been opened in over a year to an Archive folder. I'll look through it later but get it out of my main view.
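
The archive rule in that prompt comes down to a date cutoff. The minimal sketch here only illustrates the rule and does not connect to Drive or reflect how Claude applies it. The function files_to_archive, the field names, and the sample files and dates are hypothetical, and it assumes "over a year" means more than 365 days.

```python
from datetime import date, timedelta


def files_to_archive(files, today, max_age_days=365):
    """Return names of files last opened more than max_age_days before today."""
    # Assumption: "over a year" means strictly more than 365 days.
    cutoff = today - timedelta(days=max_age_days)
    return [f["name"] for f in files if f["last_opened"] < cutoff]


# Hypothetical sample records, not real Drive data.
files = [
    {"name": "notes_2021.docx", "last_opened": date(2021, 6, 1)},
    {"name": "invoice.pdf", "last_opened": date(2024, 2, 10)},
]

print(files_to_archive(files, today=date(2024, 5, 1)))
# ['notes_2021.docx']
```

If a year is too long or too short for your files, state a different cutoff in the prompt.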

Rename files consistently

Replace generic names with descriptive ones based on file contents, so files are easier to find in search later.

A lot of these files have useless names like 'Document (3)' or 'Screenshot 2023-04-12'. Can you rename them based on what's actually in them?

5. Tricks, tips, and troubleshooting

Save your organization system as a skill

Once you've refined your folder structure preferences, ask Claude to save your prompt as a skill with a name like drive-organize. Include your preferred folder names and file categories so future cleanups match your system. Next time, type "/" and select it. If you still have the classic side panel, click the shortcut icon below your prompt to save it as a shortcut instead.

Schedule monthly maintenance

To run this workflow on a schedule, open Claude Desktop and set up a scheduled task with the same prompt, plus a line asking Claude to use Claude in Chrome. Set the task to require your computer. It works only while your computer is awake, with Claude Desktop and Chrome open. Claude runs the workflow automatically and notifies you when there's something to review. A regular scan for new unsorted files and duplicates keeps your Drive organized over the long term.

Check the list before you delete

The first prompt on this page asks Claude to flag anything it thinks you should delete. Check that list before you ask Claude to remove duplicates, because Claude may not ask again for each file. Have Claude move files to the trash, and empty the trash yourself.

New chats often start in Auto mode, where Claude may act without asking. For more control, switch to "Manual" ("Manually approve" in some menus) and choose "Allow once" instead of allowing the whole site. One approval can still cover several steps. If you still have the classic side panel, use "Ask before acting" rather than "Act without asking," and read the plan before you approve it.

6. Ready to try for yourself?

Claude in Chrome is available to all paid subscribers. Install the extension and open Google Drive in Chrome. Claude works with your existing login, so there are no API keys or integrations to set up. Start with one folder to see how Claude organizes it before tackling your whole Drive.