Organize your business finances

Create spreadsheets that bring clarity to your finances. Spot trends, filter what matters, and understand what your numbers are telling you.

15 min · Finance · Claude

1. Describe the task

Claude can create spreadsheets tailored to your needs, choosing features such as filters, summaries, and charts to match the questions you want answered.

Tell Claude about your freelance business and the metrics that matter to you. Provide your invoice data, even if it's incomplete or messy, and ask for a dashboard that helps you make smarter business decisions.

I need help organizing my freelance invoices from this year. I'm uploading my invoice file. It has the date, client name, what the project was, and how much I invoiced. Formatting is inconsistent because I've been adding to it all year.

Can you create a cleaner version with a dashboard that shows my total income, breaks it down by month, and lists my clients by who's paid me the most. Add sparklines and data visualizations showing trends over time at a glance. I want to be able to filter and sort to find specific invoices when I need them. If you notice nuance in the data, leave cell comments for more context.

Make this a sophisticated financial dashboard with a "quiet luxury", editorial aesthetic—muted sage green accent, abundant whitespace, restrained typography. You may need to write a Python script using xlsxwriter to get the sparklines and advanced features working.
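
The three summaries in this prompt (total income, income by month, and a client ranking) are simple aggregations. Here is a minimal sketch of one way to compute them, not the script Claude would necessarily write. The summarize function, the field names, and the sample rows are hypothetical, and it assumes the dates and amounts are already clean.

```python
from collections import defaultdict
from datetime import date
from decimal import Decimal


def summarize(invoices):
    """Hypothetical helper: return the total, monthly totals, and client ranking."""
    by_month = defaultdict(Decimal)
    by_client = defaultdict(Decimal)
    for inv in invoices:
        # "YYYY-MM" keys sort chronologically as plain strings.
        by_month[inv["date"].strftime("%Y-%m")] += inv["amount"]
        by_client[inv["client"]] += inv["amount"]
    total = sum(by_month.values(), Decimal(0))
    months = sorted(by_month.items())
    # Largest client first.
    ranking = sorted(by_client.items(), key=lambda item: item[1], reverse=True)
    return total, months, ranking


# Placeholder rows; the field names are assumptions for illustration.
sample = [
    {"date": date(2025, 1, 10), "client": "Client A", "amount": Decimal("1200")},
    {"date": date(2025, 1, 22), "client": "Client B", "amount": Decimal("800")},
    {"date": date(2025, 2, 5), "client": "Client B", "amount": Decimal("950")},
]

total, months, ranking = summarize(sample)
print(total)          # 2950
print(ranking[0][0])  # Client B
```

The file described in the prompt records amounts invoiced, so this ranking reflects what each client was billed. Ranking by what clients actually paid would need a payment status column.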

2. Give Claude context

Give Claude your business records, such as invoices, so it can analyze and organize them, then add spreadsheet features that make the data easier to understand.

Required context

Upload your spreadsheet or CSV file with your invoice data.
Click the (+) in the chat bar to browse your files, or drag and drop them into the chat box.

Attached file: Invoice files

3. What Claude creates

Claude organizes your data and adds filters, frozen headers, trend charts, and formatting that make the spreadsheet easy to use.

Done! I've created your freelance finances dashboard tracking November 2025.

Key highlights:

  • Strong month: $22,200 income (well above your 6-month average of $8,683)
  • Year-to-date: $99,000 across five active clients
  • Your top performers: Acme Corp ($25,900 YTD) and Venture Design Co ($23,700 YTD)

The dashboard shows your income allocation automatically: 30% to taxes ($6,660), 15% to your buffer ($3,330), 10% to equipment ($2,220), with $8,850 as take-home pay (39.9% of gross).

The quarterly breakdown lets you see client trends at a glance—Venture Design Co is ramping up while others stay steady. The sage green highlights on totals make it easy to scan your key numbers quickly.
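
It is worth checking that the figures in a generated summary add up. This short sketch recomputes the allocation using only the income, percentages, and take-home pay quoted in the response; the variable names are illustrative.

```python
from decimal import Decimal

income = Decimal("22200")             # November income from the summary
reported_take_home = Decimal("8850")  # take-home pay from the summary
rates = {
    "taxes": Decimal("0.30"),
    "buffer": Decimal("0.15"),
    "equipment": Decimal("0.10"),
}

# Each bucket is a fixed share of gross income.
allocations = {name: income * rate for name, rate in rates.items()}

# What is left after the three listed buckets.
remainder = income - sum(allocations.values())
not_itemized = remainder - reported_take_home
take_home_share = reported_take_home / income * 100

print(f"{remainder:,.0f}")        # 9,990
print(f"{not_itemized:,.0f}")     # 1,140
print(f"{take_home_share:.1f}%")  # 39.9%
```

The three allocations and the 39.9% share match the summary, but the allocations leave $9,990 rather than $8,850. The $1,140 difference isn't itemized, so a gap like this is a good thing to ask Claude about in a follow-up.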

4. Follow-up prompts

Continue the conversation with Claude to refine, expand, or explore further.

Ask for additions and revisions

After seeing the dashboard, you can request improvements such as new calculations, additional tabs, or extra features without starting from scratch.

Can you add a column showing how many days it's been since each invoice? I want to see which pending payments are getting old.
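
The requested column is a date subtraction plus a flag for old unpaid invoices. A minimal sketch follows, assuming a status field and a 30-day threshold, neither of which is in the invoice file described earlier. The add_age function and the sample rows are hypothetical.

```python
from datetime import date


def add_age(invoices, today, stale_after=30):
    """Hypothetical helper: add the age in days and flag old pending invoices."""
    rows = []
    for inv in invoices:
        days = (today - inv["date"]).days
        # Assumption: "pending" marks an unpaid invoice; 30 days is an arbitrary cutoff.
        stale = inv["status"] == "pending" and days > stale_after
        rows.append({**inv, "days": days, "stale": stale})
    # Oldest invoices first.
    return sorted(rows, key=lambda row: row["days"], reverse=True)


# Placeholder rows for illustration.
sample = [
    {"date": date(2025, 11, 20), "client": "Client A", "status": "pending"},
    {"date": date(2025, 10, 15), "client": "Client B", "status": "pending"},
    {"date": date(2025, 9, 1), "client": "Client C", "status": "paid"},
]

aged = add_age(sample, today=date(2025, 12, 1))
print([row["days"] for row in aged])                    # [91, 47, 11]
print([row["client"] for row in aged if row["stale"]])  # ['Client B']
```

Values computed this way are fixed on the day the script runs. To keep the column current, ask for a live spreadsheet formula instead, such as =TODAY()-A2 if the invoice date is in cell A2.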

Update with new data

Upload new invoice records along with your dashboard file, and Claude will add the latest data while keeping the same formatting and features.

Here's my dashboard from last month and my new December invoices. Can you add the new data and update the monthly totals?
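
One risk when adding a new month is counting an invoice twice because it appears in both files. This sketch shows one way to guard against that before recomputing the monthly totals. It assumes there is no invoice number, so rows are matched on date, client, project, and amount; the function names and sample rows are hypothetical.

```python
from collections import defaultdict
from datetime import date


def invoice_key(inv):
    # Assumption: these four fields together identify an invoice.
    return (inv["date"], inv["client"].strip().lower(),
            inv["project"].strip().lower(), inv["amount"])


def merge_invoices(existing, new):
    """Hypothetical helper: append new rows that are not already present."""
    seen = {invoice_key(inv) for inv in existing}
    added = [inv for inv in new if invoice_key(inv) not in seen]
    return sorted(existing + added, key=lambda inv: inv["date"])


def monthly_totals(invoices):
    """Recompute every month from the merged rows instead of patching old totals."""
    totals = defaultdict(int)
    for inv in invoices:
        totals[inv["date"].strftime("%Y-%m")] += inv["amount"]
    return dict(totals)


# Placeholder rows; the November invoice appears in both lists.
existing = [
    {"date": date(2025, 11, 28), "client": "Client A", "project": "Logo", "amount": 500},
]
december = [
    {"date": date(2025, 11, 28), "client": "client a", "project": "Logo", "amount": 500},
    {"date": date(2025, 12, 3), "client": "Client B", "project": "Audit", "amount": 900},
]

merged = merge_invoices(existing, december)
print(monthly_totals(merged))  # {'2025-11': 500, '2025-12': 900}
```

If your records include invoice numbers, they make a safer key, since two separate invoices can share the same date, client, project, and amount.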

5. Tricks, tips, and troubleshooting

Download the file to see all the features

The chat preview shows the basic data structure, but the formatting and interactive features appear only once you open the file. There you can see the typography, frozen headers, clickable filters on each column, and small trend charts. The preview gives you a sense of the content; the downloaded file has the full functionality.
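
Frozen headers and filters are settings stored inside the .xlsx file, separate from the cell values, so a viewer has to support them before you see them. The sketch below, which assumes xlsxwriter is installed, turns both on and then looks inside the file to confirm they were saved. The write_invoice_sheet function, column layout, and rows are hypothetical.

```python
import io
import zipfile
from datetime import date

import xlsxwriter


def write_invoice_sheet(target, rows):
    """Hypothetical helper: write invoices with a frozen, filterable header row."""
    workbook = xlsxwriter.Workbook(target, {"in_memory": True})
    sheet = workbook.add_worksheet("Invoices")
    header = workbook.add_format({"bold": True, "bottom": 1})
    date_fmt = workbook.add_format({"num_format": "yyyy-mm-dd"})
    money = workbook.add_format({"num_format": "$#,##0.00"})

    sheet.write_row(0, 0, ["Date", "Client", "Project", "Amount"], header)
    for r, (day, client, project, amount) in enumerate(rows, start=1):
        sheet.write_datetime(r, 0, day, date_fmt)
        sheet.write_string(r, 1, client)
        sheet.write_string(r, 2, project)
        sheet.write_number(r, 3, amount, money)

    sheet.set_column(0, 3, 18)            # widen columns A to D
    sheet.freeze_panes(1, 0)              # keep the header visible when scrolling
    sheet.autofilter(0, 0, len(rows), 3)  # filter buttons on every column
    workbook.close()


# Placeholder rows, written to memory instead of disk.
buffer = io.BytesIO()
write_invoice_sheet(buffer, [
    (date(2025, 1, 10), "Client A", "Logo", 1200),
    (date(2025, 2, 5), "Client B", "Audit", 950),
])

# An .xlsx file is a zip archive of XML parts; read the worksheet part.
xml = zipfile.ZipFile(buffer).read("xl/worksheets/sheet1.xml").decode("utf-8")
print('state="frozen"' in xml, "<autoFilter" in xml)  # True True
```

Pass a filename such as invoices.xlsx instead of the buffer to save a copy you can open in a spreadsheet app.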

Request specific features

Some advanced features require Claude to use software packages, which work like specialized toolkits. For spreadsheet files, mentioning 'xlsxwriter' in your prompt points Claude to a Python package that supports sparklines (small inline trend charts), advanced conditional formatting, and detailed chart styling.
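
For a sense of what such a script might contain, here is a minimal sketch that adds a sparkline and a data bar (a type of conditional formatting) for each client. It assumes xlsxwriter is installed. The write_dashboard function, the sheet layout, the hex value used for sage green, and the numbers are all placeholders.

```python
import io

import xlsxwriter
from xlsxwriter.utility import xl_range

SAGE = "#9CAF88"  # assumed hex value for a muted sage green


def write_dashboard(target, months, income_by_client):
    """Hypothetical helper: one row per client with a total and a trend line."""
    workbook = xlsxwriter.Workbook(target, {"in_memory": True})
    sheet = workbook.add_worksheet("Dashboard")
    money = workbook.add_format({"num_format": "$#,##0"})
    total_col = len(months) + 1
    trend_col = total_col + 1

    sheet.write_row(0, 0, ["Client", *months, "Total", "Trend"])
    for r, (client, values) in enumerate(income_by_client.items(), start=1):
        cells = xl_range(r, 1, r, len(months))  # the monthly cells in this row
        sheet.write_string(r, 0, client)
        sheet.write_row(r, 1, values, money)
        # The last argument stores a result for viewers that don't recalculate.
        sheet.write_formula(r, total_col, f"=SUM({cells})", money, sum(values))
        sheet.add_sparkline(r, trend_col, {
            "range": f"Dashboard!{cells}",
            "series_color": SAGE,
            "high_point": True,  # mark the best month
        })

    # Bars in the Total column, scaled relative to the other clients.
    sheet.conditional_format(1, total_col, len(income_by_client), total_col, {
        "type": "data_bar",
        "bar_color": SAGE,
        "bar_solid": True,
    })
    workbook.close()


# Placeholder figures, written to memory instead of disk.
buffer = io.BytesIO()
write_dashboard(buffer, ["Jan", "Feb", "Mar"], {
    "Client A": [1200, 900, 1500],
    "Client B": [400, 800, 1600],
})
```

Because each total is a formula and each sparkline points at a cell range, both update when you edit the monthly figures in Excel.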

Upload data as-is

Claude can handle messy data, including inconsistent date formats, blank rows, notes in cells, and mixed formatting. However you've been tracking invoices, upload the file as it is. Claude cleans it up along the way, so focus on including all your records rather than formatting them perfectly beforehand.
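
To show what that cleanup can involve, this sketch normalizes dates, skips blank rows, separates notes from amounts, and sets aside anything it can't read. It is one possible approach rather than Claude's actual process; the column names, accepted date formats, helper functions, and sample rows are assumptions.

```python
import csv
import io
import re
from datetime import datetime
from decimal import Decimal

# Assumed column names and date formats (slashes are read as month/day/year).
COLUMNS = ("date", "client", "project", "amount")
DATE_FORMATS = ("%Y-%m-%d", "%m/%d/%Y", "%b %d, %Y")
# Optional "$", a number, then an optional note after whitespace.
AMOUNT = re.compile(r"\$?\s*(\d[\d,]*(?:\.\d+)?)(?:\s+(.*))?")


def parse_date(text):
    """Return a date for the first format that matches, or None."""
    for fmt in DATE_FORMATS:
        try:
            return datetime.strptime(text, fmt).date()
        except ValueError:
            continue
    return None


def clean_invoices(csv_text):
    """Hypothetical helper: return (clean rows, rows needing manual review)."""
    clean, review = [], []
    for raw in csv.DictReader(io.StringIO(csv_text)):
        # Collapse stray whitespace; treat missing cells as empty.
        row = {col: " ".join((raw.get(col) or "").split()) for col in COLUMNS}
        if not any(row.values()):
            continue  # blank row
        day = parse_date(row["date"])
        match = AMOUNT.fullmatch(row["amount"])
        if day is None or match is None:
            review.append(row)  # keep it for a person to check
            continue
        clean.append({**row, "date": day,
                      "amount": Decimal(match.group(1).replace(",", "")),
                      "note": match.group(2) or ""})
    return clean, review


# Placeholder file contents.
messy = """date,client,project,amount
2025-01-15,Client A,Logo,"$1,200"
,,,
02/03/2025,  Client  A ,Website,850.50 paid late
sometime in March,Client B,Audit,400
"""

clean, review = clean_invoices(messy)
print(len(clean), len(review))  # 2 1
```

A date like 02/03/2025 could mean February 3 or March 2, so it helps to tell Claude which order you use.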

6. Ready to try for yourself?

Claude can help you organize your data into spreadsheets that fit how you work. Whether you're tracking invoices, expenses, or projects, it can build a file with the features that job calls for.