Organize your legal workflows using Projects

Stop explaining your review standards for every contract. Claude Projects let you upload your playbooks once and reference them automatically across hundreds of reviews.

15 min | Legal | Claude

1. Describe the task

Contract reviews at scale demand consistency, but playbooks live in shared drives and tribal knowledge stays in senior associates' heads. Projects in Claude address this by giving you persistent context. Upload your playbook, templates, and term lists once, and Claude references them automatically in every conversation within that Project. The following prompt asks Claude to create a standards guide and project instructions for your team.

I'm setting up a Project for NDA reviews at our firm. We handle about 30 NDAs a week and I want Claude to reference our standard terms, flag deviations, and maintain consistency in our review comments.

I've uploaded our NDA playbook, our standard mutual NDA template, and our list of unacceptable terms. Analyze these documents and create an NDA Review Standards Guide that captures the voice, tone, and structure we use throughout our writing. Make this a professional reference document I can upload to the Project knowledge, so Claude can reference it during every review.

Then help me craft optimized project instructions I can paste into the custom instructions field—instructions that tell Claude to reference the standards guide and apply our approach.

2. Give Claude context

Add your documents or connect your document storage so Claude can access your playbooks, templates, and term lists directly. The more complete your reference materials, the more accurately Claude captures your firm's standards and approach.

Required context

Upload core reference materials: At minimum, provide your review playbook or guidelines, a standard template showing your preferred language, and any lists of prohibited or flagged terms.

Optional context

Enable Google Drive integration: Claude can pull your playbooks, templates, and term lists directly from shared drives.

Other document connectors: If you store documents elsewhere, you can connect Microsoft 365, Notion, or Box accounts, or use other connectors to give Claude access to your documentation.

Sample redlines or review comments: If you have examples of completed reviews, these help Claude learn your commenting style and severity calibrations.
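
Before uploading, it can help to confirm that your folder covers each kind of material listed above. The script below is a minimal sketch of such a check, assuming your filenames contain recognizable keywords. The category names, keywords, filenames, and the `missing_categories` helper are all hypothetical and are not part of Claude.

```python
from pathlib import Path

# Hypothetical categories and filename keywords; adjust to your firm's naming.
REQUIRED = {
    "playbook": ("playbook", "guidelines"),
    "template": ("template",),
    "term list": ("unacceptable", "prohibited", "flagged"),
}
OPTIONAL = {"sample reviews": ("redline", "comments")}


def missing_categories(filenames, categories):
    """Return the categories whose keywords appear in no filename (case-insensitive)."""
    stems = [Path(name).stem.lower() for name in filenames]
    return [
        category
        for category, keywords in categories.items()
        if not any(kw in stem for stem in stems for kw in keywords)
    ]


files = ["NDA_Playbook.docx", "Mutual_NDA_Template.docx"]  # hypothetical filenames
print(missing_categories(files, REQUIRED))  # ['term list']
print(missing_categories(files, OPTIONAL))  # ['sample reviews']
```

Matching on filenames only shows that a document exists, not that it is current, so someone should still confirm each file is the latest version.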

3. What Claude creates

Claude analyzes your reference materials, identifies patterns in your review approach, and produces two files: a standards guide for your Project knowledge and ready-to-paste custom instructions.

I've analyzed your NDA playbook, mutual template, and unacceptable terms list. Here's what I found:

Patterns in your review approach:

Your firm uses a direct, business-impact focused tone that's solution-oriented rather than just flagging problems. Comments follow a consistent three-part structure: issue identification, risk level, and recommendation with alternative language. Severity indicators are calibrated to actual risk, and terminology stays consistent across documents.

I've created two files for your NDA Review Project:

1. NDA Review Standards Guide (Word document)

A 7-page professional reference document that captures Meridian's approach, including:

  • Voice and tone principles with specific examples
  • Three-part comment structure with sample markup
  • Severity indicator definitions and usage guidelines
  • Complete standard terms reference (confidential information definition, carve-outs, survival periods, return/destruction standards)
  • Unacceptable terms tables organized by Critical and High risk
  • Inappropriate scope expansion flags
  • Escalation triggers
  • Quality standards checklist

2. Project Instructions (Markdown file)

Ready-to-paste custom instructions that tell Claude to reference the Standards Guide for every review, apply the three-part comment structure consistently, use correct severity indicators, flag escalation triggers explicitly, and run a quality checklist before delivering.

[Project instructions.md]

To set up your Project:

  1. Create a new Project in Claude
  2. Upload the Standards Guide to Project knowledge
  3. Paste the instructions from the markdown file into the custom instructions field
  4. Optionally add your standard mutual NDA template for comparison reference

Each review will now reference your standards automatically.
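
To make the three-part comment structure concrete, here is a minimal sketch of one way to represent it. Critical and High come from the sample guide; the Medium and Low levels, the class and field names, the rule that Critical issues escalate, and the sample comment are assumptions for illustration only.

```python
from dataclasses import dataclass
from enum import IntEnum


class Severity(IntEnum):
    LOW = 1       # assumed level
    MEDIUM = 2    # assumed level
    HIGH = 3
    CRITICAL = 4


@dataclass(frozen=True)
class ReviewComment:
    """Hypothetical record for one review comment."""
    issue: str                 # part 1: issue identification
    risk: Severity             # part 2: risk level
    recommendation: str        # part 3: recommendation...
    alternative_language: str  # ...with alternative language

    def needs_escalation(self) -> bool:
        # Assumed rule: only Critical issues escalate.
        return self.risk is Severity.CRITICAL

    def render(self) -> str:
        """Format the comment as three labeled lines."""
        return (
            f"Issue: {self.issue}\n"
            f"Risk: {self.risk.name.title()}\n"
            f"Recommendation: {self.recommendation} "
            f"Use: {self.alternative_language}"
        )


# Hypothetical comment; the bracketed text stands in for your own clause.
comment = ReviewComment(
    issue="Survival period differs from our standard.",
    risk=Severity.HIGH,
    recommendation="Replace the clause.",
    alternative_language="[standard survival clause]",
)
print(comment.render())
```

Making every field mandatory mirrors the goal of the standards guide: a comment without a risk level or alternative language is incomplete.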

4. Follow-up prompts

Continue the conversation with Claude to refine, expand, or explore further.

Test the setup with a real NDA in a Project

Create a new Project, upload the Standards Guide to the knowledge base, and paste your custom instructions into the Project settings. Upload an NDA to see how Claude applies your standards, then refine any instructions that need adjustment.

Here's an NDA we received yesterday from a potential vendor. Review it against our standards guide and flag any deviations. Format your comments the way our associates would, with risk level and recommended alternative language for each issue.

Expand to other contract types

Once your NDA workflow is running, replicate the approach for other high-volume agreements.

We also review about 15 MSAs per month. I'm uploading our MSA playbook and template. Create a separate standards guide for MSA reviews following the same structure as the NDA guide, and give me project instructions I can use for a new MSA Review Project.
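
If you end up with several review Projects, keeping their instructions parallel makes them easier to maintain. The sketch below fills one shared template per contract type, using the five behaviors described for the NDA instructions. The wording and the `build_instructions` helper are hypothetical; the file Claude generates for you will likely be more detailed.

```python
# Hypothetical wording, based on the five behaviors listed for the NDA instructions.
RULES = (
    "Reference the {kind} Review Standards Guide for every review.",
    "Write each comment as issue, risk level, and recommendation with alternative language.",
    "Use the severity indicators defined in the guide.",
    "Flag escalation triggers explicitly.",
    "Run the quality checklist before delivering.",
)


def build_instructions(kind: str) -> str:
    """Return numbered project instructions for one contract type."""
    return "\n".join(
        f"{number}. {rule.format(kind=kind)}"
        for number, rule in enumerate(RULES, start=1)
    )


for contract_type in ("NDA", "MSA"):
    print(build_instructions(contract_type), end="\n\n")
```

With this split, the review process stays in the instructions and the contract-specific terms stay in each standards guide.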

Create a training resource for new associates

Turn your systematized approach into onboarding material.

Based on the NDA standards guide, create a training document for new associates joining the contracts team. It should explain our review philosophy, walk through the workflow, and include 3-4 annotated examples showing how we'd handle common issues. Make it something they can reference during their first few weeks.

5. Tricks, tips, and troubleshooting

Start with your best-documented process

If your playbook is thorough and your templates are up to date, Claude's standards guide will be stronger. If you're working from informal tribal knowledge, consider using this as an opportunity to formalize your approach first, then have Claude systematize it.

Teams can share Projects and their configurations

On Team and Enterprise plans, share the Project so colleagues get the same setup. Everyone reviews against identical standards without each person configuring their own approach. When standards change, update the knowledge base once, and the change propagates to all users.

Test with real documents before going live

After setup, run 3-5 previously reviewed NDAs through the Project and compare Claude's output to how your associates actually handled them. Note where Claude misses nuance or applies the wrong severity level, then refine your custom instructions. Because the same instructions apply to every review, ten minutes of calibration can prevent hundreds of inconsistent reviews.
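
One way to structure that comparison is to list each issue and its severity from both reviews, then sort the differences into buckets. This is a minimal sketch, assuming you label issues by hand with matching names. The four-level scale, the `calibrate` helper, and the sample entries are hypothetical, not real review results.

```python
# Assumed severity scale; substitute your firm's own levels.
RANK = {"low": 1, "medium": 2, "high": 3, "critical": 4}


def calibrate(associate, claude):
    """Compare two {issue: severity} mappings, treating the associate's as the baseline."""
    shared = associate.keys() & claude.keys()
    return {
        "missed": sorted(associate.keys() - claude.keys()),  # only the associate flagged
        "extra": sorted(claude.keys() - associate.keys()),   # only Claude flagged
        "underrated": sorted(i for i in shared if RANK[claude[i]] < RANK[associate[i]]),
        "overrated": sorted(i for i in shared if RANK[claude[i]] > RANK[associate[i]]),
    }


# Hypothetical labels for a single NDA.
associate = {"survival period": "high", "carve-outs": "critical", "return/destruction": "medium"}
claude = {"survival period": "high", "carve-outs": "high", "scope expansion": "low"}

report = calibrate(associate, claude)
print(report["missed"])      # ['return/destruction']
print(report["underrated"])  # ['carve-outs']
```

Missed and underrated issues are probably the ones to fix first, since they let risk through. Extra issues deserve a look too, as some may be valid catches.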

Claude can work in your file formats

Legal documents typically need to stay in .docx for redlining and collaboration. Claude can analyze Word documents and produce outputs in the same format, so deliverables slot directly into your existing workflow without conversion.
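
A .docx file is a ZIP archive of XML parts, so you can spot-check a deliverable before circulating it. The sketch below counts paragraphs and tracked-change elements, assuming the main text lives at the conventional path `word/document.xml`. The `summarize_docx` helper and the sample document are hypothetical, and whether a given output contains tracked changes is something to verify rather than assume.

```python
import io
import xml.etree.ElementTree as ET
import zipfile

NS = "http://schemas.openxmlformats.org/wordprocessingml/2006/main"


def summarize_docx(source):
    """Count paragraph, tracked-insertion, and tracked-deletion elements."""
    with zipfile.ZipFile(source) as archive:
        # Assumption: the main part uses the conventional name.
        root = ET.fromstring(archive.read("word/document.xml"))
    tags = {"paragraphs": "p", "insertions": "ins", "deletions": "del"}
    return {
        label: sum(1 for _ in root.iter(f"{{{NS}}}{tag}"))
        for label, tag in tags.items()
    }


# Hypothetical stand-in: a ZIP holding only the main part, not a full Word file.
sample_xml = (
    f'<w:document xmlns:w="{NS}"><w:body><w:p>'
    "<w:del><w:r><w:delText>old</w:delText></w:r></w:del>"
    "<w:ins><w:r><w:t>new</w:t></w:r></w:ins>"
    "</w:p></w:body></w:document>"
)
buffer = io.BytesIO()
with zipfile.ZipFile(buffer, "w") as archive:
    archive.writestr("word/document.xml", sample_xml)

print(summarize_docx(buffer))  # {'paragraphs': 1, 'insertions': 1, 'deletions': 1}
```

To check a real file, pass its path instead of the buffer. The counts are of XML elements, so they may not match the number of changes Word displays.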

The same approach works beyond legal

Marketing teams can document brand voice. Finance teams can capture reporting standards. Research teams can codify methodology. In any domain with established practices, the resulting standards guide and instructions become infrastructure for consistent AI-assisted work.

6. Ready to try for yourself?

Upload your NDA playbook and get started with your first Project. Once you've calibrated the workflow, you can expand to MSAs, vendor agreements, and employee contracts, building a Project for each high-volume legal process.