Outside counsel management

Off-pattern entries and budget drift surfaced before the partner call.

10 min · Legal · Claude Cowork

Set up

Connect your tools

Claude can do more when it works directly with your systems, and you control its permissions and access.

Add a connector for each tool you want Claude to use.

iManage
Matter files, budgets, and invoice history so the variance check runs against the system of record.
NetDocuments
Matter workspaces and billing detail so off-pattern entries are checked against your guidelines, not a sample.
Microsoft 365
The variance table lands as an Excel workbook and the talking points as a Word document, ready for the partner conversation.

Set the working folder

Put your outside counsel billing guidelines and the matter budget tracker in one folder on your machine. In the Claude desktop app, choose Add folder and select it. Save it as a project so your guidelines, instructions, and memory stay attached for the next firm review. Claude reads from the folder and writes the variance table and talking points back to it.

Legal-Ops / OC-Review-Q2
outside-counsel-billing-guidelines.pdf · Jan 6, 2026 · 312 KB
matter-budgets-FY26.xlsx · Apr 30, 2026 · 88 KB

In Cowork’s chat bar: Legal-Ops / OC-Review-Q2

The prompt

Copy this into Claude

Pull the billing and matter data for this firm from the connected matter system. Flag entries that are off-pattern against our billing guidelines, list every matter drifting against its budget with the variance and driver, and draft the talking points for the relationship-partner conversation.

Why this works

Prompt

Check against your guidelines, not a generic rule. "Off-pattern against our billing guidelines" means each flag traces to your own block-billing or staffing rule, not a textbook one.
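
To make "off-pattern" concrete, here is a minimal sketch of two guideline checks. It is an illustration, not how Claude performs the review. The Entry fields, the flag_entry helper, the one-task limit, and the shortcut of treating semicolons as task separators are all assumptions; your guidelines define the real rules.

```python
from dataclasses import dataclass


@dataclass
class Entry:
    """Hypothetical time entry; the field names are assumptions."""
    timekeeper: str
    hours: float
    narrative: str


# Assumed guideline: one task per time entry.
MAX_TASKS_PER_ENTRY = 1


def flag_entry(entry: Entry, approved: set) -> list:
    """Hypothetical helper: return the names of the rules this entry breaks."""
    flags = []
    # Assumption: semicolons separate tasks in the narrative.
    tasks = [part for part in entry.narrative.split(";") if part.strip()]
    if len(tasks) > MAX_TASKS_PER_ENTRY:
        flags.append("block billing")
    # Assumed staffing rule: only pre-approved timekeepers may bill.
    if entry.timekeeper not in approved:
        flags.append("unapproved timekeeper")
    return flags


# Placeholder data for illustration only.
entry = Entry("Associate B", 6.5, "Draft motion; call with client; review exhibits")
print(flag_entry(entry, {"Partner A"}))  # ['block billing', 'unapproved timekeeper']
```

Returning the rule name rather than a yes/no keeps each flag traceable to a specific guideline.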

Prompt

Ask for the variance and the driver. A matter over budget is a number; why it's over is the conversation, so each row names the activity that pushed it.
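
A minimal sketch of one row in the variance table, assuming budget and spend are both broken out by activity. The variance_row helper, the activity names, and the amounts are hypothetical, and defining the driver as the activity that moved furthest in the direction of the overall variance is an assumption, not Claude's method.

```python
def variance_row(matter: str, budget: dict, actual: dict) -> dict:
    """Hypothetical helper: budget and actual map activity -> amount."""
    total_budget = sum(budget.values())
    variance = sum(actual.values()) - total_budget
    # Per-activity difference; an activity missing on one side counts as zero.
    deltas = {
        activity: actual.get(activity, 0) - budget.get(activity, 0)
        for activity in sorted(budget.keys() | actual.keys())
    }
    # Assumption: the driver is the largest overrun when over budget,
    # or the largest underrun when under budget.
    pick = max if variance >= 0 else min
    return {
        "matter": matter,
        "variance": variance,
        "variance_pct": round(100 * variance / total_budget, 1) if total_budget else None,
        "driver": pick(deltas, key=deltas.get),
    }


# Placeholder figures for illustration only.
row = variance_row(
    "Matter A",
    budget={"discovery": 40000, "motions": 20000},
    actual={"discovery": 55000, "motions": 17000},
)
print(row["variance"], row["variance_pct"], row["driver"])  # 12000 20.0 discovery
```

In this made-up case the matter is 12,000 over in total, but discovery alone is 15,000 over and is partly masked by an underrun on motions.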

Prompt

End with the deliverable. "Draft the talking points" turns the analysis into the prep you'd write anyway, so the partner conversation starts from substance.

Source

Pull from the matter system directly. The iManage or NetDocuments connector means the review covers every matter and invoice, not just the ones that made it into a spreadsheet.

Get a better draft

Practice

Add an example to match. Drop a prior partner-review memo into the folder and Claude matches your structure and tone.

Practice

Ask it to flag uncertainty. Add "flag anything you're not confident about" so you know which entries to verify against the invoice before you raise them.

Make Claude work for you

Once the prompt produces the review the way you want it, tell Claude your variance thresholds and your talking-point format, then turn what you've done into your own skill. After a few minutes of conversation, the skill runs with your guidelines and format from then on.

Make what we've done in this task so far into a skill called /counsel-spend-review.

Review the skill, and save it if Claude hasn't already.
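
When you review the skill, check that the variance thresholds are stated precisely enough to apply the same way every time. A minimal sketch of one possible rule, assuming a matter counts as drifting only when it crosses both a percentage and an absolute limit. The is_drifting helper and both values are hypothetical placeholders for your own thresholds.

```python
# Assumed thresholds; substitute your own.
PCT_THRESHOLD = 0.10   # 10% of budget
ABS_THRESHOLD = 5000   # in the budget's currency


def is_drifting(budget: float, actual: float) -> bool:
    """Hypothetical rule: flag over- or under-spend that crosses both limits."""
    gap = abs(actual - budget)
    if gap < ABS_THRESHOLD:
        return False
    # With no budget there is no percentage, so the absolute limit decides.
    return budget == 0 or gap / budget >= PCT_THRESHOLD


# Placeholder figures for illustration only.
print(is_drifting(60000, 72000))    # True: 20% and 12,000 over
print(is_drifting(10000, 12000))    # False: 20% but only 2,000 over
print(is_drifting(500000, 520000))  # False: 20,000 over but only 4%
```

Requiring both limits keeps small matters with large percentages, and large matters with small percentages, off the talking points.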

Make it repeatable

Run it before every partner review

The variance table and talking points should be waiting before the partner review, not built the night before. Ask Claude to set up a scheduled task, or create one from Scheduled in the sidebar, so /counsel-spend-review runs monthly across every panel firm.

Set up a scheduled task for the 1st of each month at 8am: run /counsel-spend-review for every firm on the panel and write the variance table and talking points to a subfolder named for the firm.

Scheduled task · Active
Outside counsel spend review

Runs /counsel-spend-review for every panel firm and writes the variance table and talking points to a per-firm subfolder.

On the 1st of each month at 8am

To use a folder on your computer during a scheduled task, keep your computer on and awake with the Claude desktop app open so Claude can access it.
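
A minimal sketch of a per-firm output layout you could describe to Claude. The output_paths helper, the file names, and the month prefix are assumptions, not what the scheduled task produces by default; the prefix is there so one month's run does not overwrite the previous one.

```python
import re
from datetime import date
from pathlib import PurePosixPath


def output_paths(root: str, firm: str, run_date: date) -> list:
    """Hypothetical helper: build output paths without touching the disk."""
    # Replace each run of non-alphanumeric characters with a single hyphen.
    subfolder = re.sub(r"[^A-Za-z0-9]+", "-", firm).strip("-")
    month = run_date.strftime("%Y-%m")
    base = PurePosixPath(root) / subfolder
    # Assumed file names: Excel for the table, Word for the talking points.
    return [
        str(base / f"{month}-variance-table.xlsx"),
        str(base / f"{month}-talking-points.docx"),
    ]


# Placeholder firm name and date for illustration only.
paths = output_paths("Legal-Ops/OC-Review-Q2", "Example & Partners LLP", date(2026, 5, 1))
print(paths[0])
# Legal-Ops/OC-Review-Q2/Example-Partners-LLP/2026-05-variance-table.xlsx
```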

Share with your teammates

Your /counsel-spend-review skill now carries your billing guidelines, your variance thresholds, and your talking-point format. Share it so legal ops and the in-house owners run every firm the same way, and the partner conversation starts from the same prep.

Going forward