Pattern consistency audit

Find every existing surface that already solves the problem before you design a new pattern.

10 min · Design · Claude Cowork

Set up

Try a plugin

The Design plugin ships with /design-handoff and other design-system skills as a starting point, already structured to inventory components and cross-reference where they live. If your admin manages plugins and it's not available yet, skip this step. The prompt below works without it.

Design plugin: Accelerate design workflows, including critique, design system management, UX writing, accessibility audits, research synthesis, and dev handoff. From exploration to pixel-perfect specs.
/design-handoff: Generate developer handoff specs from a design.
/research-synthesis: Synthesize user research into themes, insights, and recommendations.

Connect your tools

Claude is more powerful when it works directly with your systems. You control permissions and access. Learn about tool access.

Add a connector for each tool you want Claude to use.

Figma: Search your component libraries and shipped files for every instance of the pattern.
GitHub: Find where the pattern is implemented in the product and who owns that surface.
Amplitude (optional): Pull engagement and conversion for each surface so the recommendation is grounded in data.

Set your working folder

Drag the files you'll use (a Figma export of the design system, screenshots of the surfaces you already know about, the product sitemap) into one folder and point Claude at it. Claude reads from it and writes the audit back to it. Create a project from your design-system folder so the component inventory and ownership map stay attached for every audit.

Design-system / Audits / inline-filter
component-inventory.md · Mar 18, 2026 · 42 KB
search-results-current.png · Apr 26, 2026 · 410 KB
surface-ownership.csv · Feb 9, 2026 · 8 KB

In Cowork’s chat bar: Design-system / Audits / inline-filter

The prompt

Copy this into Claude

Before I propose a new inline-filter pattern for the search results page, find every surface in our product using something similar (chips, segmented controls, dropdown filters, faceted sidebars). For each, show a screenshot or Figma link, and note which team owns it and how it performed (engagement or conversion, if we have it). Tell me which pattern to reuse and why.

Working folder: Design-system / Audits / inline-filter

Why this works

Prompt

Name the variants to search for. Chips, segmented controls, dropdowns, and facets are the same intent under different names; listing them widens the search.

Prompt

Ask for the owner. You'll need to talk to that team either way; the audit doubles as your stakeholder list.

Prompt

Back the recommendation with data. "How that surface performed" turns the recommendation from taste into evidence for the design crit.

Source

Put your reference list in the folder. Claude starts from your component list, then checks the live product for what's drifted.
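
You don't need to write any code for this, but a small sketch may show why naming variants and asking for owners pays off. It is an illustration, not how Claude performs the search: the inventory rows, the team names, the "surface" and "team" columns for surface-ownership.csv, and the find_instances helper are all hypothetical.

```python
import csv
import io

# The variant names from the prompt, shortened so plurals still match.
VARIANTS = ["chip", "segmented control", "dropdown", "facet"]


def find_instances(inventory, ownership_csv, terms):
    """Hypothetical helper: return (surface, component, owner) for each
    inventory row whose component name contains any of the terms."""
    # Assumption: the ownership file has "surface" and "team" columns.
    reader = csv.DictReader(io.StringIO(ownership_csv))
    owners = {row["surface"]: row["team"] for row in reader}
    return [
        (surface, component, owners.get(surface, "unassigned"))
        for surface, component in inventory
        if any(term in component.lower() for term in terms)
    ]


# Hypothetical placeholder data, not a real inventory.
inventory = [
    ("Catalog", "Faceted sidebar"),
    ("Orders", "Status chips"),
    ("Reports", "Segmented control"),
    ("Settings", "Toggle switch"),
]
ownership_csv = "surface,team\nCatalog,Team A\nOrders,Team B\n"

# Searching only for the new pattern's name matches nothing here.
print(find_instances(inventory, ownership_csv, ["inline filter"]))
# Searching for the variants matches three surfaces, one with no listed owner.
print(find_instances(inventory, ownership_csv, VARIANTS))
```

A surface that comes back "unassigned" points to a gap in the ownership map worth closing before crit.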

Get a better draft

Practice

Ask for the consolidation plan. Add "if I should reuse one, list which other surfaces should migrate to it too" and the audit becomes a design-system roadmap item.

Practice

Add a screenshot of the destination. Drop a screenshot of where the pattern is going and Claude weighs fit, not just precedent.
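
One way to picture the consolidation plan is a list of every surface not yet on the chosen pattern, grouped by the team that would migrate it. A minimal sketch, assuming the audit yields surface, pattern, and team for each row; the migration_plan helper and the sample rows are hypothetical.

```python
from collections import defaultdict


def migration_plan(audit_rows, keep):
    """Hypothetical helper: group surfaces that don't use the chosen
    pattern by owning team."""
    plan = defaultdict(list)
    for surface, pattern, team in audit_rows:
        if pattern != keep:  # surfaces already on the chosen pattern are skipped
            plan[team].append(f"{surface}: {pattern} -> {keep}")
    return dict(plan)


# Hypothetical placeholder rows: (surface, pattern, team).
audit_rows = [
    ("Catalog", "faceted sidebar", "Team A"),
    ("Orders", "chips", "Team B"),
    ("Reports", "segmented control", "Team A"),
]

for team, moves in migration_plan(audit_rows, keep="chips").items():
    print(team, moves)
```

Grouping by team rather than by surface maps each entry to one conversation and one roadmap owner.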

Make Claude work for you

A plugin skill is a starting point. Customize it with your own practices and expertise, or save what you've done as a skill of your own. A few minutes of conversation and it runs with your standards from then on.

Make what we've done in this task so far into a skill, or edit the /design-handoff skill with my feedback.

Working folder: Design-system / Audits

Make it repeatable

Make it the default first step

This audit should run before any new pattern enters review. Save it as a skill the whole design org can call with one line, swapping in the pattern name each time, so "did we check what already exists?" stops being a crit-week surprise.

Save this as /pattern-audit. It should take a pattern name, search Figma, the codebase, and Amplitude for existing instances, and write the side-by-side with a reuse recommendation to Design-system/Audits/<pattern>.md.

Working folder: Design-system / Audits
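
To make the requested output concrete, here is a rough sketch of the last step only: writing the side-by-side to Design-system/Audits/<pattern>.md once the searches are done. It is not the skill Claude saves. The Instance fields, the write_audit helper, the table columns, and the rule of ranking by conversion are assumptions for illustration.

```python
from dataclasses import dataclass
from pathlib import Path
from typing import Optional


@dataclass
class Instance:
    """Hypothetical record for one existing use of the pattern."""
    surface: str
    variant: str
    owner: str
    link: str                           # screenshot path or Figma link
    conversion: Optional[float] = None  # None when there is no data


def write_audit(root, pattern, instances):
    """Hypothetical helper: write the comparison table and return its path."""
    lines = [
        f"# Pattern audit: {pattern}",
        "",
        "| Surface | Variant | Owner | Link | Conversion |",
        "| --- | --- | --- | --- | --- |",
    ]
    for item in instances:
        rate = "no data" if item.conversion is None else f"{item.conversion:.1%}"
        lines.append(
            f"| {item.surface} | {item.variant} | {item.owner} | {item.link} | {rate} |"
        )

    # Assumption: the highest measured conversion is the reuse candidate.
    measured = [item for item in instances if item.conversion is not None]
    if measured:
        best = max(measured, key=lambda item: item.conversion)
        verdict = f"Reuse candidate: {best.variant} ({best.surface})"
    else:
        verdict = "Reuse candidate: undecided, no performance data"
    lines += ["", verdict, ""]

    path = Path(root) / "Design-system" / "Audits" / f"{pattern}.md"
    path.parent.mkdir(parents=True, exist_ok=True)
    path.write_text("\n".join(lines), encoding="utf-8")
    return path
```

Calling write_audit(".", "inline-filter", instances) would produce Design-system/Audits/inline-filter.md. Conversion on different surfaces is rarely like for like, so the top row is a candidate to weigh against fit, and surfaces without data stay in the table as "no data" instead of dropping out.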

Share with your teammates

Your customized /pattern-audit now carries your component inventory, your ownership map, and your performance lookups. Share it so every designer runs the same check before crit, and the design system stops growing five ways to do one thing.

What changes for design crit