Performance review administrator

Your perf framework published as a skill every manager runs.

10 min · HR · Claude Cowork

Set up

Try a plugin

The Human Resources plugin gives you a starting point: it ships with /performance-review and other people-ops skills, plus templates for a self-assessment, a manager review, and calibration prep. If your admin manages plugins and this one isn't available yet, skip this step. The prompt below works without it.

Human Resources: Streamline people operations (recruiting, onboarding, performance reviews, compensation analysis, and policy guidance). Maintain compliance and keep your team running smoothly.
/performance-review: Structure a performance review with self-assessment, manager template, and calibration prep.
/org-planning: Headcount planning, org design, and team structure optimization.

Connect your tools

Claude can do more when it works directly with your systems, and you control its permissions and access.

Add a connector for each tool you want Claude to use.

Gusto: Pull the roster, reporting lines, and review-cycle dates so the packet is built for the right people.
Asana (optional): Read the review-cycle tasks and deadlines so nothing slips between self-review and calibration.
Google Drive

Set your working folder

Drag the files you'll use (your performance framework, the rating definitions, the review template, and the cycle instructions you send managers) into one folder on your machine, then give Claude access to it in the Claude desktop app. Claude reads from that folder to build the skill and writes the skill file back to it. If you administer the cycle every half-year, create a project from the folder so the framework, instructions, and memory stay attached.

People / perf-cycle

File                              Date            Size
performance-framework-2026.pdf    Jan 5, 2026     512 KB
rating-definitions.docx           Jan 5, 2026     38 KB
review-template.docx              Jan 5, 2026     44 KB
manager-cycle-instructions.pdf    Mar 30, 2026    126 KB

In Cowork’s chat bar: People / perf-cycle
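
If you want to confirm the folder is complete before you start, here is a minimal sketch. The four file names come from the example folder; the relative path People/perf-cycle and the helper missing_files are assumptions, so adjust them to your own setup.

```python
from pathlib import Path

# File names from the example folder; yours may differ.
EXPECTED = [
    "performance-framework-2026.pdf",
    "rating-definitions.docx",
    "review-template.docx",
    "manager-cycle-instructions.pdf",
]


def missing_files(folder):
    """Hypothetical helper: list expected files that are not in the folder."""
    folder = Path(folder)
    return [name for name in EXPECTED if not (folder / name).is_file()]


if __name__ == "__main__":
    # Assumption: the folder sits under the current directory.
    gaps = missing_files(Path("People") / "perf-cycle")
    print("Missing: " + ", ".join(gaps) if gaps else "All cycle files found.")
```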

The prompt

Copy this into Claude

Help me build a /manager-review skill for our managers. The skill should walk a manager through gathering input, scoring against our competencies, and drafting the review in our template. It should quote our rating definitions verbatim and never invent criteria that aren't in the framework.

Working folder: People / perf-cycle
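
To picture what the prompt asks for, this sketch assembles a bare outline of the skill: three ordered steps and two rules. It assumes a SKILL.md-style layout (a short header with a name and description, followed by instructions). The wording and the build_skill helper are illustrative, and the file Claude writes from your documents will likely be longer and organized differently.

```python
# Steps in the order the prompt lists them (wording is illustrative).
STEPS = [
    "Gather input on the employee.",
    "Score against the competencies in performance-framework-2026.pdf.",
    "Draft the review using review-template.docx.",
]

# The two constraints from the prompt.
RULES = [
    "Quote rating-definitions.docx verbatim.",
    "Never invent criteria that are not in the framework.",
]


def build_skill(name, description, steps, rules):
    """Hypothetical helper: return the text of a skill outline."""
    # Assumption: a header with name and description between '---' lines.
    lines = ["---", f"name: {name}", f"description: {description}", "---"]
    lines += ["", "## Steps"]
    lines += [f"{i}. {step}" for i, step in enumerate(steps, start=1)]
    lines += ["", "## Rules"]
    lines += [f"- {rule}" for rule in rules]
    return "\n".join(lines) + "\n"


skill_text = build_skill(
    "manager-review",
    "Walk a manager through writing a performance review.",
    STEPS,
    RULES,
)
print(skill_text)
```

Keeping the rules in their own section, apart from the steps, signals that they apply to the whole review and not only to one step.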

Why this works

Prompt

Ask for a reusable process. "Help me build a /manager-review skill" makes the output a reusable process instead of a single review, so you author it once and every manager inherits the same steps.

Prompt

Say what it must not make up. "Quote our rating definitions verbatim and never invent criteria" keeps the skill anchored to the documents in the folder, so calibration compares like with like.

Prompt

List the steps in order. Naming gathering input, then scoring, then drafting tells Claude the order your cycle instructions expect, so the skill matches the process you already trained managers on.

Source

Let the working folder supply context. The framework, rating definitions, and template sit in the working folder, so the skill is built from your current cycle documents. When you replace them, ask Claude to update the skill.
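
The "quote verbatim, invent nothing" rule is also something you can spot-check in a finished draft. Here is a minimal sketch, assuming you have already copied the draft, competencies, and rating definitions out as plain text. The check_draft helper and every competency name, rating name, and definition in it are placeholders, not part of any real framework.

```python
def normalize(text):
    """Collapse whitespace so line wrapping doesn't break a verbatim match."""
    return " ".join(text.split())


def check_draft(draft, scores, competencies, definitions):
    """Hypothetical helper: list places where a draft strays from the framework."""
    problems = []
    for competency, rating in scores.items():
        if competency not in competencies:
            problems.append(f"unknown criterion: {competency}")
        if rating not in definitions:
            problems.append(f"unknown rating: {rating}")
        elif normalize(definitions[rating]) not in normalize(draft):
            problems.append(f"definition not quoted verbatim: {rating}")
    return problems


# Placeholder data; substitute the text from your own documents.
competencies = {"Competency A", "Competency B"}
definitions = {
    "Meets": "Placeholder definition for Meets.",
    "Exceeds": "Placeholder definition for Exceeds.",
}
draft = 'Competency A: Meets. "Placeholder definition for Meets."'
scores = {"Competency A": "Meets", "Competency C": "Exceeds"}

issues = check_draft(draft, scores, competencies, definitions)
print(issues)
# → ['unknown criterion: Competency C', 'definition not quoted verbatim: Exceeds']
```

An exact match is deliberately strict: a paraphrased definition fails the check. It only looks at the scored criteria, so an invented criterion buried in the narrative still needs a human read.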

Get a better draft

Practice

Add an example to match. Drop an example you like into the folder so Claude can match its structure and voice.

Practice

Ask it to flag uncertainty. Add "flag anything you're not confident about" so you know where to look first when you review the draft.

Make Claude work for you

The first version of the skill is a starting point. Tell Claude what to change, such as how it quotes your rating language or fills in your template, then save the updated skill. A few minutes of conversation and it runs with your standards from then on.

Edit the /manager-review skill with my feedback.

Working folder: People / perf-cycle

Make it repeatable

Run it when the cycle opens

Ask Claude to set up a scheduled task, or open Scheduled in the sidebar. When the task finds new cycle files, Claude drafts an update to /manager-review from the latest framework in the folder, along with a kickoff note asking every manager to run the skill.

Set up a scheduled task for every Monday at 9am: if new cycle files are in People/perf-cycle, refresh /manager-review from those files and draft the kickoff note with instructions for managers.

Working folder: People / perf-cycle

Scheduled task (active): Perf cycle kickoff

Drafts an update to /manager-review from People/perf-cycle and the manager kickoff note when new cycle files are in the folder.

Every Monday at 9:00am

To use a folder on your computer during a scheduled task, keep your computer on and awake with the Claude desktop app open so Claude can access it.
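
The task depends on what counts as a "new" cycle file, and the prompt leaves that to Claude. One possible reading is sketched here: a file is new if it was added or modified since the previous run. The helper names, the .pdf/.docx filter, and the timestamps are assumptions for illustration, and this is not a description of how scheduled tasks work internally.

```python
from pathlib import Path

# Assumption: cycle documents are PDFs or Word files, as in the example folder.
CYCLE_SUFFIXES = {".pdf", ".docx"}


def snapshot(folder):
    """Hypothetical helper: map each cycle file name to its modified time."""
    return {
        path.name: path.stat().st_mtime
        for path in Path(folder).iterdir()
        if path.is_file() and path.suffix.lower() in CYCLE_SUFFIXES
    }


def new_or_changed(previous, current):
    """Return names that were added or whose modified time differs."""
    return sorted(
        name for name, mtime in current.items() if previous.get(name) != mtime
    )


# Made-up timestamps standing in for two Monday snapshots.
last_week = {"rating-definitions.docx": 100.0, "review-template.docx": 100.0}
this_week = {
    "rating-definitions.docx": 100.0,         # unchanged
    "review-template.docx": 250.0,            # modified
    "manager-cycle-instructions.pdf": 300.0,  # added
}

changed = new_or_changed(last_week, this_week)
print(changed)  # → ['manager-cycle-instructions.pdf', 'review-template.docx']
```

The filter matters because Claude writes the skill file back to the same folder. Without it, the skill file could look like a new cycle file on the next run. If you want a specific definition of "new", state it in the scheduling prompt.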

Share with your teammates

Your /manager-review skill now carries your framework, your rating language, and your template. Share it so every people manager runs the same process, and calibration compares reviews that were written against the same bar.

Going forward