Pipeline reviews

At-risk deals flagged, with the why.

10 min · Sales · Claude Cowork

1. Set up

Try a plugin

The Sales plugin ships with /pipeline-review and other forecast-hygiene skills as a starting point, already structured to score opportunities (opps) and call out risk. If your admin manages plugins and this one isn't available yet, skip this step. The prompt below works without it.

Sales: Prospect, craft outreach, and build deal strategy faster. Prep for calls, manage your pipeline, and write personalized messaging that moves deals forward.
/pipeline-review: Analyze pipeline health, prioritize deals, flag risks, and get a weekly action plan.
/call-prep: Prepare for a sales call with account context, attendee research, and a suggested agenda.

Connect your tools

Claude Cowork can do more when it works directly with your systems, such as your Salesforce pipeline. You control permissions and access.

Navigate to Customize → Connectors in Cowork to set up.

Set your working folder

Drag the files you'll use (this week's pipeline export, last week's review doc, your stage definitions) into one folder on your machine, then point Cowork at it. Cowork reads from it and writes the scored sheet and review doc back to it. If you run pipeline weekly, create a Cowork project from that folder so your stage criteria, instructions, and memory stay attached.

Pipeline / 2026-W17
  pipeline-export-W17.xlsx    Apr 26, 2026    88 KB
  review-doc-W16.docx         Apr 20, 2026    31 KB
  stage-exit-criteria.pdf     Jan 6, 2026     52 KB

In Cowork’s chat bar: Pipeline / 2026-W17
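
If you like to confirm the folder is complete before you start, here is a minimal sketch you could run yourself. It assumes the three file names from the sample folder and a Pipeline folder in the current directory; the missing_inputs helper is hypothetical and not part of Cowork.

```python
from pathlib import Path

# File names taken from the sample folder; swap in your own each week.
EXPECTED = [
    "pipeline-export-W17.xlsx",  # this week's pipeline export
    "review-doc-W16.docx",       # last week's review doc
    "stage-exit-criteria.pdf",   # your stage definitions
]


def missing_inputs(folder: Path) -> list[str]:
    """Hypothetical helper: return the expected files not found in folder."""
    return [name for name in EXPECTED if not (folder / name).is_file()]


# Assumption: the Pipeline folder sits in the current directory.
print(missing_inputs(Path("Pipeline") / "2026-W17"))
```

An empty list means all three inputs are in place.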

2. The prompt

Copy this into Claude Cowork

Score each open opp in this week's pipeline on stage hygiene, whether there's a real next step, and how long it's sat in stage. Flag the at-risk deals and say why in one line each, then write the manager-ready review doc for our Monday pipeline meeting.

Working folder: Pipeline / 2026-W17

Why this works

Prompt

Spell out your scoring criteria. "Hygiene, real next step, age in stage" gives Cowork the rubric your manager uses, so the score means something in the meeting instead of being a generic health number.

Prompt

Set a length limit per item. "Say why in one line each" keeps the at-risk section scannable, so meeting time goes to the deals that need it rather than to reading paragraphs.

Prompt

Ask for the write-up alongside the data. "Manager-ready review doc" tells Cowork to write the narrative around the scores, the part you'd otherwise type up Sunday night.

Source

Put your reference docs in the folder. Your stage exit criteria and last week's review doc sit in the working folder, so hygiene is scored against your definitions and the doc follows the format your manager already expects.
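
To make the rubric concrete, here is a minimal sketch of one way the three checks could become a score and a one-line reason. It is not how Cowork or /pipeline-review scores deals. The field names, stage names, day limits, one-point-per-check scoring, at-risk cutoff, and sample deal are all assumptions for illustration.

```python
from dataclasses import dataclass
from datetime import date
from typing import Optional

# Assumption: placeholder stages and limits; use your own definitions.
MAX_DAYS_IN_STAGE = {"Discovery": 21, "Proposal": 14}
AT_RISK_AT_OR_BELOW = 1  # assumption: failing two of three checks is at risk


@dataclass
class Opp:
    """Hypothetical row from a pipeline export."""
    name: str
    stage: str
    stage_entered: date
    unmet_criteria: list[str]  # stage criteria the opp has not met
    next_step: str
    next_step_date: Optional[date]


def review(opp: Opp, today: date) -> tuple[int, str]:
    """Return a score out of 3 and a one-line reason for any lost points."""
    problems = []
    # Stage hygiene: every stage criterion should be met.
    if opp.unmet_criteria:
        problems.append("missing " + ", ".join(opp.unmet_criteria))
    # Real next step: assumed to mean written down and dated today or later.
    if (not opp.next_step.strip() or opp.next_step_date is None
            or opp.next_step_date < today):
        problems.append("no upcoming next step")
    # Age in stage: compare days in stage against that stage's limit.
    days = (today - opp.stage_entered).days
    limit = MAX_DAYS_IN_STAGE[opp.stage]
    if days > limit:
        problems.append(f"{days} days in {opp.stage} (limit {limit})")
    return 3 - len(problems), "; ".join(problems)


# Made-up deal for illustration only.
deal = Opp("Example Co", "Proposal", date(2026, 4, 1), [], "", None)
score, why = review(deal, date(2026, 4, 27))
if score <= AT_RISK_AT_OR_BELOW:
    print(f"{deal.name} ({score}/3): {why}")
# Example Co (1/3): no upcoming next step; 26 days in Proposal (limit 14)
```

Each lost point traces back to a named check, which is what lets the reason fit on one line and still hold up in the meeting.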

Get a better draft

Practice

Add an example to match. Drop a review doc you like into the folder and Cowork matches its structure and voice.

Practice

Ask it to flag uncertainty. Add "flag anything you're not confident about" so you know where to look first when you review the draft.

3. Make Cowork work for you

A plugin skill is a starting point. Customize it with your own practices and expertise, or save what you've done as a skill of your own. A few minutes of conversation and it runs with your standards from then on.

Make what we've done in this task so far into a skill, or edit the /pipeline-review skill with my feedback.

Working folder: Pipeline

4. Make it repeatable

Run it before the Monday meeting

The review should be waiting before the meeting, not built during it. Type /schedule in the prompt, or open Scheduled in the Cowork sidebar, and set the customized skill to score the pipeline and write the doc every Monday morning.

/schedule Every Monday at 8am, run /pipeline-review against the current Salesforce pipeline and write the scored sheet and review doc to a new folder under Pipeline named for the week.

Working folder: Pipeline

Scheduled task (Active): Monday pipeline review

Runs /pipeline-review against the current Salesforce pipeline and writes the scored sheet and review doc to a weekly folder.

Every Monday at 8:00 AM
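
"Named for the week" can mean the week starting that Monday or the week that just ended. The sample files seem to use the week that just ended: review-doc-W16.docx is dated Monday, Apr 20, 2026, which falls in ISO week 17. Here is a minimal sketch of that convention, assuming the labels are ISO week numbers; the week_label helper is hypothetical and not something Cowork provides.

```python
from datetime import date, timedelta


def week_label(run_date: date) -> str:
    """Hypothetical helper: label the last fully completed ISO week."""
    # isoweekday() is 1 for Monday, so this steps back to the prior Sunday.
    last_sunday = run_date - timedelta(days=run_date.isoweekday())
    # Use the ISO year, which can differ from the calendar year around Jan 1.
    year, week, _ = last_sunday.isocalendar()
    return f"{year}-W{week:02d}"


print(week_label(date(2026, 4, 27)))  # 2026-W17
print(week_label(date(2027, 1, 4)))   # 2026-W53
```

Whichever week you mean, say so in the /schedule prompt so the folder names stay consistent from run to run.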

5. Share with your teammates

Your customized /pipeline-review now carries your stage criteria, your at-risk thresholds, and your review doc format. Share it so every rep scores their own pipeline the same way, and the team meeting reads from one consistent doc per rep.

Going forward