Plan your career path

Turn the jobs you want into a career plan that covers skill gaps, timelines, people to contact, and specific next steps.

15 min · Education · Claude

1. Describe the task

Claude brings knowledge of job markets, industry trajectories, and skill trends that aren't obvious from job postings alone. Paired with your resume and goals, that knowledge broadens the paths you consider and helps you build the strategic thinking skills you'll need for future transitions.

Tell Claude about your career goals and provide your resume, and it will map out a strategic path forward.

I'm a sophomore at UC Berkeley targeting these roles:

  • Associate Product Manager at a music streaming company - https://musicstreaming.example/careers/apm
  • Product Designer at a design collaboration platform - https://designplatform.example/careers/designer
  • UX Researcher at a travel platform - https://travelplatform.example/careers/researcher

After analyzing my resume against these roles, build:

Action Tracker (Google Doc): Forward-looking planner showing what to do next. Include skill gaps with projects to build, timeline with semester/year/grad milestones, networking targets, learning roadmap, and local resources. Tight spacing, scannable, built for weekly planning.

Skills Portfolio Log (Excel): Backward-looking evidence bank showing what I've done. Log completed projects with metrics, skills inventory with proof points, quantified achievements, learning completions, and STAR stories tagged by competency. Built for mining resume bullets and cover letters.

2. Give Claude context

Give Claude your career materials and enable the tools it needs to analyze the current job market and provide strategic, personalized recommendations.

Required context

Toggle on the Google Drive integration to give Claude access to your resume.

The Google Drive integration lets Claude read your resume straight from Drive, so you don't have to upload it as a PDF.

Resume (DOC)

Optional context

Make sure Web Search is enabled so Claude can look up current information. In the new Claude experience, there's no web search toggle; Claude searches the web when it helps.

3. What Claude creates

Claude will analyze your resume against your target jobs and create two planning documents: an action-oriented roadmap and a detailed skills tracking system. Both are professionally formatted and built for ongoing use.

Perfect! I've created a complete career planning system for you. Here's what I built:

Career Action Tracker (DOCX): Forward-looking planning tool. Dense, scannable, built for weekly review:

  • Target Roles Analysis: Side-by-side gap analysis for APM (music streaming), Product Designer, and UX Researcher positions with color-coded priority levels
  • Skill-Building Projects: 5 concrete projects with timelines and status tracking:
    • Music Mood Predictor (Python/ML - Feb-Mar 2025)
    • SQL for Product Analytics (Jan-Feb 2025)
    • PRD: Campus Discovery Feed (Mar 2025)
    • Design System Component (Apr 2025)
    • Travel Survey Research (Summer 2025)
  • Timeline & Milestones: Semester-by-semester roadmap from Spring 2025 → Graduation May 2027 with critical deadlines
  • Networking Strategy: Target companies (Spotify, Figma, Airbnb, SoundCloud) with specific contact angles and status tracking
  • Learning Roadmap: 5 key topics (SQL, PRDs, A/B testing, Statistics, Design Systems) with time estimates and checkboxes
  • Local Resources: Berkeley-specific on-campus resources and Bay Area networking events

Skills Portfolio Log (XLSX): Backward-looking evidence bank with 5 comprehensive tabs:

  • Project Log: 5 completed projects with metrics, tools, deliverables, team size, and portfolio links
  • Skills Inventory: 19 skills across categories with proficiency levels (color-coded), proof points, and evidence. Includes: Design Tools (Figma, XD, Miro, Canva), Research Methods (interviews, usability testing, surveys), Technical Skills (Python, SQL, JavaScript, HTML/CSS), Soft Skills (presentation, collaboration, writing)
  • Quantified Achievements: 12 resume-ready bullets with context and metrics
  • STAR Stories: 7 detailed behavioral interview stories mapped to competencies (Problem Solving, Leadership, Ambiguity, Collaboration, Feedback, Data-Driven, Initiative)
  • Learning Log: 12 completed/in-progress courses, books, and workshops with dates and certifications

Both documents are dense, functional, and interconnected - the tracker tells you what to build next, the portfolio logs what you've already done for easy mining when writing applications.
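
The link between the two documents can be pictured as a simple comparison: the skills inventory says where you are, the target roles say where you need to be, and the difference becomes your priority list. Here is a minimal sketch of that idea, not a description of how Claude builds the files. The 0 to 5 proficiency scale, all of the scores, the ranking rule, and the rank_skill_gaps function are hypothetical placeholders.

```python
def rank_skill_gaps(inventory, role_requirements):
    """Return (skill, shortfall, roles) tuples, highest priority first.

    Hypothetical helper. Assumes proficiency is scored 0-5 and that a skill
    missing from the inventory counts as 0.
    """
    gaps = {}
    for role, required in role_requirements.items():
        for skill, target in required.items():
            shortfall = target - inventory.get(skill, 0)
            if shortfall > 0:
                # Keep the largest shortfall and every role that has a gap here.
                worst, roles = gaps.get(skill, (0, []))
                gaps[skill] = (max(worst, shortfall), roles + [role])

    # Assumed priority rule: gaps shared by more roles first,
    # then larger shortfalls, then alphabetical order.
    ranked = sorted(
        gaps.items(),
        key=lambda item: (-len(item[1][1]), -item[1][0], item[0]),
    )
    return [(skill, shortfall, roles) for skill, (shortfall, roles) in ranked]


# Placeholder scores for illustration only.
inventory = {"Figma": 4, "Python": 3, "SQL": 1, "Surveys": 3}
role_requirements = {
    "APM": {"SQL": 3, "PRDs": 3, "A/B testing": 2},
    "Product Designer": {"Figma": 4, "Design Systems": 3},
    "UX Researcher": {"Surveys": 3, "SQL": 2, "Statistics": 3},
}

priorities = rank_skill_gaps(inventory, role_requirements)
for skill, shortfall, roles in priorities:
    print(f"{skill}: gap {shortfall} ({', '.join(roles)})")
```

With these placeholder scores, SQL ranks first because closing that one gap helps two target roles at once.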

4. Follow-up prompts

Continue the conversation with Claude to refine, expand, or explore further.

Prepare for coffee chats

Come prepared with informed questions, and connect your experience to what matters to the person you're meeting. Ask Claude to help you research the role, company, and industry.

I'm meeting a product manager from the streaming company next week. Research the company's product philosophy and competitive positioning, and then create a prep sheet with questions to help me understand their challenges, as well as aspects of my background that are important to highlight.

Draft differentiated application materials

Claude can teach you how to adapt your materials for different roles and explain what makes each version effective.

Using my portfolio log, show me how to adapt my resume for PM, design, and research roles—what should I emphasize for each?
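
One way to think about this kind of tailoring is as tag matching: if each entry in your log is tagged by competency, you can surface the entries that overlap most with what a role emphasizes. This is a rough sketch under that assumption. The bullets, the mapping from roles to competencies, and the bullets_for_role function are hypothetical; only the competency names come from the sample STAR Stories tab.

```python
def bullets_for_role(achievements, role_tags, limit=2):
    """Return up to `limit` bullets whose tags overlap most with role_tags.

    Hypothetical helper. `achievements` is a list of (text, tag set) pairs.
    """
    scored = [(len(tags & role_tags), text) for text, tags in achievements]
    relevant = [pair for pair in scored if pair[0] > 0]
    # The sort is stable, so tied bullets keep their order from the log.
    relevant.sort(key=lambda pair: -pair[0])
    return [text for _, text in relevant[:limit]]


# Placeholder entries; replace them with rows from your own log.
achievements = [
    ("Bullet A", {"Data-Driven", "Feedback"}),
    ("Bullet B", {"Leadership", "Ambiguity", "Data-Driven"}),
    ("Bullet C", {"Collaboration", "Feedback"}),
]

# Assumed emphasis per role, for illustration only.
role_emphasis = {
    "PM": {"Leadership", "Ambiguity", "Data-Driven"},
    "Design": {"Collaboration", "Feedback"},
    "Research": {"Data-Driven", "Feedback", "Problem Solving"},
}

picks = {
    role: bullets_for_role(achievements, tags)
    for role, tags in role_emphasis.items()
}
for role, bullets in picks.items():
    print(f"{role}: {', '.join(bullets)}")
```

The evidence stays the same for every application; only the selection and ordering change by role.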

Update with new goals

Claude can revise your career plan when priorities shift or new opportunities emerge, keeping the structure while updating the content.

I just discovered UX writing roles that combine my interests. Can you analyze this job posting and update my action plan to include this career path?

5. Tricks, tips, and troubleshooting

Understand AI's role in your target career

While exploring your career path, learn how AI is already reshaping your target field. The Anthropic Economic Index shows AI adoption patterns across hundreds of occupations, revealing whether people in your target roles use AI to augment their work (collaborating with AI as a thinking partner) or to automate tasks (delegating routine work entirely).

Understanding this distinction helps you build the right skills: roles heavy on augmentation require strong judgment and creative direction, while automation-focused work demands technical fluency in managing AI systems. Use the job explorer to investigate your target occupations, then ask Claude to help you identify which skills will matter most as AI transforms the field.

Track your ongoing career work

Create a Project and upload your resume, action tracker, and skills log to the Project Knowledge once. Every conversation in that Project automatically has access to those files, so you won't need to re-upload them or re-explain context. Claude's Memory feature also lets it learn from your conversations within a Project, remembering your career priorities, target roles, and preferences so it can build on previous discussions.

Use instructions in your career conversations

Add instructions to a Project to shape how Claude engages with your questions. For example, ask Claude to respond like a career counselor: when you express doubts, Claude asks clarifying questions, and when you propose ideas, Claude helps you think through trade-offs. This back-and-forth refines both the plan and your own thinking. The instructions apply to every chat in that Project, so you only need to describe once the kind of conversational partner you want for career decisions.

Research your target roles and companies

Use Web Search when you need quick, specific answers to ground your planning, such as details on target companies, recent industry events, or potential skill-building programs. For more in-depth analysis, enable Research from the (+) menu in the chat bar. Research searches across your tools and the web and delivers a thorough report with source citations, so you don't have to piece the information together yourself.

6. Ready to try for yourself?

Work with Claude to map your ideal career path and create a plan tailored to your experience and goals.