Plan your literature review

With Claude as your research assistant, find relevant research, prioritize what to read, and organize evidence as you work through papers.

15 min | Research | Claude
[Image: Research roadmap Word document that Claude creates for a literature review]

1. Describe the task

A thorough literature review can mean screening hundreds of papers to identify the dozen that matter. Claude speeds this up by systematically searching databases, evaluating relevance against your specific research questions, and organizing findings, so you can focus on synthesis and original analysis rather than mechanical sorting.

Tell Claude your research question. Claude searches PubMed for relevant papers, helps you identify which ones are most important to read, and then organizes findings as you upload and work through each paper.

I'm beginning a literature review on the gut-brain axis and its role in mood disorders, specifically depression and anxiety. I need to understand:

  • Mechanisms linking gut microbiome changes to mood regulation
  • Evidence for probiotic interventions in clinical trials
  • The role of inflammation and neurotransmitter production

Search PubMed for the most relevant papers from the last 5 years and create a structured reading guide that helps me prioritize what to read first.

Organize everything into a beautifully designed Word document that serves as my research roadmap—something that feels like a premium research tool with clear visual hierarchy, color-coding by study type, and space for my notes as I work through the papers.

2. Give Claude context

Connect Claude to the research tools and enable the features this workflow depends on.

Required context

Connect PubMed so Claude can search the full database rather than working only with papers you already have.
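
To see roughly what a search like "gut-brain axis and mood disorders, last 5 years" looks like as a PubMed query, here is a minimal sketch that builds a URL for NCBI's public E-utilities ESearch endpoint. It illustrates the kind of query involved and is not a description of how the connector works internally. The function name build_search_url and the synonym lists are hypothetical.

```python
from urllib.parse import urlencode

# NCBI E-utilities ESearch endpoint (assumption: not necessarily what the connector uses)
ESEARCH = "https://eutils.ncbi.nlm.nih.gov/entrez/eutils/esearch.fcgi"


def build_search_url(concepts, years=5, retmax=100):
    """Hypothetical helper: OR the synonyms within a concept, AND the concepts."""
    groups = [
        "(" + " OR ".join(f'"{term}"[tiab]' for term in synonyms) + ")"
        for synonyms in concepts
    ]
    params = {
        "db": "pubmed",
        "term": " AND ".join(groups),  # [tiab] limits matches to title/abstract
        "datetype": "pdat",            # filter on publication date
        "reldate": 365 * years,        # look-back window in days
        "retmax": retmax,              # maximum number of PMIDs to return
        "retmode": "json",
        "sort": "relevance",
    }
    return f"{ESEARCH}?{urlencode(params)}"


# Illustrative synonym lists (assumed, not a validated search strategy)
url = build_search_url([
    ["gut-brain axis", "gut microbiome"],
    ["depression", "anxiety"],
])
print(url)
```

Asking Claude which terms it searched and comparing them against a list like this is a quick way to spot synonyms the search may have missed.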

3. What Claude creates

Claude searches PubMed for relevant papers and creates a guide that supports your entire research process, from initial discovery through final synthesis.

I've created a comprehensive research roadmap for your literature review on the gut-brain axis and mood disorders. I searched PubMed and curated 42 high-impact papers—12 systematic reviews, 18 RCTs, and 12 mechanistic studies—organizing them into a strategic three-phase reading plan.

Phase 1: Foundation Papers (Week 1) are the high-impact systematic reviews and meta-analyses that establish foundational understanding. These papers synthesize hundreds of studies and provide the theoretical framework for your review.

Phase 2: Mechanism & Evidence (Weeks 2-3) includes the mechanistic studies explaining how the gut-brain axis works, plus the strongest clinical trials showing intervention effects.

Phase 3: Gap Analysis (Week 4) covers emerging research and contradictory findings that will strengthen your critical analysis.

The document includes a visual landscape overview showing how papers distribute across study types, detailed profiles for each priority paper with relevance ratings and key findings, and space for your notes throughout. I've color-coded the categories and designed it as a professional research tool you can use throughout your review process.

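
The three-phase plan above follows a simple rule that you can reuse as new papers arrive. The sketch below is one way to express it, assuming each paper has a study type, a relevance rating, and an optional flag for emerging or contradictory findings. The field names, helper functions, and sample records are hypothetical placeholders, not Claude's actual sorting logic.

```python
# Study types treated as foundation reading (from the Phase 1 description)
FOUNDATION_TYPES = {"systematic review", "meta-analysis"}


def assign_phase(paper):
    """Hypothetical rule mapping one paper to phase 1, 2, or 3."""
    if paper.get("flag") in {"emerging", "contradictory"}:
        return 3  # Gap Analysis (assumption: the flag overrides study type)
    if paper["type"] in FOUNDATION_TYPES:
        return 1  # Foundation Papers
    return 2      # Mechanism & Evidence (RCTs and mechanistic studies)


def build_plan(papers):
    """Group paper IDs by phase, most relevant first within each phase."""
    plan = {1: [], 2: [], 3: []}
    for paper in sorted(papers, key=lambda p: p["relevance"], reverse=True):
        plan[assign_phase(paper)].append(paper["id"])
    return plan


# Placeholder records, not real papers
papers = [
    {"id": "A", "type": "RCT", "relevance": 3},
    {"id": "B", "type": "systematic review", "relevance": 5},
    {"id": "C", "type": "mechanistic", "relevance": 4},
    {"id": "D", "type": "RCT", "relevance": 2, "flag": "contradictory"},
]
print(build_plan(papers))  # {1: ['B'], 2: ['C', 'A'], 3: ['D']}
```

Checking the flag first keeps contradictory trials out of Phase 2, so you read them after you know the consensus they challenge.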

4. Follow-up prompts

Continue the conversation with Claude to refine, expand, or explore further.

Validate a claim you develop

Test whether the patterns you notice hold across your full set of papers. Claude analyzes whether a trend is real or coincidental and identifies exceptions or contradictions.

I want to say most recent studies focus on X while older ones focused on Y. Does this hold across these papers, or are there contradictions? Help me understand why or why not, and flag any papers that contradict this pattern.
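
You can run a rough version of this check yourself. The sketch below, assuming each paper is labeled with a single focus of "X" or "Y", lists the papers that break the pattern and computes a one-sided Fisher's exact test for whether recent papers lean toward X more than chance would predict. The test is one reasonable choice, not necessarily the analysis Claude performs. The check_trend helper, the 2022 cutoff, and the sample records are hypothetical.

```python
from math import comb


def check_trend(papers, cutoff):
    """Hypothetical helper. papers: (id, year, focus) tuples, focus in {"X", "Y"}."""
    n = len(papers)
    n_x = sum(1 for _, _, focus in papers if focus == "X")
    n_recent = sum(1 for _, year, _ in papers if year >= cutoff)
    recent_x = sum(1 for _, year, focus in papers if year >= cutoff and focus == "X")

    # Exceptions: recent papers on Y, or older papers on X
    exceptions = [
        pid for pid, year, focus in papers if (year >= cutoff) != (focus == "X")
    ]

    # One-sided Fisher's exact test: hypergeometric probability of seeing at
    # least recent_x X-papers among the recent ones if focus were unrelated to year
    p_value = sum(
        comb(n_x, k) * comb(n - n_x, n_recent - k)
        for k in range(recent_x, min(n_x, n_recent) + 1)
    ) / comb(n, n_recent)
    return exceptions, p_value


# Placeholder records, not real papers
papers = [
    ("A", 2020, "Y"), ("B", 2020, "Y"), ("C", 2021, "Y"), ("D", 2021, "X"),
    ("E", 2023, "X"), ("F", 2023, "X"), ("G", 2024, "X"), ("H", 2024, "Y"),
]
exceptions, p_value = check_trend(papers, cutoff=2022)
print(exceptions, round(p_value, 3))  # ['D', 'H'] 0.243
```

In this made-up sample, three of four recent papers fit the pattern, yet a split at least that strong would arise by chance about 24% of the time, which is too often to support the claim.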

Understand conflicting sources

When two sources conflict, Claude can investigate why and search for additional papers that explain or resolve the discrepancy.

Paper A claims [finding] while Paper B claims the opposite. Analyze why they contradict and search for other papers that might resolve or explain this contradiction.
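
Conflicting results often trace back to differences in study design, so a side-by-side comparison is a useful first step. This minimal sketch assumes you have recorded a few design attributes per paper; the field list, the design_differences helper, and both sample records are hypothetical.

```python
# Assumed design attributes worth comparing; extend to suit your field
FIELDS = ("design", "population", "intervention", "duration_weeks", "outcome_measure")


def design_differences(paper_a, paper_b):
    """Hypothetical helper: map each differing field to its (A, B) values."""
    return {
        field: (paper_a.get(field), paper_b.get(field))
        for field in FIELDS
        if paper_a.get(field) != paper_b.get(field)
    }


# Placeholder records, not real trials
paper_a = {"design": "RCT", "population": "clinical depression",
           "intervention": "probiotic", "duration_weeks": 8,
           "outcome_measure": "clinician-rated"}
paper_b = {"design": "RCT", "population": "healthy volunteers",
           "intervention": "probiotic", "duration_weeks": 4,
           "outcome_measure": "clinician-rated"}

for field, (a, b) in design_differences(paper_a, paper_b).items():
    print(f"{field}: {a} vs. {b}")
```

Each differing field is a candidate explanation you can name in your prompt, which gives Claude a narrower target for the follow-up search.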

Search for missing coverage

If you spot gaps in your coverage as you read, ask Claude to search for sources that fill them and to show where the new findings fit into your research.

I'm seeing a gap in my coverage of [specific mechanism/population/intervention]. Search PubMed for papers specifically addressing this, evaluate them, and add the most relevant ones to my roadmap. Where do they fit in my reading sequence?
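
One way to find gaps systematically is to cross your topics against your conditions and count the papers in each cell. The sketch below assumes each paper is tagged with the topics and conditions it covers; the find_gaps helper, the threshold, and the sample tags are hypothetical.

```python
from collections import Counter
from itertools import product


def find_gaps(papers, topics, conditions, min_papers=1):
    """Hypothetical helper: topic/condition pairs with fewer than min_papers papers."""
    counts = Counter(
        pair
        for paper in papers
        for pair in product(paper["topics"], paper["conditions"])
    )
    # Counter returns 0 for pairs that never appear
    return [pair for pair in product(topics, conditions) if counts[pair] < min_papers]


topics = ["inflammation", "neurotransmitters", "probiotics"]
conditions = ["depression", "anxiety"]

# Placeholder tags, not real papers
papers = [
    {"topics": ["inflammation"], "conditions": ["depression"]},
    {"topics": ["probiotics"], "conditions": ["depression", "anxiety"]},
    {"topics": ["neurotransmitters"], "conditions": ["depression"]},
]
print(find_gaps(papers, topics, conditions))
# [('inflammation', 'anxiety'), ('neurotransmitters', 'anxiety')]
```

Each pair returned can go straight into the bracketed slot of the prompt above.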

5. Tricks, tips, and troubleshooting

Always verify critical citations

Claude is good at tracking evidence, but check any quote that's central to your argument against the original paper before submitting your work. Use Claude to find the relevant passages quickly, then verify the exact wording yourself.
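
If you have a paper's text as a plain string, a small script can confirm that a quote appears word for word. This sketch ignores only line breaks, repeated spaces, and curly versus straight quotation marks, and treats any other difference as a mismatch. The helper names and the sample sentence are hypothetical.

```python
import re

# Map curly single and double quotation marks to their straight equivalents
QUOTES = str.maketrans({
    "\u2018": "'", "\u2019": "'", "\u201c": '"', "\u201d": '"',
})


def normalize(text):
    """Straighten quotation marks and collapse all whitespace to single spaces."""
    return re.sub(r"\s+", " ", text.translate(QUOTES)).strip()


def quote_appears(quote, paper_text):
    """Hypothetical helper: True if the quote is a case-sensitive substring."""
    return normalize(quote) in normalize(paper_text)


# Placeholder text, not taken from a real paper
paper_text = "The intervention may\nreduce  symptom scores in some participants."
print(quote_appears("may reduce symptom scores", paper_text))  # True
print(quote_appears("reduces symptom scores", paper_text))     # False
```

A match confirms the wording but not the meaning, so still read the surrounding paragraph. Words hyphenated across PDF line breaks will also register as mismatches and need a manual look.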

Open the actual file, not just the preview

Claude's in-chat preview shows the basic structure, but the Word document itself contains formatting, color-coding, and design elements that the preview leaves out. Download and open the file to see the finished layout and make edits.

Expand your research infrastructure

Connect the Google Drive integration so Claude can search your existing collection, identify papers you've already read, and organize new findings alongside your current library, with no manual uploading required. For databases beyond PubMed, check the connectors directory.
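
Separating new papers from ones you already have comes down to matching identifiers. Here is a minimal sketch that matches on DOI, assuming you can export DOIs for both your library and the search results. It is not how the Google Drive integration works; the helper names and DOIs are hypothetical, and it needs Python 3.9 or later.

```python
def normalize_doi(doi):
    """Lowercase the DOI (DOIs are case-insensitive) and drop common prefixes."""
    doi = doi.strip().lower()
    for prefix in ("https://doi.org/", "http://doi.org/", "doi:"):
        doi = doi.removeprefix(prefix)
    return doi.strip()


def split_results(result_dois, library_dois):
    """Hypothetical helper: return (new, already_have), keeping result order."""
    owned = {normalize_doi(doi) for doi in library_dois}
    new, already_have = [], []
    for doi in result_dois:
        (already_have if normalize_doi(doi) in owned else new).append(doi)
    return new, already_have


# Placeholder DOIs, not real papers
library = ["https://doi.org/10.0000/EXAMPLE-A"]
results = ["10.0000/example-a", "10.0000/example-b"]
new, already_have = split_results(results, library)
print(new)           # ['10.0000/example-b']
print(already_have)  # ['10.0000/example-a']
```

Identifiers make a more reliable key than titles, which can differ in punctuation and capitalization between sources.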

Use design language for better outputs

The prompt uses design language throughout, with phrases like "beautifully designed," "premium research tool," and "clear visual hierarchy." Without design cues, Claude falls back on default styling. With specific prompting, it can apply distinctive typography, color, and formatting choices.

6. Ready to try for yourself?

Work through your literature review with Claude, from discovery to synthesis, so you can focus on developing original arguments rather than drowning in search results.