Plan your syllabus

Attach your syllabus and Claude shows, right in the chat as you work through the order, which weeks are locked by real prerequisites and which you're free to rearrange.

10 min · Education · Claude

1. Describe the task

You know every topic in the course. What's harder to see is which weeks are in that order because they have to be, and which are there because that's where you or the textbook put them. In a plain list, the two look the same.

Ask Claude about the order, and a dependency graph appears as part of its answer. It shows which weeks are locked by real prerequisites and which are there by habit, so you can see where you have room to rearrange.

Here an econ professor keeps reordering the middle of a fifteen-week intro course. Claude lays out the weeks by tier, tags each one locked, moderate, or flexible, and pulls alternative orderings from Mankiw, Blanchard, and the other standard texts.

I'm building a 15-week Intro to Macro syllabus and I keep second-guessing the order. Can you map out which topics actually depend on which — like, what do they need to get first before the later stuff makes sense? I want to see where I have flexibility and where the sequence is locked. If I click a topic, tell me if there's another common way to order it.

2. Give Claude context

Attach the working syllabus; a topic list with week numbers is enough. If you're teaching from a specific book, say which one, and the guidance on alternative orderings gets sharper.

Required context

The syllabus.

Previous syllabus (PDF)

3. What Claude creates

Claude draws the course as a graph, with locked weeks in one color and movable weeks in another. Click any topic and a panel shows what has to come before it, what it unlocks, and how the major textbooks handle that same spot in the sequence. You get a second opinion on each ordering choice.

[Image: Claude's response with a dependency map of a 10-week Intro to Macroeconomics syllabus. Weeks are laid out by tier, with arrows between topics like Supply & demand, GDP & national income, Unemployment, Savings & investment, Aggregate demand, Aggregate supply, and AD-AS equilibrium, each tagged locked, moderate, or flexible. An expanded panel for AD-AS equilibrium lists its prerequisites and how Mankiw and Blanchard sequence it.]
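
If you're curious what tiers and tags like these can mean mechanically, here is a minimal sketch, not a description of how Claude produces them. It assumes one topic per week. The topic names come from the map, but the prerequisite arrows, the function name `map_course`, and the cutoffs between locked, moderate, and flexible are all hypothetical. A topic can't come before everything it builds on or after anything that builds on it, and those two counts give the range of weeks it can occupy.

```python
from graphlib import TopologicalSorter  # Python 3.9+

# Hypothetical prerequisite arrows: topic -> topics it directly builds on.
PREREQS = {
    "Supply & demand": [],
    "GDP & national income": ["Supply & demand"],
    "Unemployment": ["GDP & national income"],
    "Savings & investment": ["GDP & national income"],
    "Aggregate demand": ["Savings & investment"],
    "Aggregate supply": ["GDP & national income"],
    "AD-AS equilibrium": ["Aggregate demand", "Aggregate supply"],
}


def map_course(prereqs):
    """Hypothetical helper: topic -> (tier, earliest week, latest week, tag)."""
    order = list(TopologicalSorter(prereqs).static_order())  # prereqs first
    ancestors, tier = {}, {}
    for topic in order:
        direct = prereqs[topic]
        # Everything that must come earlier, directly or indirectly.
        ancestors[topic] = set(direct).union(*(ancestors[p] for p in direct))
        # Tier = length of the longest prerequisite chain ending at this topic.
        tier[topic] = 1 + max((tier[p] for p in direct), default=0)

    result = {}
    for topic in order:
        dependents = sum(topic in anc for anc in ancestors.values())
        earliest = len(ancestors[topic]) + 1
        latest = len(order) - dependents
        slack = latest - earliest
        # Assumed cutoffs: 0 weeks of slack is locked, 1-2 moderate, 3+ flexible.
        tag = "locked" if slack == 0 else "moderate" if slack <= 2 else "flexible"
        result[topic] = (tier[topic], earliest, latest, tag)
    return result


for name, (t, first, last, tag) in map_course(PREREQS).items():
    print(f"tier {t}: {name}, weeks {first}-{last}, {tag}")
```

Under these assumed arrows, GDP & national income can only go in Week 2, while Unemployment can sit anywhere from Week 3 to Week 7, because nothing in the sketch depends on it.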

4. Follow-up prompts

Continue the conversation with Claude to refine, expand, or explore further.

Ask Claude to redraw with one thing moved

Try a reorder before you commit to it. Name the move, Claude redraws the map, and any topic that now comes before one of its prerequisites lights up.

Redraw the map with Money & Banking in Week 4 instead of Week 8. Show me what downstream topics lose a prereq.
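
The check behind a move like this can be sketched in a few lines. This is a rough illustration rather than Claude's method: the nine-week schedule, the prerequisite arrows, and the function name `broken_after_move` are hypothetical, and it assumes one topic per week, with the other weeks shifting to make room.

```python
# Hypothetical nine-week schedule, with Money & Banking in Week 8.
SCHEDULE = [
    "Supply & demand", "GDP & national income", "Unemployment",
    "Inflation", "Savings & investment", "Aggregate demand",
    "Aggregate supply", "Money & Banking", "Monetary policy",
]

# Hypothetical prerequisite arrows: topic -> topics it directly builds on.
PREREQS = {
    "GDP & national income": ["Supply & demand"],
    "Unemployment": ["GDP & national income"],
    "Inflation": ["GDP & national income"],
    "Savings & investment": ["GDP & national income"],
    "Aggregate demand": ["Savings & investment"],
    "Aggregate supply": ["Unemployment"],
    "Money & Banking": ["Savings & investment"],
    "Monetary policy": ["Money & Banking", "Aggregate demand"],
}


def broken_after_move(schedule, prereqs, topic, new_week):
    """Hypothetical helper: (topic, prereq) pairs taught out of order after a move."""
    order = [t for t in schedule if t != topic]
    order.insert(new_week - 1, topic)  # weeks are 1-indexed
    week = {t: i for i, t in enumerate(order, start=1)}
    # A pair is broken when the prerequisite now lands after the topic needing it.
    return [(t, p) for t in order for p in prereqs.get(t, []) if week[p] > week[t]]


print(broken_after_move(SCHEDULE, PREREQS, "Money & Banking", 4))
# [('Money & Banking', 'Savings & investment')]
print(broken_after_move(SCHEDULE, PREREQS, "Money & Banking", 9))
# [('Monetary policy', 'Money & Banking')]
```

The direction of the move matters. Moving a topic earlier can put it ahead of its own prerequisites; moving it later can put it behind the topics that build on it.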

Ask Claude to write the revised syllabus from the graph

Claude writes the week-by-week syllabus, with chapter mappings, from the order you landed on in the graph, ready to hand to students.

Write the revised schedule based on the reorder we landed on. Week by week, with chapter mappings.

5. Tricks, tips, and troubleshooting

How you word your prompt shapes what you get

"Which topics depend on which" is the phrasing that gets a graph: you're asking for structure, and a graph shows where the flex is. The same phrasing works on anything you're sequencing, such as a training plan, an onboarding path, or a reading list where some items build on others.

Check the visual against your own understanding

The locked/moderate/flexible tags are Claude's reading of the dependencies, based on standard textbook orderings and prerequisite logic. You know your course. If Claude marked a week "flexible" that you know has a hidden dependency (a concept you build on in discussion, a problem set that assumes it), catch it before you reorder. Wherever you'd tag a week differently, your course-specific knowledge beats the generic read.
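
A single hidden dependency can remove much of the apparent freedom. The sketch below shows this by brute force, listing every valid order of a seven-topic toy course before and after adding one arrow. The prerequisite arrows, the extra problem-set dependency, and the name `valid_orders` are assumptions made for illustration.

```python
from itertools import permutations

# Hypothetical "textbook" arrows: topic -> topics it directly builds on.
generic = {
    "Supply & demand": [],
    "GDP & national income": ["Supply & demand"],
    "Unemployment": ["GDP & national income"],
    "Savings & investment": ["GDP & national income"],
    "Aggregate demand": ["Savings & investment"],
    "Aggregate supply": ["GDP & national income"],
    "AD-AS equilibrium": ["Aggregate demand", "Aggregate supply"],
}

# Hypothetical hidden dependency: the Aggregate supply problem set
# assumes students have already covered Unemployment.
yours = {**generic, "Aggregate supply": ["GDP & national income", "Unemployment"]}


def valid_orders(prereqs):
    """Hypothetical helper: every one-topic-per-week order that respects prereqs."""
    return [
        order for order in permutations(prereqs)
        if all(order.index(p) < order.index(t) for t in prereqs for p in prereqs[t])
    ]


for label, graph in (("generic", generic), ("yours", yours)):
    orders = valid_orders(graph)
    # Weeks in which Unemployment appears across all valid orders.
    weeks = sorted({o.index("Unemployment") + 1 for o in orders})
    print(label, len(orders), weeks)
# generic 15 [3, 4, 5, 6, 7]
# yours 6 [3, 4, 5]
```

In this toy course, one extra arrow cuts the valid orders from 15 to 6 and rules out teaching Unemployment in the last two weeks. Brute force only suits a handful of topics; a 15-week course has over a trillion permutations.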

What to do with the visual next

Ask Claude to turn the dependency view into an artifact and share it with students; the map you used to plan doubles as a study map for them. Whether and how you can share it depends on your Claude plan. To reuse this format for next semester's course, ask Claude to turn it into a skill. Or, once the order is settled, ask for the revised syllabus itself as a document.

6. Ready to try for yourself?

Try it on the syllabus where the middle keeps moving around: attach it, ask which topics depend on which, and see where you have room to rearrange. It works on web or desktop at claude.ai.