Practice case interviews with feedback

Work through consulting cases with structured frameworks, guidance, and intelligent feedback

15 min | Education | Claude

1. Describe the task

Claude can extract data from case materials, build financial models, and analyze your work, so you can practice cases and get feedback on them. Let Claude handle repetitive data entry and spreadsheet organization while you focus on the strategic thinking.

Upload your practice case study and tell Claude what you're working toward, whether that's interview prep, skill development, or learning proven frameworks.

I'm practicing for consulting interviews. Set up this practice scenario for me—using case I've uploaded, extract the data into an spreadsheet model with formulas and frameworks. Then, tell me what questions I should focus on.

After I finish my analysis and write my recommendation, I'll share it for feedback. Review it like a senior partner would: check my numbers, evaluate my logic, and tell me specifically what needs improvement.

2. Give Claude context

Share your case materials with Claude so the practice materials it builds are tailored to your case.

Required context

Upload your practice case study files so Claude can analyze the case, find the relevant data points, and build the tools you need to practice effectively.

Practice case problem (PDF)

3. What Claude creates

Claude builds a complete practice environment: a spreadsheet model with extracted data and analytical frameworks, plus structured guidance on what to analyze and how to approach your recommendation.

I've set up your complete case practice workspace. Here's what I've created:

1. Financial Analysis Model

Your spreadsheet includes:

  • Data extraction sheet: All key metrics from the case (revenue, costs, market data, customer segments) organized and labeled
  • Calculation sheets: Profitability analysis with breakdown by business line, margin calculations, and growth projections
  • Framework templates: Pre-built structures for break-even analysis, market sizing, and competitive positioning
  • Scenario analysis: Adjustable assumption cells so you can test different strategies
  • Dashboard summary: Key findings and metrics that should drive your recommendation
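
To sanity-check the calculation sheets, it helps to know the arithmetic behind them. This is a minimal sketch of margin and break-even by business line, not the model Claude generates. The BusinessLine class, the line names, and all figures are hypothetical, and it assumes a constant price and variable cost per unit.

```python
from dataclasses import dataclass
from math import ceil


@dataclass(frozen=True)
class BusinessLine:
    """Hypothetical row from a data extraction sheet."""
    name: str
    units: int
    price: float          # assumed constant per unit
    variable_cost: float  # assumed constant per unit
    fixed_cost: float

    @property
    def revenue(self) -> float:
        return self.units * self.price

    @property
    def profit(self) -> float:
        # Total contribution minus fixed costs
        return self.units * (self.price - self.variable_cost) - self.fixed_cost

    @property
    def margin(self) -> float:
        return self.profit / self.revenue

    def break_even_units(self) -> int:
        # Smallest whole number of units whose contribution covers fixed costs
        contribution = self.price - self.variable_cost
        if contribution <= 0:
            raise ValueError("No break-even: price does not exceed variable cost")
        return ceil(self.fixed_cost / contribution)


# Hypothetical figures, not taken from any case
lines = [
    BusinessLine("Dine-in", 40_000, 25.0, 10.0, 450_000),
    BusinessLine("Delivery", 20_000, 20.0, 15.0, 120_000),
]

for line in lines:
    print(f"{line.name}: margin {line.margin:.1%}, "
          f"break-even {line.break_even_units():,} units")
# Dine-in: margin 15.0%, break-even 30,000 units
# Delivery: margin -5.0%, break-even 24,000 units
```

With these made-up numbers, delivery sells 4,000 units fewer than it needs to break even, the kind of gap a dashboard should surface.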

2. Your Practice Guide

Key Questions to Answer:

  • What's driving the current profitability issue? (Use the data to quantify)
  • Which business segment offers the best growth opportunity?
  • What are the risks and how do you mitigate them?
  • What does success look like in 12 months?

Analyses You Should Complete:

  • Profitability breakdown by product line (the data's ready in your model)
  • Customer segment economics (CAC vs. LTV by segment)
  • Competitive positioning (use the market data I've extracted)
  • Growth scenario modeling (adjust the assumptions and see impact)
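
The segment economics analysis can be sketched in a few lines. This example assumes one common simplification of LTV (monthly gross profit divided by monthly churn, with no discounting); your case may call for a different definition. The segment_economics function, the segment names, and the figures are hypothetical.

```python
def segment_economics(cac: float, monthly_revenue: float,
                      gross_margin: float, monthly_churn: float) -> dict[str, float]:
    """Hypothetical helper comparing acquisition cost with lifetime value."""
    monthly_profit = monthly_revenue * gross_margin
    # Assumption: constant churn, so expected lifetime is 1 / churn months
    ltv = monthly_profit / monthly_churn
    return {
        "ltv": ltv,
        "ltv_to_cac": ltv / cac,
        # Months of gross profit needed to recover CAC, ignoring churn
        "payback_months": cac / monthly_profit,
    }


# Hypothetical segments, not taken from any case
segments = {
    "Families": segment_economics(60, 40, 0.50, 0.10),
    "Corporate": segment_economics(900, 300, 0.25, 0.05),
}

for name, m in segments.items():
    print(f"{name}: LTV {m['ltv']:,.0f}, LTV/CAC {m['ltv_to_cac']:.1f}, "
          f"payback {m['payback_months']:.0f} months")
# Families: LTV 200, LTV/CAC 3.3, payback 3 months
# Corporate: LTV 1,500, LTV/CAC 1.7, payback 12 months
```

Here the segment with the higher LTV returns less per unit of acquisition spend, which is why the comparison against CAC matters.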

Next Steps:

Work through your analysis using the Excel model—test scenarios, identify patterns in the data, and develop your strategic point of view. Once you've written your recommendation (even if it's rough), share it with me and I'll review it with senior partner-level feedback on both your analytical approach and strategic reasoning.

I'll look for: analytical rigor, logical structure, data usage, strategic insight, and practical implementability.
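
Testing scenarios means changing assumption cells and watching the projection respond. A minimal sketch of that idea, assuming constant annual revenue growth, variable costs as a fixed share of revenue, and flat fixed costs. The project_profit function, the scenario names, and the figures are hypothetical.

```python
def project_profit(revenue: float, fixed_cost: float, growth: float,
                   variable_cost_ratio: float, years: int) -> list[int]:
    """Hypothetical projection: annual profit, rounded to whole units."""
    profits = []
    for _ in range(years):
        revenue *= 1 + growth  # assumption: constant compound growth
        contribution = revenue * (1 - variable_cost_ratio)
        profits.append(round(contribution - fixed_cost))  # fixed costs stay flat
    return profits


# Hypothetical "assumption cells": (annual growth, variable cost ratio)
scenarios = {
    "Downside": (0.00, 0.50),
    "Base": (0.10, 0.40),
    "Upside": (0.20, 0.40),
}

results = {
    name: project_profit(1_000_000, 450_000, growth, ratio, years=3)
    for name, (growth, ratio) in scenarios.items()
}

for name, profits in results.items():
    print(name, profits)
# Downside [50000, 50000, 50000]
# Base [210000, 276000, 348600]
# Upside [270000, 414000, 586800]
```

Keeping the assumptions separate from the formula mirrors the spreadsheet layout: you change inputs in one place and the calculation stays untouched.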

4. Follow-up prompts

Continue the conversation with Claude to refine, expand, or explore further.

Compare your approach to alternative solutions

Ask Claude to describe other valid approaches so you can see new ways to solve the same case. Comparing them with your own helps you spot gaps in your methodology and expand your analytical toolkit.

What would a different but equally strong approach look like? Show me an alternative analytical path I could have taken.

Dive deeper into specific frameworks

Learn individual analytical techniques and how to apply them effectively under interview pressure.

Walk me through how to use a profitability tree for this case. What should I be calculating at each branch? Show me what insights I'm looking for at each level.
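
A profitability tree splits profit into revenue and cost, then splits each into its drivers. One way to sketch it, assuming the common breakdown of revenue into price times volume and cost into variable plus fixed, is to compute every branch for two periods and compare them. The profit_tree function and all figures are hypothetical.

```python
def profit_tree(price: int, volume: int, unit_cost: int, fixed_cost: int) -> dict[str, int]:
    """Hypothetical tree: one value per branch, listed from the root down."""
    revenue = price * volume
    variable_cost = unit_cost * volume
    cost = variable_cost + fixed_cost
    return {
        "Profit": revenue - cost,
        "Revenue": revenue,
        "Price": price,
        "Volume": volume,
        "Cost": cost,
        "Variable cost": variable_cost,
        "Unit cost": unit_cost,
        "Fixed cost": fixed_cost,
    }


# Depth of each branch, used only to indent the printout
DEPTH = {"Profit": 0, "Revenue": 1, "Price": 2, "Volume": 2, "Cost": 1,
         "Variable cost": 2, "Unit cost": 3, "Fixed cost": 2}

# Hypothetical figures for two periods
last_year = profit_tree(price=25, volume=40_000, unit_cost=10, fixed_cost=450_000)
this_year = profit_tree(price=25, volume=42_000, unit_cost=13, fixed_cost=460_000)

change = {branch: this_year[branch] - last_year[branch] for branch in last_year}

for branch, delta in change.items():
    print(f"{'  ' * DEPTH[branch]}{branch}: {delta:+,}")
```

Reading down these made-up numbers, profit falls by 106,000 even though revenue rises by 50,000. Cost rises by 156,000, and 146,000 of that is variable cost, so the unit cost branch is the one to investigate.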

Request a review of your work

Get specific feedback on logical gaps, weak conclusions, or missing analysis before you finalize your recommendation.

Here's my draft recommendation for the restaurant expansion case: [paste your analysis]. Is my logic sound? What assumptions am I making that I haven't tested? What would make this recommendation stronger?
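
Before asking for a review, you can find your most fragile assumptions with a one-at-a-time sensitivity check. This sketch assumes the recommendation rests on simple (undiscounted) payback for a new location and moves each input 10% in the unfavorable direction. The payback_years function, the input names, the 10% step, and the figures are hypothetical.

```python
from math import inf


def payback_years(investment: float, covers: float, avg_check: float,
                  unit_cost: float, fixed_cost: float) -> float:
    """Hypothetical simple payback: investment divided by annual profit."""
    annual_profit = covers * (avg_check - unit_cost) - fixed_cost
    return investment / annual_profit if annual_profit > 0 else inf


# Hypothetical base-case assumptions
base = {"investment": 600_000, "covers": 40_000, "avg_check": 25.0,
        "unit_cost": 10.0, "fixed_cost": 450_000}

# Assumed 10% move in the unfavorable direction for each input
adverse = {"investment": 1.1, "covers": 0.9, "avg_check": 0.9,
           "unit_cost": 1.1, "fixed_cost": 1.1}

# Change one input at a time, holding the rest at their base values
stressed = {
    name: payback_years(**{**base, name: base[name] * factor})
    for name, factor in adverse.items()
}
ranking = sorted(stressed, key=stressed.get, reverse=True)

print(f"base: {payback_years(**base):.1f} years")
for name in ranking:
    print(f"{name}: {stressed[name]:.1f} years")
# base: 4.0 years
# avg_check: 12.0 years
# covers: 6.7 years
# fixed_cost: 5.7 years
# unit_cost: 5.5 years
# investment: 4.4 years
```

In this example a 10% miss on average check triples the payback period, so that assumption needs the strongest evidence. The method ignores interactions between inputs, such as price affecting volume.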

5. Tricks, tips, and troubleshooting

Practice different case types

Use Claude to generate different case types: profitability, market entry, growth strategy, and pricing. The variety exposes you to more patterns and frameworks.

Store practice cases in a Project

Create a "Case Practice" Project and keep all your work there so you can compare cases and see your progress over time. With Memory in Projects, Claude can track your level of understanding and give more targeted feedback, such as identifying the concepts or frameworks you often struggle with.

Let Claude think longer for detailed reviews

When you want thorough feedback on a complex recommendation, adjust Claude's thinking settings before you ask so it can reason for longer. You'll get deeper analysis of your logic and more nuanced suggestions.

6. Ready to try for yourself?

Whether you're preparing for interviews at top consulting firms or simply building your strategic problem-solving muscles, the best way to improve is to practice with feedback. Upload a case PDF and start.