PRD from a problem statement

A structured PRD with the open questions flagged.

6 min · Product · Claude Cowork

Set up

Try a plugin

The Product Management plugin ships with /write-spec and other spec-writing skills as a starting point. /write-spec is already structured to interview you on the problem and produce a sectioned PRD. If your admin manages plugins and this one isn't available yet, skip this step. The prompt below works without it.

Product Management: Skills to write specs, synthesize research, run competitive analysis, and keep the roadmap honest
/write-spec: Interview the PM on a problem statement and draft a structured PRD

Connect your tools

Claude Cowork can do more when it works directly with your systems. You control its permissions and access.

To set up a connection, go to Customize → Connectors in Cowork.

Set your working folder

Drag the files you'll use (your org's PRD template, a recent PRD whose depth you like, any research notes on the problem) into one folder on your machine, then point Cowork at it. Cowork reads from that folder and writes the new PRD back to it.

Product / prds
prd-template.docx · Jan 5, 2026 · 14 KB
PRD-bulk-export.docx · Mar 20, 2026 · 38 KB
saved-views-research-notes.md (optional) · Apr 14, 2026 · 22 KB

In Cowork’s chat bar: Product / prds
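
Dragging the files is all you need, but if you set up a folder like this often, you could script it. This is a minimal sketch that copies the files listed above into one folder and stops if the template or the example PRD is missing. The stage_folder helper is hypothetical and not part of Cowork, treating those two files as required is an assumption, and the demo uses empty placeholder files in a temporary directory.

```python
import shutil
import tempfile
from pathlib import Path

# Assumption: the template and the example PRD are required; the notes are optional.
REQUIRED = ["prd-template.docx", "PRD-bulk-export.docx"]
OPTIONAL = ["saved-views-research-notes.md"]


def stage_folder(source: Path, target: Path) -> list:
    """Hypothetical helper: copy the PRD inputs from source into target."""
    missing = [name for name in REQUIRED if not (source / name).is_file()]
    if missing:
        raise FileNotFoundError(f"missing required files: {missing}")
    target.mkdir(parents=True, exist_ok=True)
    copied = []
    for name in REQUIRED + OPTIONAL:
        if (source / name).is_file():  # skips optional files that are absent
            shutil.copy2(source / name, target / name)
            copied.append(name)
    return copied


# Demo with empty placeholder files; the optional notes are left out.
with tempfile.TemporaryDirectory() as tmp:
    source = Path(tmp) / "downloads"  # hypothetical source folder
    source.mkdir()
    for name in REQUIRED:
        (source / name).touch()
    copied = stage_folder(source, Path(tmp) / "Product" / "prds")

print(copied)  # ['prd-template.docx', 'PRD-bulk-export.docx']
```

Copying rather than moving leaves your originals where they were.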

The prompt

Copy this into Claude Cowork

Write a PRD for the saved-views problem. Interview me first about the problem, who hits it, the constraints, and how we'd measure success. Then draft it in prd-template.docx, call out the goals and non-goals, match the depth of PRD-bulk-export.docx, and flag every open question for design review.

Why this works

Prompt

Ask to be interviewed. "Interview me first" turns a blank-page problem into a guided conversation; Cowork pulls the problem, users, constraints, and metrics out of your head before it writes a word of the spec.

Source

Point at your template. Naming prd-template.docx makes the draft follow your section order and depth, so the output reads like one of your PRDs and not a generic spec.

Prompt

List what's in and out of scope. Calling out goals and non-goals keeps scope honest; in review, what you decided not to do matters as much as what you decided to do.

Source

Show it what good looks like. Pointing at PRD-bulk-export.docx hands Cowork your quality bar; it matches the structure and depth of a PRD you already trust instead of guessing at both.

Prompt

Give open questions a destination. "For design review" names who picks up each unresolved item next, so it doesn't sit in a list nobody owns.

Get a better draft

What Cowork gives you back is mostly determined by what you put in. A real template, one PRD you like, and honest interview answers move the draft further than any rewording of the prompt, so invest there first.

Practice

Ask it to flag uncertainty. Add "flag anything you're not confident about" so you know where to look first when you review the draft.

Practice

Check the goals and open questions before it goes to review. Read the draft's goals and non-goals against what you said in the interview, and confirm every flagged open question is one you actually left open. Cowork fills gaps with reasonable guesses, and unchecked guesses are what design review catches. Fix what you didn't decide, then send it.
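
That check amounts to a simple comparison: anything in the draft that you didn't say in the interview is a possible guess. The sketch below shows the idea, assuming you've copied both sets of items into lists by hand. The unconfirmed_items helper, the section names, and every sample entry are hypothetical placeholders, not Cowork output.

```python
# Assumed section names; rename them to match your template.
SECTIONS = ("goals", "non_goals", "open_questions")


def unconfirmed_items(interview: dict, draft: dict) -> dict:
    """Hypothetical helper: per section, list draft items absent from the interview."""
    gaps = {}
    for section in SECTIONS:
        # Compare ignoring case and surrounding whitespace.
        said = {item.strip().lower() for item in interview.get(section, [])}
        gaps[section] = [
            item for item in draft.get(section, [])
            if item.strip().lower() not in said
        ]
    return gaps


# Placeholder entries for illustration only.
interview = {
    "goals": ["Save a filtered view"],
    "non_goals": ["Share views across teams"],
    "open_questions": ["Is there a limit per user?"],
}
draft = {
    "goals": ["Save a filtered view", "Pin a default view"],
    "non_goals": ["Share views across teams"],
    "open_questions": ["Is there a limit per user?"],
}

gaps = unconfirmed_items(interview, draft)
print(gaps["goals"])  # ['Pin a default view']
```

Matching is literal, so a reworded item also shows up as unconfirmed. Treat the output as a list of places to look first, not a verdict.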

Going forward