Preclinical study analysis

Build study reports by connecting to research platforms and compiling data across experiments.

10 min · Claude

1. Describe the task

Claude connects directly to research platforms like Benchling, so you can query complex experimental data as naturally as asking a colleague. It retrieves data from multiple notebook entries and sources, compares the studies, and creates polished reports, saving hours of manual compilation.

Start by telling Claude what studies you need to compare and what you want to understand about them.

Summarize the study designs for ST042 and ST043 and how they're different, including a table indicating key differences. Link all my notebook entries and sources.

2. Give Claude context

To enable this workflow, connect Claude to your research data management system, such as Benchling.

Required context

To pull data directly from your Benchling workspace, use the Benchling connector. Benchling is a remote connector, so it works in Claude on the web. Connect it from Customize → Connectors and sign in with your Benchling account.

Once connected, Claude can access your electronic lab notebooks, experimental protocols, and study data.

3. What Claude creates

Claude connects to Benchling's agents to retrieve your study data, then synthesizes a comprehensive summary with key differences highlighted.

Perfect! The research is complete. Here's a comprehensive summary of studies ST042 and ST043:

Study Overview

Both ST042 and ST043 are preclinical validation studies evaluating the same LNP003-L006 therapeutic formulation for hepatic phosphoglycerate mutase (PGM) protein restoration. They were run in parallel with identical test articles and analytical methods but used different animal models and dose ranges.

ST042: Restoring PGM Levels with LNP003

  • Study ID: bfi_ZWJIMRJbt
  • Duration: February 12, 2024 - March 6, 2025
  • Animal Model: Apolipoprotein E knockout (Apoe−/−) mice (n=14)
  • Study Context: Disease model for atherosclerosis/cardiovascular applications
  • Principal Investigator: Cecilia Cheng

ST043: Efficacy of PGM

  • Study ID: bfi_1cQtyNuu
  • Duration: January 8, 2024 - March 7, 2025
  • Animal Model: C57BL/6 wild-type mice (n=12)
  • Study Context: Standard efficacy assessment for baseline therapeutic evaluation
  • Principal Investigator: Cecilia Cheng
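
You can spot-check the "run in parallel" claim against the dates listed for each study. This is a minimal sketch, assuming durations are counted as elapsed days from start date to end date; STUDY_WINDOWS and overlap_days are hypothetical names, not part of Benchling or Claude.

```python
from datetime import date

# Hypothetical structure; the dates are copied from the study summary.
STUDY_WINDOWS = {
    "ST042": (date(2024, 2, 12), date(2025, 3, 6)),
    "ST043": (date(2024, 1, 8), date(2025, 3, 7)),
}


def overlap_days(a, b):
    """Hypothetical helper: elapsed days shared by two (start, end) windows."""
    latest_start = max(a[0], b[0])
    earliest_end = min(a[1], b[1])
    return max(0, (earliest_end - latest_start).days)


# Assumption: duration = end - start, in elapsed days.
durations = {k: (end - start).days for k, (start, end) in STUDY_WINDOWS.items()}
shared = overlap_days(STUDY_WINDOWS["ST042"], STUDY_WINDOWS["ST043"])

print(durations)  # {'ST042': 388, 'ST043': 424}
print(shared)     # 388
```

The overlap equals ST042's full duration, so ST042 ran entirely within ST043's window.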

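Key Differences Table

Attribute           ST042                                  ST043
Study ID            bfi_ZWJIMRJbt                          bfi_1cQtyNuu
Duration            February 12, 2024 - March 6, 2025      January 8, 2024 - March 7, 2025
Animal model        Apoe−/− mice (n=14)                    C57BL/6 wild-type mice (n=12)
Dose range          0.5-1.0 mg/kg                          0.75-1.5 mg/kg
Tissue collection   64 samples (liver, blood, spleen)      14 samples (enhanced brain tissue analysis)
Purpose             Efficacy in a disease-relevant model   Baseline therapeutic window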

How They Differ

1. Animal Models

ST042 used a disease model (Apoe−/− mice) with validated amyloid pathology to assess efficacy in a context relevant to atherosclerosis and cardiovascular translational applications. ST043 used standard wild-type mice to establish baseline therapeutic efficacy without disease confounders.

2. Dosing Strategy

ST043 explored higher dose ranges (0.75-1.5 mg/kg) compared to ST042 (0.5-1.0 mg/kg), providing dose-response data across an expanded therapeutic window.
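
The sketch below shows how the two ranges relate and what a mg/kg dose means for a single animal. The 25 g body weight is an illustrative value, not study data, and all names in the code are hypothetical.

```python
# Dose ranges in mg/kg from the summary.
DOSE_RANGES = {"ST042": (0.5, 1.0), "ST043": (0.75, 1.5)}
BODY_WEIGHT_G = 25  # Assumption: illustrative mouse weight, not study data.


def dose_ug(mg_per_kg, weight_g):
    """Hypothetical helper: 1 mg/kg equals 1 ug/g, so multiply by grams."""
    return mg_per_kg * weight_g


lows, highs = zip(*DOSE_RANGES.values())
combined = (min(lows), max(highs))  # span covered by either study
overlap = (max(lows), min(highs))   # span covered by both studies
per_animal = {
    study: (dose_ug(low, BODY_WEIGHT_G), dose_ug(high, BODY_WEIGHT_G))
    for study, (low, high) in DOSE_RANGES.items()
}

print(combined, overlap)  # (0.5, 1.5) (0.75, 1.0)
print(per_animal)         # {'ST042': (12.5, 25.0), 'ST043': (18.75, 37.5)}
```

The ranges overlap between 0.75 and 1.0 mg/kg.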

3. Tissue Collection Scope

ST042 had more comprehensive tissue collection (64 samples from liver, blood, and spleen), while ST043 had focused collection (14 samples) with enhanced brain tissue analysis for potential neurological applications.

4. Strategic Purpose

ST042 validated efficacy in a disease-relevant model, while ST043 provided clean therapeutic signal data for establishing the baseline therapeutic window.

Shared Elements

Both studies used:

  • Identical LNP003-L006 formulation (bfi_nQkcz2Zb2)
  • Same analytical methods (HPLC, ELISA, histology)
  • Oral administration based on body weight
  • Three-group design (control, low dose, high dose)
  • Same sampling timepoints (D2 T0 and D7)
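
Sorting study attributes into "different" and "shared" amounts to a field-by-field comparison. Here is a minimal sketch of that idea, not how Claude or Benchling does it: the values come from the summary, while the field names and compare_studies are hypothetical.

```python
# Hypothetical field names; values are taken from the study summary.
st042 = {
    "formulation": "LNP003-L006",
    "route": "oral",
    "groups": ("control", "low dose", "high dose"),
    "animal_model": "Apoe-/-",
    "animals": 14,
    "dose_mg_per_kg": (0.5, 1.0),
    "samples": 64,
}
st043 = {
    "formulation": "LNP003-L006",
    "route": "oral",
    "groups": ("control", "low dose", "high dose"),
    "animal_model": "C57BL/6 wild-type",
    "animals": 12,
    "dose_mg_per_kg": (0.75, 1.5),
    "samples": 14,
}


def compare_studies(a, b):
    """Hypothetical helper: split fields into shared values and differing pairs."""
    shared, different = {}, {}
    for field in sorted(a.keys() | b.keys()):
        # A field absent from one record shows up as None and counts as a difference.
        left, right = a.get(field), b.get(field)
        if left == right:
            shared[field] = left
        else:
            different[field] = (left, right)
    return shared, different


shared, different = compare_studies(st042, st043)
print(list(shared))     # ['formulation', 'groups', 'route']
print(list(different))  # ['animal_model', 'animals', 'dose_mg_per_kg', 'samples']
```

Iterating over the union of both key sets means a field recorded for only one study is surfaced instead of silently dropped.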

Key Documentation

ST042 Notebook Entries

  • EXP25000831 - Primary study report
  • EXP25000829 - IND application report
  • EXP24000468 - HPLC analytical protocol

ST043 Notebook Entries

  • EXP24000469 - HPLC analytical protocol

Cross-Study Documentation

  • Comparative analysis template for ST041, ST042, and ST043

Conclusion

These complementary studies demonstrate that LNP003-L006 effectively restores hepatic PGM protein levels in both wild-type and disease models, with robust dose-dependent efficacy. ST042's 3.5-fold increase in protein levels between dose groups and peak response of 511 µg/mL validates therapeutic potential in a disease-relevant context, while ST043 confirms activity across higher dose ranges in standard models.

4. Follow-up prompts

Continue the conversation with Claude to refine, expand, or explore further.

Generate regulatory documentation

After reviewing the study comparison, ask Claude to create a polished report.

From these results, generate a Study Report that I can include in my regulatory submission.

5. Tricks, tips, and troubleshooting

Connects directly to your source data

When you ask Claude to "link all my notebook entries," it queries Benchling's database and retrieves actual entry IDs with clickable links. This maintains full traceability back to raw experimental data, which is essential for regulatory compliance and internal validation.

Claude provides Benchling notebook URLs (like benchling.com/entry/bfi_ZWJIMRJbt) so you can click through to review the original experiment protocols, attachments, results, and visualizations. This gives you full context beyond what appears in the summary.
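
One way to check traceability yourself is to list every ID a summary cites that has no matching link. This minimal sketch infers its patterns from the examples on this page (EXP plus eight digits, bfi_ plus letters and digits, and URLs ending in the ID). Those patterns are assumptions, your workspace's IDs and URLs may look different, and unlinked_ids is a hypothetical helper.

```python
import re

# Assumption: ID and URL shapes are inferred from this page's examples only.
ID_PATTERN = r"EXP\d{8}|bfi_[A-Za-z0-9]+"
CITED = re.compile(rf"\b(?:{ID_PATTERN})\b")
LINKED = re.compile(rf"benchling\.com/entry/({ID_PATTERN})\b")


def unlinked_ids(text):
    """Hypothetical helper: return cited IDs that never appear inside a URL."""
    return sorted(set(CITED.findall(text)) - set(LINKED.findall(text)))


# Illustrative text built from IDs that appear in the sample summary.
summary = "ST042 (benchling.com/entry/bfi_ZWJIMRJbt) is reported in EXP25000831."
print(unlinked_ids(summary))  # ['EXP25000831']
```

This only confirms that a link is present in the text. You still need to open each link to confirm it points to the right entry.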

6. Ready to try for yourself?

What used to take days of compiling and validating across tools now takes minutes. Connect Claude to your research platform and query your experimental data the way you'd ask a colleague, with full traceability and regulatory-ready outputs.