Prep scattered documents for a compliance audit

Turn a folder of scattered policy documents, contracts, and records into an organized, clearly named collection ready for regulatory review.

15 min · Legal · Claude Cowork

1. Describe the task

In the desktop app, Claude can process an entire folder of audit documents at once: policies, procedures, contracts, evidence, and scans. It reads each file to work out what it is, so you don't need to rename or sort anything beforehand.

Your prompt just needs the audit framework and scope. Claude categorizes every file against that framework, renames each one to match its category, and flags gaps in your documentation while you move on to something else. Here's an example prompt:

I have 100+ documents for our upcoming SOC 2 audit in this folder. Right now they're scattered with names like "policy_v2_final.docx" and "scan0042.pdf". I need to organize them before the auditors arrive:

  • Rename files with clear titles showing document type, effective date, and which control area they cover
  • Group by control category (Access Control, Change Management, Incident Response, etc.)
  • Flag any control areas where we seem to have gaps in documentation

Our audit scope covers security, availability, and confidentiality. The audit period is January through December 2024.
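
It can help to settle on a naming pattern before you run the prompt. Here is a minimal sketch of one pattern that covers document type, effective date, and control area. The pattern, the target_path and slug helpers, and the sample title and date are all assumptions for illustration, not a format Claude is guaranteed to choose.

```python
import re
from datetime import date
from pathlib import PurePosixPath


def slug(text):
    """Replace each run of non-alphanumeric characters with one hyphen."""
    return re.sub(r"[^A-Za-z0-9]+", "-", text).strip("-")


def target_path(original, control_area, doc_type, title, effective):
    """Hypothetical pattern: <area>/<area>_<type>_<title>_<YYYY-MM-DD><ext>."""
    ext = PurePosixPath(original).suffix.lower()  # keep the original file type
    area = slug(control_area)
    name = f"{area}_{slug(doc_type)}_{slug(title)}_{effective.isoformat()}{ext}"
    return f"{area}/{name}"


# The title and effective date below are made-up sample values.
new_path = target_path(
    "policy_v2_final.docx", "Access Control", "Policy",
    "Password Standard", date(2024, 3, 1),
)
print(new_path)
# Access-Control/Access-Control_Policy_Password-Standard_2024-03-01.docx
```

Repeating the control area in the file name keeps it readable if someone copies the file out of its folder. If you prefer a specific pattern, paste an example of it into your prompt.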

2. Give Claude context

In Claude Desktop, Claude can work directly with your local files. Point it at your audit folder and it can read everything inside, including PDFs, Word docs, spreadsheets, and scans.

What to expect: After your initial prompt, Claude may ask questions about your audit scope and requirements, then list its steps and mark each one done as it works. Your answers help it work more independently and deliver results that need less cleanup. To review the approach first, ask Claude in your prompt to share its plan and wait for your OK.

Required context

To get started:

  • Download Claude Desktop and start a new task
  • In the Claude desktop app, give Claude access to the folder containing your audit documents, or use the + button to add individual files
  • Include your audit scope or control framework so Claude can categorize documents against it
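
Before you share the folder, a quick file count gives you a number to compare with the total Claude reports. This is a small optional sketch; the count_by_extension helper is hypothetical, and the demo uses a temporary folder with empty sample files in place of your real one.

```python
import tempfile
from collections import Counter
from pathlib import Path


def count_by_extension(folder):
    """Count files under folder (including subfolders) by lowercase extension."""
    return Counter(
        p.suffix.lower() or "(none)"
        for p in Path(folder).rglob("*")
        if p.is_file()
    )


# Demo only: a temporary folder with empty, made-up sample files.
with tempfile.TemporaryDirectory() as tmp:
    for name in ["policy_v2_final.docx", "scan0042.pdf", "scan0043.PDF"]:
        (Path(tmp) / name).touch()
    counts = count_by_extension(tmp)

print(sum(counts.values()), sorted(counts.items()))
# 3 [('.docx', 1), ('.pdf', 2)]
```

Hidden system files are counted too, so a small difference from Claude's total may just be files that aren't audit documents.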

3. What Claude creates

Claude reviews the entire folder, produces a rename mapping organized by control area, shows how well each area is covered, and flags potential gaps. A response might look like this:

I've reviewed all 156 documents in your audit folder. Here's what I found:

Document Inventory

  • Policies: 24 documents
  • Procedures: 31 documents
  • Contracts and agreements: 18 documents
  • Evidence and logs: 67 documents
  • Training records: 16 documents

Coverage by Control Area

Well covered: Access Control (28), Change Management (22), Vendor Management (18)

May need attention: Incident Response (8), Data Backup & Recovery (6)

Gaps Identified

  • Incident Response: No evidence of testing or tabletop exercises
  • Backup & Recovery: No restoration test evidence
  • Business Continuity: Not in inventory

Want me to proceed with the reorganization?
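
Before approving the reorganization, you can sanity-check the numbers in a summary like this one. The sketch below uses the sample counts above. The cutoff of 10 documents and the status helper are assumptions chosen to reproduce the sample groupings, not the rule Claude applies.

```python
# Counts copied from the sample response.
inventory = {"Policies": 24, "Procedures": 31, "Contracts and agreements": 18,
             "Evidence and logs": 67, "Training records": 16}
coverage = {"Access Control": 28, "Change Management": 22,
            "Vendor Management": 18, "Incident Response": 8,
            "Data Backup & Recovery": 6}

THRESHOLD = 10  # assumed cutoff, for illustration only


def status(count):
    """Label a control area by how many documents map to it."""
    if count == 0:
        return "Not in inventory"
    return "Well covered" if count >= THRESHOLD else "May need attention"


# Areas the audit expects, including one with no documents at all.
expected = list(coverage) + ["Business Continuity"]
report = {area: status(coverage.get(area, 0)) for area in expected}

total = sum(inventory.values())   # 156, matching the reported total
listed = sum(coverage.values())   # 82 across the five listed areas
print(total, listed, total - listed)  # 156 82 74
print(report["Business Continuity"])  # Not in inventory
```

If each document is counted once, the five listed areas account for 82 of the 156 files, so it's worth asking where the other 74 will go. Counts also can't reveal content gaps such as missing restoration tests; those only show up by reading the documents.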

4. Follow-up prompts

Continue the conversation with Claude to refine, expand, or explore further.

Create the control matrix as a spreadsheet

Claude can write files directly to your folder. Instead of copying output from the conversation, have it create the matrix as an Excel file you can share with auditors.
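
To picture the shape of the matrix, here is a minimal sketch that writes CSV instead of Excel so it needs only the standard library. The control IDs, descriptions, file names, and the "Covered"/"Gap" rule are placeholders, not real SOC 2 criteria.

```python
import csv
import io

# Hypothetical controls and evidence files, for illustration only.
controls = {
    "CTRL-01": "Access is reviewed periodically",
    "CTRL-02": "Backups are test-restored",
}
evidence = {"CTRL-01": ["access_review.xlsx", "access_policy.docx"]}


def build_matrix(controls, evidence):
    """Return CSV text with one row per control."""
    buf = io.StringIO()
    writer = csv.writer(buf, lineterminator="\n")
    writer.writerow(["Control ID", "Description",
                     "Evidence documents", "Coverage status"])
    for control_id, description in controls.items():
        docs = evidence.get(control_id, [])
        # Assumed rule: any linked document counts as covered.
        writer.writerow([control_id, description, "; ".join(docs),
                         "Covered" if docs else "Gap"])
    return buf.getvalue()


matrix = build_matrix(controls, evidence)
print(matrix)
```

Looping over the controls rather than the documents means a control with no evidence still gets a row. The prompt below asks Claude for the same four columns.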

"Create a spreadsheet in this folder mapping each SOC 2 control to the documents that support it. Include columns for control ID, description, evidence documents, and coverage status."

Pull evidence from your ticketing system

Use Claude in Chrome for web-based tools. If your change management or incident response evidence lives in Jira, ServiceNow, or another web tool, Claude can read it directly from the browser.
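
Showing that you follow a procedure comes down to checking each ticket against a concrete rule. The sketch below assumes one such rule, approval on or before deployment. The ticket keys, dates, and field names are made up and are not Jira's or ServiceNow's actual schema.

```python
from datetime import date

# Made-up tickets with hypothetical field names.
tickets = [
    {"key": "CHG-1", "approved": date(2024, 7, 2), "deployed": date(2024, 7, 3)},
    {"key": "CHG-2", "approved": None, "deployed": date(2024, 8, 9)},
    {"key": "CHG-3", "approved": date(2024, 9, 5), "deployed": date(2024, 9, 4)},
]


def exceptions(tickets):
    """Return keys of tickets with no approval or approval after deployment."""
    return [
        t["key"] for t in tickets
        if t["approved"] is None or t["approved"] > t["deployed"]
    ]


flagged = exceptions(tickets)
print(f"{len(tickets) - len(flagged)} of {len(tickets)} passed")  # 1 of 3 passed
print(flagged)  # ['CHG-2', 'CHG-3']
```

If your procedure has rules like this, consider spelling them out when you adapt the prompt below, so the summary lists exceptions as well as passes.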

"I have Jira open with our change management tickets. Pull the last 6 months of change requests and create a summary document showing we follow our change management procedure."

Generate policy summaries for the walkthrough

Create a reference doc for your audit conversations. Claude reads each policy and writes a cheat sheet you can use when auditors ask questions.
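
A fixed layout per policy keeps the cheat sheet easy to scan. Here is a rough sketch of one possible entry format; the render_entry helper and all the sample policy text are assumptions, not output from Claude.

```python
from datetime import date


def render_entry(name, covers, updated, requirements):
    """Format one policy entry, insisting on 2-3 key requirements."""
    if not 2 <= len(requirements) <= 3:
        raise ValueError(f"{name}: expected 2-3 key requirements")
    lines = [name, f"Covers: {covers}", f"Last updated: {updated.isoformat()}"]
    lines += [f"  - {req}" for req in requirements]
    return "\n".join(lines)


# Made-up policy details, for illustration only.
entry = render_entry(
    "Incident Response Policy",
    "Reporting and handling security incidents",
    date(2024, 2, 15),
    ["Report incidents to the security team", "Record each incident in a ticket"],
)
print(entry)
```

Capping the number of requirements helps the whole sheet stay on one page. The prompt below asks for the same fields.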

"Read our policies folder and create a one-page reference doc. For each policy: what it covers, last updated date, and the 2-3 key requirements I should be able to explain."

5. Tricks, tips, and troubleshooting

Point Claude at the mess, not just the polished files

If you have a "to be organized" folder with random scans and downloads, that's exactly where to start. Claude can make sense of poorly named files from their content.

Use your existing framework as a guide

If you have a control matrix, audit checklist, or framework mapping, include it in the folder. Claude uses it to categorize documents more accurately.
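
A framework mapping can also double as a spot check on the results. The sketch below uses simple keyword counting, which is much cruder than having Claude read each file and is not how Claude categorizes documents. The keywords and the categorize helper are assumptions for illustration.

```python
# Hypothetical mapping from control area to lowercase keywords.
framework = {
    "Access Control": ["password", "access review", "mfa"],
    "Change Management": ["change request", "rollback", "deployment"],
    "Incident Response": ["incident", "tabletop", "escalation"],
}


def categorize(text):
    """Pick the area with the most keyword hits; ties go to the first listed."""
    lowered = text.lower()
    scores = {
        area: sum(lowered.count(word) for word in words)
        for area, words in framework.items()
    }
    best = max(scores, key=scores.get)
    return best if scores[best] > 0 else "Uncategorized"


print(categorize("Quarterly access review completed; MFA enforced."))
# Access Control
print(categorize("Lunch menu"))  # Uncategorized
```

Files where the keyword result disagrees with Claude's category are good candidates for a manual look.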

6. Ready to try for yourself?

Give Claude access to your audit folder and get organized documentation, a list of gaps, and a clear picture of your audit readiness.