Prepare and plan from your calendar

Claude in Chrome reads your calendar, pulls context from email threads, flags which meetings need prep, and books rooms for the ones missing them. Run it every evening and start each day knowing what's coming.

10 min · Claude in Chrome

1. Describe the task

Claude in Chrome lets Claude interact directly with web pages: it reads content, clicks, types, and navigates sites on your behalf. For calendar prep, this means Claude can open your Google Calendar, check each meeting's attendee list, switch to Gmail to search for relevant threads with those people, and book conference rooms.

Point Claude at your Google Calendar and tell it what to look for. It cross-references your calendar and email, surfaces what needs your attention, and can fix gaps such as a missing room or video link.

Look at my calendar and help me get ready for tomorrow.

For each meeting:

  • Tell me if it's internal or external (check the attendee domains)
  • Find any recent email threads with those attendees about this topic
  • Flag if the meeting is missing a room (for in-person) or a video link (for remote). If it is, assign one to the meeting.
  • For external meetings, note anything I should review beforehand, like relevant docs attached to the meeting or related emails.

Give me a quick prep summary for the day, finding what needs my attention before I show up.
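Two of the checks in this prompt, internal vs. external and missing logistics, come down to simple rules. The minimal sketch below spells them out so you can see what you are asking for. You don't need to run it, and it is not how Claude works internally. The Meeting fields, the function names, the email addresses, and the example.com company domain are all assumptions made for illustration.

```python
from dataclasses import dataclass
from typing import List, Optional

# Assumption: hypothetical company domain; substitute your own.
COMPANY_DOMAIN = "example.com"


@dataclass
class Meeting:
    """Hypothetical model of a calendar event."""
    title: str
    attendees: List[str]
    in_person: bool
    room: Optional[str] = None
    video_link: Optional[str] = None


def is_external(meeting: Meeting) -> bool:
    # One attendee outside the company domain makes the meeting external.
    domains = {a.rsplit("@", 1)[-1].lower() for a in meeting.attendees}
    return any(d != COMPANY_DOMAIN for d in domains)


def missing_logistics(meeting: Meeting) -> Optional[str]:
    # In-person meetings need a room; remote meetings need a video link.
    if meeting.in_person and not meeting.room:
        return "No room"
    if not meeting.in_person and not meeting.video_link:
        return "No video link"
    return None


# Hypothetical attendees, for illustration only.
review = Meeting("Quarterly review", ["me@example.com", "lee@acme.com"], in_person=True)
print(is_external(review), missing_logistics(review))  # True No room
```

If your company uses more than one email domain, name them all in your prompt so colleagues aren't flagged as external.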

2. Give Claude context

Claude reads your calendar and email directly in Chrome. It cross-references attendees, threads, and meeting details to build context.
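One way to picture the cross-referencing is as a Gmail search built from a meeting's attendee list. This sketch assembles such a query from Gmail's from:, to:, OR, and newer_than: search operators. The gmail_query helper, the addresses, and the 14-day window are assumptions, and the searches Claude actually runs may look different.

```python
from typing import List, Optional


def gmail_query(attendees: List[str], me: str,
                topic: Optional[str] = None, days: int = 14) -> str:
    """Hypothetical helper: build a Gmail search string for one meeting."""
    # Leave yourself out, or nearly every message would match.
    others = [a for a in attendees if a.lower() != me.lower()]
    if not others:
        raise ValueError("no other attendees to search for")
    people = " OR ".join(f"from:{a} OR to:{a}" for a in others)
    parts = [f"({people})"]
    if topic:
        parts.append(f'"{topic}"')  # quotes request an exact phrase
    parts.append(f"newer_than:{days}d")  # assumption: 14 days counts as "recent"
    return " ".join(parts)


# Hypothetical addresses, for illustration only.
query = gmail_query(["me@example.com", "lee@acme.com"], me="me@example.com")
print(query)  # (from:lee@acme.com OR to:lee@acme.com) newer_than:14d
```

The topic is optional on purpose: a relevant thread may never mention the meeting title, so searching by people alone casts a wider net.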

Required context

Open Google Calendar to tomorrow's date in one tab and Gmail in another, and make sure you're logged in to both. Claude navigates between them to gather context for each meeting.

3. What Claude creates

Claude reviews each meeting and gives you a prep summary organized by what needs attention.

Tomorrow: Wednesday, December 18

You have 7 meetings. Here's what I found:

Needs Prep (External Meetings)

| Meeting | Time | Context |
| --- | --- | --- |
| Acme Corp quarterly review | 10:00 AM | External (3 attendees from @acme.com). Found email thread from Dec 12 where they asked about API rate limits; might come up. No room booked. |
| Vendor intro - DataFlow | 2:00 PM | External (new contact). They sent a capabilities deck on Dec 15 you haven't opened. Zoom link is in the invite. |

Missing Logistics

| Meeting | Issue | Suggested Fix |
| --- | --- | --- |
| Acme Corp quarterly review | No room | Book Sequoia (seats 6, available) |
| Team planning sync | No room | Book Birch (seats 8, available) |
| Design review | No video link | Found Meet link in thread with Sarah. Add to invite? |

Ready to Go (No Action Needed)

  • Standup — 9:00 AM, has Zoom link, recurring
  • Marcus 1:1 — 11:30 AM, internal, has room (Aspen)
  • End of day sync — 4:30 PM, internal, has Meet link

Quick Prep Summary

  1. Review the API rate limits thread before Acme call (I can pull the key points if helpful)
  2. Open the DataFlow deck before the 2pm—it's 12 slides
  3. Book rooms for Acme and Team planning
  4. Add Meet link to Design review

Want me to book those rooms and add the video link now?
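The sample summary lists eight entries for seven meetings because the groups overlap: the Acme review is both external and missing a room. This sketch reproduces that grouping from the sample data. The triage function and the tuple layout are assumptions, as is treating every meeting not marked external as internal; Claude may organize its summary differently.

```python
# (title, is_external, logistics issue or None), taken from the sample summary.
# Assumption: meetings not listed as external are internal.
MEETINGS = [
    ("Standup", False, None),
    ("Acme Corp quarterly review", True, "No room"),
    ("Marcus 1:1", False, None),
    ("Vendor intro - DataFlow", True, None),
    ("Team planning sync", False, "No room"),
    ("Design review", False, "No video link"),
    ("End of day sync", False, None),
]


def triage(meetings):
    """Hypothetical helper: sort meetings into the three summary groups."""
    groups = {"needs_prep": [], "missing_logistics": [], "ready": []}
    for title, external, issue in meetings:
        # The first two checks are independent, so a meeting can land in both.
        if external:
            groups["needs_prep"].append(title)
        if issue:
            groups["missing_logistics"].append(title)
        # Ready means neither check applied.
        if not external and not issue:
            groups["ready"].append(title)
    return groups


groups = triage(MEETINGS)
print({name: len(titles) for name, titles in groups.items()})
# {'needs_prep': 2, 'missing_logistics': 3, 'ready': 3}
```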

4. Follow-up prompts

Continue the conversation with Claude to refine, expand, or explore further.

Fix the logistics

Claude can book rooms and add video links directly to calendar events. Review the suggested fixes, then approve the changes.

Yes, book those rooms and add the Meet link. Use a room on the 6th floor if available—that's where I sit.
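"On the 6th floor if available" is a preference with a fallback. A minimal sketch of one reasonable reading: keep the free rooms that fit everyone, prefer the requested floor, then take the smallest room. The seat counts come from the sample summary; the floor numbers, the headcounts, the smallest-room tiebreak, and the pick_room helper are assumptions, not a description of how Claude chooses.

```python
from dataclasses import dataclass
from typing import List, Optional


@dataclass
class Room:
    """Hypothetical model of a bookable room."""
    name: str
    seats: int
    floor: int
    available: bool = True


def pick_room(rooms: List[Room], headcount: int, preferred_floor: int) -> Optional[Room]:
    candidates = [r for r in rooms if r.available and r.seats >= headcount]
    if not candidates:
        return None  # nothing fits; flag it instead of booking
    # False sorts before True, so rooms on the preferred floor win;
    # ties go to the smallest room (assumed tiebreak).
    return min(candidates, key=lambda r: (r.floor != preferred_floor, r.seats))


# Assumption: these floor numbers are made up for illustration.
rooms = [Room("Sequoia", seats=6, floor=5), Room("Birch", seats=8, floor=6)]
print(pick_room(rooms, headcount=5, preferred_floor=6).name)  # Birch
```

If you care about the fallback (nearest floor, smallest room, or no booking at all), state it in your prompt.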

Get deeper prep for the external meeting

For important calls, Claude can summarize recent correspondence with those contacts. This surfaces what's been discussed and what might come up.

For the Acme meeting, can you summarize the last few email threads I've had with them? I want to know what's been discussed recently and what they might bring up.

Make this a nightly routine

Claude can run tasks on a schedule. Save this workflow as a skill, then schedule the prompt from step 1 to run every evening so you start each morning with prep done. The first tip below shows how.

Can you save this as a skill? Call it "prep-tomorrow" and have it review my calendar, flag external meetings, and check for missing rooms or links.

5. Tricks, tips, and troubleshooting

Save and automate your workflow as a skill

Ask Claude to save a successful prompt as a skill. To trigger the workflow, type "/" and select the skill.

To run it on a schedule, open Claude Desktop and set up a scheduled task with the prompt from step 1, plus a line asking Claude to use Claude in Chrome. Set the task to require your computer. It works only while your computer is awake, with Claude Desktop and Chrome open.

If you still have the classic side panel, click the shortcut icon below a successful prompt to save it as a shortcut instead, which you can also schedule.

Permissions before visiting sites or taking actions

Whether Claude asks for permission before visiting new sites depends on your permission mode. You can grant site-level permissions for websites you trust so Claude can work on those domains without repeated approvals.

Whether Claude asks for approval before clicking "send," "publish," "post," "submit," or similar action buttons depends on your request and your permission mode. These actions include sending emails, posting to social media, submitting forms, and messaging others on your behalf. To review them first, say so in your prompt and consider switching to "Manually approve" (called "Ask before acting" in the classic side panel).

6. Ready to try for yourself?

Install the Claude in Chrome extension and watch Claude scan tomorrow's meetings, find what you need to know, and fix what's missing, so your prep is done before the day starts.
