Prepare for sales deals

Pull relevant CRM data, like details on comparable opportunities, to prepare for upcoming sales conversations.

15 min · Sales · Claude

1. Describe the task

Instead of manually searching your CRM for similar deals, have Claude analyze comparable opportunities in seconds and show you the patterns that matter for your current conversation.

Tell Claude about the deal you're working on and what you want to understand from similar opportunities.

I'm working on a healthcare deal - mid-market, around 180 employees, about $60K. They're interested in our patient engagement platform but worried about integration into their current system and how long implementation takes.

Can you pull similar healthcare deals we've closed in the last year or two? I want to see what these typically look like - how long they take, what we usually close at and typical issues that come up. If there are reps who've done deals like this, I should probably talk to them.

Create an artifact I can scan before my next call to feel the most prepared. This artifact should follow top-tier design standards. Create an industry-leading MedTech company meets top creative agency aesthetic.

2. Give Claude context

Claude needs access to your CRM to find and analyze comparable opportunities so you understand what's worked in similar situations.

Required context

Connect your CRM, like HubSpot or Salesforce, so Claude can search opportunities and pull deal data.
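To make "comparable" concrete, here is a minimal sketch of the kind of search involved, assuming a Salesforce org that uses the standard Opportunity and Account fields. It only builds a SOQL query string and is not how Claude's connector is documented to work. The function name comparable_deals_query and the cutoff date are hypothetical, and the size bands are the ones from the sample response in step 3.

```python
from datetime import date


# Hypothetical helper: assumes standard Salesforce Opportunity/Account fields.
def comparable_deals_query(industry, amount_range, employee_range, since):
    """Build a SOQL query for closed deals similar to the one being worked."""
    min_amount, max_amount = amount_range
    min_employees, max_employees = employee_range
    # Escape backslashes and single quotes so the value stays inside its literal.
    safe_industry = industry.replace("\\", "\\\\").replace("'", "\\'")
    return (
        "SELECT Name, Amount, IsWon, CreatedDate, CloseDate, Owner.Name "
        "FROM Opportunity "
        "WHERE IsClosed = true "  # closed deals include both wins and losses
        f"AND Account.Industry = '{safe_industry}' "
        f"AND Amount >= {min_amount} AND Amount <= {max_amount} "
        f"AND Account.NumberOfEmployees >= {min_employees} "
        f"AND Account.NumberOfEmployees <= {max_employees} "
        f"AND CloseDate >= {since.isoformat()}"  # SOQL dates are unquoted
    )


# The cutoff date below is an arbitrary placeholder.
query = comparable_deals_query("Healthcare", (45000, 95000), (150, 250), date(2024, 1, 1))
print(query)
```

Filtering on closed rather than won deals keeps the losses in the result, which is what makes a win-versus-loss comparison possible.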

3. What Claude creates

Claude searches your CRM for comparable deals, identifies patterns in wins vs. losses, and creates a deal preparation artifact with the key insights and data points you need for the conversation.

I found 9 comparable healthcare deals ($45K-$95K, 150-250 employees) closed in the last 18 months. 6 won, 3 lost. Creating your prep artifact now.

Key patterns:

  • Wins: Average 87-day cycle, 12% average discount, all included professional services in Year 1
  • Losses: Longer cycles (110+ days), price was primary objection in notes, two lost to competitor after extended evaluation
  • Integration concerns: Showed up in 7 of 9 deals. Reps Sarah Chen and Marcus Rodriguez both closed deals with Epic integration concerns—they're good people to talk to
  • Cycle velocity: Deals that moved to contract within 90 days had 75% win rate vs. 33% for longer cycles

The brief includes deal-by-deal breakdown, rep names for the wins you can learn from, and specific notes excerpts showing how integration and timeline concerns surfaced.
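Patterns like these come down to grouping deals and comparing simple aggregates. The sketch below shows one way to compute them if you want to spot-check a brief. The Deal fields, the summarize helper, and the five sample records are all hypothetical and do not reproduce the figures in the response above; only the 90-day cutoff comes from it.

```python
from dataclasses import dataclass
from statistics import mean


@dataclass
class Deal:
    """Hypothetical record shape; real CRM fields will differ."""
    won: bool
    cycle_days: int
    discount_pct: float
    notes: str


# Hypothetical helper: assumes at least one win and one loss in the input.
def summarize(deals, keyword, cutoff_days=90):
    wins = [d for d in deals if d.won]
    losses = [d for d in deals if not d.won]
    fast = [d for d in deals if d.cycle_days <= cutoff_days]
    slow = [d for d in deals if d.cycle_days > cutoff_days]
    return {
        "avg_win_cycle": mean(d.cycle_days for d in wins),
        "avg_loss_cycle": mean(d.cycle_days for d in losses),
        "avg_win_discount": mean(d.discount_pct for d in wins),
        # Case-insensitive count of deals whose notes mention the keyword.
        "keyword_mentions": sum(keyword.lower() in d.notes.lower() for d in deals),
        # (wins, total) pairs rather than percentages, to keep sample size visible.
        "fast_wins": (sum(d.won for d in fast), len(fast)),
        "slow_wins": (sum(d.won for d in slow), len(slow)),
    }


# Made-up records for illustration only.
sample = [
    Deal(True, 70, 10, "Epic integration questions"),
    Deal(True, 85, 14, "Timeline concerns"),
    Deal(True, 100, 12, "Integration scoping call"),
    Deal(False, 80, 5, "Price objection"),
    Deal(False, 120, 8, "Integration risk, price"),
]
summary = summarize(sample, "integration")
print(summary)
```

With only a handful of deals, a single outcome can move a win rate by many points, so raw counts such as "2 of 3" are easier to weigh than percentages alone.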

4. Follow-up prompts

Continue the conversation with Claude to refine, expand, or explore further.

Pull specific deal details

Dive deeper into the opportunity that most closely matches yours.

The Meridian Health deal looks most similar to what I'm working on. Pull the full details from my CRM: all the notes, the timeline of activities, who was involved, how the deal progressed through stages, and the final contract terms. I want to understand that deal thoroughly since it's the closest match.

Create talking points

Turn your deal intelligence into actual conversation prep.

Based on the patterns from similar healthcare deals, create 5-6 talking points I can use in my next call. Focus on approaches that worked in comparable wins. Make them conversational, the way I'd actually say them, not formal scripts.

Conduct further research

Research your competitor and create head-to-head comparison guidance that shows where you win on what matters to this buyer.

They're evaluating us against [Competitor B]. Search the web to research their current positioning and messaging, then create a comparison doc: where we genuinely win for this buyer's priorities, how to differentiate without attacking, and specific language for handling "how are you different from them?" questions.

5. Tricks, tips, and troubleshooting

Connect other tools for more context

Your CRM captures structured data (deal size, stage, close date), but sources like email or Slack hold the informal thinking and notes around a deal. Connect more tools so Claude can find and synthesize both structured and unstructured intelligence.
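One simple way to picture that synthesis is a single chronological timeline per account. This is a minimal sketch, assuming each source has already been exported as (date, text) pairs; the build_timeline helper, the name-matching rule, and the sample entries (including "Acme Clinic") are hypothetical.

```python
from datetime import date


# Hypothetical helper: merges CRM events with informal messages about one account.
def build_timeline(account, crm_events, informal_sources):
    """Return (date, source, text) entries sorted oldest first."""
    # CRM events are assumed to be scoped to the account already.
    entries = [(day, "crm", text) for day, text in crm_events]
    for source, messages in informal_sources.items():
        # Assumption: a message is relevant if it mentions the account by name.
        entries.extend(
            (day, source, text)
            for day, text in messages
            if account.lower() in text.lower()
        )
    return sorted(entries, key=lambda entry: entry[0])


# Made-up entries for illustration only.
crm = [(date(2024, 3, 1), "Stage: Discovery"), (date(2024, 4, 2), "Stage: Proposal")]
informal = {
    "email": [(date(2024, 3, 15), "Acme Clinic asked about integration effort")],
    "slack": [
        (date(2024, 3, 20), "acme clinic is nervous about the rollout timeline"),
        (date(2024, 3, 21), "Team lunch moved to Friday"),
    ],
}
timeline = build_timeline("Acme Clinic", crm, informal)
for day, source, text in timeline:
    print(day, source, text)
```

Placing messages between stage changes shows when a concern first came up, which the CRM stage history alone would not reveal.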

Create a skill to package this workflow

Streamline your sales preparation by turning this workflow into a Skill. Ask Claude to create one based on your preferred process, including how you want to pull, analyze, and format data. From then on, each time you request a sales prep artifact, Claude will run the same research and analysis on current data.
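For a sense of what such a Skill might contain, the sketch below assembles the text of a SKILL.md file, assuming the layout of a YAML header with a name and description followed by instructions. The render_skill helper, the skill name, and the wording of the steps are hypothetical; the Skill that Claude writes for you will differ.

```python
# Hypothetical helper: assumes a SKILL.md layout of YAML frontmatter plus instructions.
def render_skill(name, description, steps):
    """Return SKILL.md text with a header and a numbered list of steps."""
    header = f"---\nname: {name}\ndescription: {description}\n---"
    numbered = "\n".join(f"{i}. {step}" for i, step in enumerate(steps, start=1))
    return f"{header}\n\n# Instructions\n\n{numbered}\n"


# Illustrative name and steps covering how to pull, analyze, and format data.
skill_md = render_skill(
    "sales-deal-prep",
    "Builds a deal prep artifact from comparable CRM deals. Use before a sales call.",
    [
        "Pull closed deals with a similar industry, deal size, and headcount.",
        "Compare wins and losses on cycle length, discount, and objections.",
        "Name the reps who won similar deals.",
        "Format the findings as a scannable artifact.",
    ],
)
print(skill_md)
```

The description states both what the Skill does and when to use it, so a request for sales prep can be matched to it.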

Set the quality bar with design language

The prompt includes specific markers like "top-tier design standards" and "industry-leading MedTech company meets top creative agency." These cues push Claude toward more polished execution than its default output.

6. Ready to try for yourself?

Connect Claude to your CRM to pull comparable deals in seconds, understand what worked, and walk into sales conversations with context about what matters for this situation.