1. Describe the task
In Cowork, Claude works across your local files and browser in a single session. It reads your vendor tracker, contract templates, and vendor documents from a folder, then fills intake forms in your procurement portal through Claude in Chrome.
In your prompt, describe the end state you want. Claude plans the onboarding steps from there, and when parts of the workflow are independent, it runs them in parallel.
I need to onboard several vendors. Their documents are spread across my desktop.
For each new vendor:
- Create an NDA and an MSA from the templates
- Fill out an onboarding form
- Afterwards, add all information to the vendor tracker spreadsheet
Organize all the new documents on my desktop.
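You don't need to write any code for this, but it can help to see what the contract step in this prompt amounts to: one document for every vendor and template pair. This is a minimal sketch, not how Claude carries out the task. It assumes plain-text templates with $name-style placeholders; the function create_contracts, the field names, the template wording, and the file naming pattern are all hypothetical.

```python
import tempfile
from pathlib import Path
from string import Template


def create_contracts(vendors, templates, out_dir):
    """Hypothetical helper: write one file per (vendor, template) pair."""
    created = []
    for vendor in vendors:
        slug = vendor["name"].replace(" ", "-")
        for doc_type, text in templates.items():
            # substitute() raises KeyError if the vendor lacks a field,
            # so a contract is never written with an unfilled placeholder.
            body = Template(text).substitute(vendor)
            path = Path(out_dir) / f"{slug}-{doc_type}.txt"  # assumed naming
            path.write_text(body, encoding="utf-8")
            created.append(path)
    return created


# Assumed placeholder templates, standing in for your real NDA and MSA.
TEMPLATES = {
    "NDA": "NDA with $name (contact: $contact)",
    "MSA": "MSA with $name (contact: $contact)",
}

if __name__ == "__main__":
    vendors = [{"name": "Meridian Solutions", "contact": "David Chen"}]
    with tempfile.TemporaryDirectory() as tmp:
        for path in create_contracts(vendors, TEMPLATES, tmp):
            print(path.name)
    # Meridian-Solutions-NDA.txt
    # Meridian-Solutions-MSA.txt
```

Failing on a missing field mirrors a useful instruction for the prompt itself: ask Claude to flag incomplete vendor details instead of leaving blanks in a contract.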
2. Give Claude context
Cowork is a workspace in Claude, available in the Claude Desktop app and, with remote sessions (check availability for your plan), on web and mobile. When you start a task from the Claude Desktop app, Claude reaches your local files through the app while it's open, and the files it uses are processed on Anthropic's servers. You don't need to copy and paste anything into the conversation. For browser work like filling portal forms, Claude uses Claude in Chrome.
What to expect: After your initial prompt in Cowork, Claude may ask how you want the batch handled, then build a plan you can review in the sidebar. Settling these questions up front helps it run end to end with fewer interruptions.
Required context
To get started:
- Download Claude Desktop and start a Cowork session
- Select "Work in a folder" in the chat bar and choose the folder with your vendor tracker, contract templates, and vendor details
- Install Claude in Chrome and turn on the Claude in Chrome connector (Settings > Connectors), then log into your procurement portal
3. What Claude creates
Claude works through each step, moving between your local files and your browser to complete the full onboarding. Using the Claude in Chrome connector, Claude opens your procurement portal in a new browser tab and fills out intake forms directly, while reading vendor details and generating contracts from the files in your folder.
I'll work through the onboarding in three parts: updating your spreadsheet, completing the portal form, and generating the MSA.
1. Vendor Tracker Updated
I've added Meridian Solutions to your vendor tracker:
- Vendor Name: Meridian Solutions
- Primary Contact: David Chen
- Service Category: IT Consulting
- Annual Value: $150,000
- Status: Pending MSA
2. Procurement Portal Form
I've completed the vendor intake form in your Chrome tab. The form is ready for you to review and submit.
3. Master Service Agreement Generated
I've created the MSA from your template and saved it to your Documents folder.
I'll now continue with the remaining vendors…
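The tracker update in this response boils down to appending one row per vendor. The sketch below shows one way that could look, assuming the tracker is a CSV file (yours may be another spreadsheet format) whose columns match the five fields listed in the response. The function add_vendor, the file name, and the duplicate check are hypothetical additions for illustration.

```python
import csv
import tempfile
from pathlib import Path

# Assumption: the tracker's columns match the fields in Claude's response.
COLUMNS = ["Vendor Name", "Primary Contact", "Service Category",
           "Annual Value", "Status"]


def add_vendor(tracker, row):
    """Hypothetical helper: append a row unless the vendor is already listed."""
    exists = tracker.exists()
    if exists:
        with tracker.open(newline="", encoding="utf-8") as f:
            names = {r["Vendor Name"] for r in csv.DictReader(f)}
        if row["Vendor Name"] in names:
            return False
    with tracker.open("a", newline="", encoding="utf-8") as f:
        writer = csv.DictWriter(f, fieldnames=COLUMNS)
        if not exists:
            writer.writeheader()  # a new tracker needs its header row first
        writer.writerow(row)  # the writer quotes "$150,000" because of the comma
    return True


MERIDIAN = {
    "Vendor Name": "Meridian Solutions",
    "Primary Contact": "David Chen",
    "Service Category": "IT Consulting",
    "Annual Value": "$150,000",
    "Status": "Pending MSA",
}

if __name__ == "__main__":
    with tempfile.TemporaryDirectory() as tmp:
        tracker = Path(tmp) / "vendor-tracker.csv"  # assumed file name
        print(add_vendor(tracker, MERIDIAN))  # True
        print(add_vendor(tracker, MERIDIAN))  # False
```

The duplicate check makes the step safe to repeat if a batch is interrupted and restarted.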
4. Follow-up prompts
Continue the conversation with Claude to refine, expand, or explore further.
Generate additional documents
Create more contracts from your templates, such as NDAs, SOWs, or other vendor documents, using the same vendor details.
"Also generate an NDA from our template at ~/Documents/Templates/NDA-Template.docx and save it in the same folder as the MSA."
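For a sense of what filling a .docx template involves: a .docx file is a ZIP archive, and the body text normally lives in word/document.xml. The following is a rough sketch rather than Claude's method. It assumes the template marks fields with {{name}}-style placeholders, and the function fill_docx and the field names are hypothetical.

```python
import zipfile
from xml.sax.saxutils import escape


def fill_docx(template, output, fields):
    """Hypothetical helper: copy a .docx, replacing {{key}} placeholders."""
    with zipfile.ZipFile(template) as src, \
            zipfile.ZipFile(output, "w", zipfile.ZIP_DEFLATED) as dst:
        for name in src.namelist():
            data = src.read(name)
            if name == "word/document.xml":
                xml = data.decode("utf-8")
                for key, value in fields.items():
                    # Assumed placeholder syntax. escape() keeps characters
                    # such as "&" in a vendor name from breaking the XML.
                    xml = xml.replace("{{" + key + "}}", escape(value))
                data = xml.encode("utf-8")
            dst.writestr(name, data)  # every other part is copied unchanged
```

Word can split a placeholder across several formatting runs, in which case this plain text replacement misses it, and headers and footers are stored in separate parts that the sketch leaves alone. Either way, review a generated contract for leftover placeholders before sending it.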
Organize vendor files
Keep everything in one place by moving or copying all of a vendor's onboarding documents to a dedicated folder.
"Create a folder called Meridian-Solutions in ~/Documents/Vendors and move the MSA there. Also save a copy of their contact details as a text file."
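In file terms, this prompt asks for three operations: create the folder, move the MSA, and write the contact file. A minimal sketch of those steps follows. The function organize_vendor, the file names contact.txt and MSA.docx, and the overwrite check are assumptions, and the example runs in a temporary directory instead of ~/Documents/Vendors.

```python
import shutil
import tempfile
from pathlib import Path


def organize_vendor(vendors_root, name, msa_path, contact):
    """Hypothetical helper: gather one vendor's files in a dedicated folder."""
    folder = vendors_root / name.replace(" ", "-")
    folder.mkdir(parents=True, exist_ok=True)

    target = folder / msa_path.name
    if target.exists():
        # Stop instead of replacing a contract that is already filed.
        raise FileExistsError(target)
    shutil.move(str(msa_path), str(target))

    # Assumed format: one "Field: value" pair per line.
    lines = [f"{key}: {value}" for key, value in contact.items()]
    (folder / "contact.txt").write_text("\n".join(lines) + "\n", encoding="utf-8")
    return folder


if __name__ == "__main__":
    with tempfile.TemporaryDirectory() as tmp:
        msa = Path(tmp) / "MSA.docx"  # empty stand-in for the generated MSA
        msa.touch()
        folder = organize_vendor(Path(tmp) / "Vendors", "Meridian Solutions",
                                 msa, {"Primary Contact": "David Chen"})
        print(sorted(p.name for p in folder.iterdir()))
        # ['MSA.docx', 'contact.txt']
```

A move removes the file from its original location, so say "copy" in your prompt if you want the MSA to stay where it was generated.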
5. Tricks, tips, and troubleshooting
Subagents can handle independent tasks at the same time
Updating the vendor tracker and generating the contract don't depend on each other, so you can ask Claude to spin up subagents and run the two tasks in parallel.
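As a loose analogy, the sketch below uses a thread pool in place of subagents: both tasks start together because neither needs the other's result. It is not how Cowork schedules work. The functions update_tracker, generate_contract, and onboard are hypothetical stand-ins, and the short sleeps only simulate work.

```python
import time
from concurrent.futures import ThreadPoolExecutor


def update_tracker(vendor):
    """Hypothetical stand-in for the spreadsheet update."""
    time.sleep(0.1)  # simulated work
    return f"tracker updated for {vendor}"


def generate_contract(vendor):
    """Hypothetical stand-in for filling the MSA template."""
    time.sleep(0.1)  # simulated work
    return f"MSA generated for {vendor}"


def onboard(vendor):
    """Start both independent tasks, then wait for both results."""
    with ThreadPoolExecutor(max_workers=2) as pool:
        futures = [pool.submit(task, vendor)
                   for task in (update_tracker, generate_contract)]
        # Results come back in submission order, whichever task finishes first.
        return [future.result() for future in futures]


if __name__ == "__main__":
    for line in onboard("Meridian Solutions"):
        print(line)
    # tracker updated for Meridian Solutions
    # MSA generated for Meridian Solutions
```

The same reasoning shows what has to stay sequential: moving the MSA into a vendor folder depends on the MSA existing, so that step waits for contract generation.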
Turn on the Claude in Chrome connector before starting
Install Claude in Chrome and enable it under Settings > Connectors, then select it from the Connectors menu in your Cowork session. Log into your procurement portal before you start, because Claude works within your authenticated session.
The progress panel shows what Claude is working on
Cowork displays which files Claude is reading and what it's doing at each step. If something looks off, you can steer the work in progress.
6. Ready to try for yourself?
Use Cowork to handle vendor onboarding in one session: updating your tracker, generating contracts, and filling portal forms.