A team working on a deal can ask for its status in their own channel and get an answer built from the CRM record and from what the team has said about the account there.
With the CRM connected to the channel, Claude Tag answers in the thread, so everyone on the account reads the same answer. The answer says which parts came from the record and which came from the conversation. With the same connection, Claude can brief you before a call or post a pipeline review every Monday as a routine.
Set up
What to ask Claude, and what it does
Ask in the account's channel whenever you have a question about that account or one of its deals. Name the information you want, such as recent activity, open items or where the deal stands.
A call from yesterday may not be logged yet, so check the last activity in the record before you pass the answer on.
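The check comes down to comparing two dates. Here is a minimal sketch in Python, assuming you know the record's last activity date and the date of the most recent call the team made. The function name and sample dates are hypothetical, and this illustrates the check rather than how Claude Tag works internally.

```python
from datetime import date


def record_may_be_stale(last_logged_activity: date, latest_known_call: date) -> bool:
    """Hypothetical helper: True if a known call is newer than the CRM's last activity."""
    return latest_known_call > last_logged_activity


# Made-up dates: the record stops on March 10, but the team called on March 12.
print(record_may_be_stale(date(2025, 3, 10), date(2025, 3, 12)))  # True
```

When the result is True, an answer built from the record may be missing that call.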
Follow-ups
Send the last three follow-ups below in your team's sales channel, which has the same CRM connection.
Correct a detail in the answer, and have Claude remember it for the channel
Claude revises its answer when someone corrects a detail in the thread, such as Jordan's role. If the same mistake could happen again, ask it to remember the correction for the channel (channel memory).
Get a pipeline digest on a schedule
Claude can post a digest from the CRM every week as a routine. Anyone in the channel can later list the routine or disable it by name.
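One simple shape for a digest is a count of deals per stage. The sketch below assumes each deal is a record with a stage field. The function, field names, deals and the stage names other than "Proposal" are hypothetical, and the digest Claude posts may look different.

```python
from collections import Counter


def pipeline_digest(deals: list[dict], stage_order: list[str]) -> str:
    """Hypothetical digest: one line per listed stage with its deal count."""
    counts = Counter(deal["stage"] for deal in deals)
    # Counter returns 0 for a stage with no deals, so empty stages still appear.
    return "\n".join(f"{stage}: {counts[stage]}" for stage in stage_order)


# Made-up deals and an assumed stage order.
sample_deals = [
    {"name": "Deal A", "stage": "Proposal"},
    {"name": "Deal B", "stage": "Proposal"},
    {"name": "Deal C", "stage": "Discovery"},
]
print(pipeline_digest(sample_deals, ["Discovery", "Proposal", "Negotiation"]))
```

A fixed stage order keeps the digest easy to compare from one week to the next.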
Ask which deals are stuck
Claude can query the CRM for the deals at a given stage and report how long each has been there.
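The question amounts to a filter and a date subtraction. Here is a minimal sketch, assuming the CRM stores the date each deal entered its current stage. The Deal fields, the function name and the sample data are hypothetical, and your CRM's fields may differ.

```python
from dataclasses import dataclass
from datetime import date


@dataclass
class Deal:
    # Assumed fields; real CRM field names will vary.
    name: str
    stage: str
    stage_entered: date


def days_in_stage(deals: list[Deal], stage: str, today: date) -> list[tuple[str, int]]:
    """Hypothetical helper: (name, days in stage) for one stage, longest first."""
    rows = [(d.name, (today - d.stage_entered).days) for d in deals if d.stage == stage]
    return sorted(rows, key=lambda row: row[1], reverse=True)


# Made-up deals for illustration.
deals = [
    Deal("Deal A", "Proposal", date(2025, 3, 1)),
    Deal("Deal B", "Proposal", date(2025, 3, 24)),
    Deal("Deal C", "Discovery", date(2025, 2, 1)),
]
print(days_in_stage(deals, "Proposal", date(2025, 3, 31)))
# [('Deal A', 30), ('Deal B', 7)]
```

Sorting longest first puts the deals most likely to be stuck at the top.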
Get a brief before a call
Claude can combine the CRM record with what the team has said in the channel into one brief, posted in a thread where you can ask follow-up questions.
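A brief like this is easier to check when each line keeps its source. The sketch below shows one way to merge the two inputs with labels. The function, the labels and the sample content are hypothetical, not the format Claude uses.

```python
def build_brief(account: str, crm_facts: dict[str, str], channel_notes: list[str]) -> str:
    """Hypothetical brief: CRM fields first, then channel notes, each labeled by source."""
    lines = [f"Brief: {account}"]
    lines += [f"[CRM] {field}: {value}" for field, value in crm_facts.items()]
    lines += [f"[Channel] {note}" for note in channel_notes]
    return "\n".join(lines)


# Made-up account, fields and notes.
brief = build_brief(
    "Example Co",
    {"Stage": "Proposal"},
    ["Customer asked for revised pricing."],
)
print(brief)
```

The labels tell a reader whether to verify a line in the record or ask a teammate about it.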
Tips
Use the same names your tools use
Claude matches the stage and field names your CRM uses. If yours calls stage 3 "Proposal", write "Proposal".
If Claude can't find a record, check that the tool is correctly connected to the channel
Claude sees only the CRM data visible to the login your admin connected. If a customer you expect is missing, ask "@Claude what can you access from this channel?", then ask your admin to check that connection.
Related resources
- Learn more in the Introduction to Claude Tag course.
- Get started with Claude Tag: add @Claude to a channel and see what it can read there.
- Pull deal and account state: the Claude Tag docs page this use case is based on.