Pull metrics from analytics dashboards

Claude in Chrome can navigate your analytics dashboards, extract the numbers you need, and compile them into a summary. No exports, no tab-switching, no manual copying.

10 min · Product · Claude in Chrome

1. Describe the task

Claude navigates your analytics dashboards (Amplitude, Mixpanel, or other tools) and extracts the metrics you specify. It reads the same reports you would, pulls the numbers, and compiles them into a summary you can paste into a team update or Slack.

Specify which metrics matter and which tool each one comes from. Claude handles the navigation and extraction. For example:

Pull my weekly metrics from both my Amplitude and Mixpanel open tabs.

From Amplitude:

  • Weekly active users (WAU) — past 4 weeks
  • New user signups — this week vs. last week
  • Retention (Day 1, Day 7, Day 30) — for the cohort from 30 days ago

From Mixpanel:

  • Feature adoption rate for new dashboard (% of WAU who used it)
  • Conversion rate through onboarding flow
  • Top 5 events by volume this week

Output: Format as a summary I can paste into our weekly product update.
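
Terms like "retention" and "adoption" can be defined in more than one way, so it helps to know which definition you mean before you ask. This is a minimal sketch of one common reading, assuming Day N retention counts users active exactly N days after signup and adoption counts only feature users who are also in WAU. The function names and sample users are hypothetical, and your dashboards may be configured differently.

```python
from datetime import date, timedelta


def day_n_retention(signups, active_days, n):
    """Assumed definition: share of the cohort active exactly n days after signup."""
    returned = sum(
        1
        for user, signed_up in signups.items()
        if signed_up + timedelta(days=n) in active_days.get(user, set())
    )
    return returned / len(signups)


def feature_adoption(weekly_active, feature_users):
    """Assumed definition: share of WAU who also used the feature."""
    return len(weekly_active & feature_users) / len(weekly_active)


# Hypothetical cohort: four users who signed up on the same day.
start = date(2024, 1, 1)
cohort = {user: start for user in ("a", "b", "c", "d")}

# Hypothetical activity, given as day offsets from signup. User "d" never returns.
offsets = {"a": (1, 7, 30), "b": (1, 7), "c": (1,)}
activity = {
    user: {start + timedelta(days=d) for d in days} for user, days in offsets.items()
}

retention = {n: day_n_retention(cohort, activity, n) for n in (1, 7, 30)}
# User "e" used the feature but is not in WAU, so only "a" counts.
adoption = feature_adoption({"a", "b", "c", "d"}, {"a", "e"})

print(retention)  # {1: 0.75, 7: 0.5, 30: 0.25}
print(adoption)   # 0.25
```

If your team counts a user as retained when they return on or after day N, say so in the prompt, since that reading produces equal or higher numbers for the same cohort.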

2. Give Claude context

Claude operates your browser directly, navigating your analytics tools through your existing sessions. If you're logged into Amplitude and Mixpanel, Claude can access the same dashboards and reports you see, with no API keys or integrations to configure.

Required context

Log into your analytics tools in Chrome before starting. Claude navigates to the dashboards and reports using your sessions.

3. What Claude creates

Claude compiles metrics from both tools into a single summary, like this sample:

Weekly Product Metrics Summary

User Growth

Source: Amplitude

WeekWAUChange
4 weeks ago24,312—
3 weeks ago25,891+6.5%
2 weeks ago26,455+2.2%
This week27,102+2.4%

Key Stats:

  • New signups: 1,847 this week vs 1,623 last week (+13.8%)
  • Retention (30-day-old cohort): Day 1: 68% → Day 7: 41% → Day 30: 23%

Feature Engagement

Source: Mixpanel

  • New dashboard adoption: 34% of WAU (up from 28% last week)
  • Onboarding conversion: 71% complete the full flow

Top Events This Week:

Event                   Count
Dashboard viewed        45,221
Report exported         12,847
Filter applied          11,293
Team member invited      4,891
Integration connected    3,442

Summary for Your Update

WAU grew 11.5% over the past month to 27.1K. New signups are up 14% week-over-week. The new dashboard is seeing solid adoption at 34% of active users. Retention remains steady with 23% of users still active at Day 30.
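
You may want to spot-check the derived percentages before sharing them. This small sketch recomputes them from the raw counts in the sample summary, assuming each change is measured against the previous value as (new - old) / old. The helper name is hypothetical.

```python
def pct_change(old, new):
    """Relative change from old to new, in percent, rounded to one decimal."""
    return round((new - old) / old * 100, 1)


# Counts copied from the sample summary, oldest row first.
wau = [24_312, 25_891, 26_455, 27_102]

# Assumption: each row is compared with the row directly before it.
row_changes = [pct_change(a, b) for a, b in zip(wau, wau[1:])]
overall_growth = pct_change(wau[0], wau[-1])
signup_growth = pct_change(1_623, 1_847)

# Adoption is already a percentage, so it has two possible "changes".
adoption_points = 34 - 28
adoption_relative = pct_change(28, 34)

print(row_changes)        # [6.5, 2.2, 2.4]
print(overall_growth)     # 11.5
print(signup_growth)      # 13.8
print(adoption_points)    # 6
print(adoption_relative)  # 21.4
```

The last two lines show why rates need care: moving from 28% to 34% is a gain of 6 percentage points but a 21.4% relative increase.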

4. Follow-up prompts

Continue the conversation with Claude to refine, expand, or explore further.

Dig into a specific metric

When a number looks off, have Claude investigate and get more detail before you share the report.

The onboarding conversion dropped from 78% last week. Can you go into Mixpanel and show me where in the flow people are dropping off? I need to understand this before the meeting.
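
Finding where people drop off usually means comparing each funnel step with the one before it rather than looking only at the end-to-end rate. A rough sketch of that calculation follows. The step names and counts are made up for illustration and do not come from Mixpanel.

```python
# Hypothetical funnel: (step name, users who reached that step), in order.
funnel = [
    ("Signed up", 1000),
    ("Created profile", 920),
    ("Connected data", 760),
    ("Finished onboarding", 710),
]

# Conversion between each pair of adjacent steps.
step_rates = [
    (f"{prev} -> {curr}", curr_n / prev_n)
    for (prev, prev_n), (curr, curr_n) in zip(funnel, funnel[1:])
]

# End-to-end conversion, and the transition with the lowest conversion rate.
overall = funnel[-1][1] / funnel[0][1]
worst_step, worst_rate = min(step_rates, key=lambda item: item[1])

print(f"{overall:.0%}")                   # 71%
print(f"{worst_step}: {worst_rate:.1%}")  # Created profile -> Connected data: 82.6%
```

Running the same comparison on last week's counts shows whether the weakest step is new or was already the bottleneck.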

Share the output in a different channel

Once your summary is ready, have Claude format it and post it directly to your team channel.

This looks good. Can you turn it into a few bullet points and post it to #product-weekly in Slack? Just the highlights and anything that changed significantly.
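
"Changed significantly" is a judgment call, and naming a cutoff in the prompt can make the highlights more consistent from week to week. This sketch shows one possible rule, assuming a threshold of 5 that applies to relative change for counts and to percentage points for rates. The threshold and helper name are hypothetical; the values come from the sample summary and the 78% mentioned in the earlier prompt.

```python
# Assumption: 5% for counts, 5 percentage points for rates.
THRESHOLD = 5

# (name, previous value, current value, kind)
metrics = [
    ("WAU", 26_455, 27_102, "count"),
    ("New signups", 1_623, 1_847, "count"),
    ("New dashboard adoption", 28, 34, "rate"),
    ("Onboarding conversion", 78, 71, "rate"),
]


def highlight(name, old, new, kind):
    """Return a bullet line if the change meets the threshold, else None."""
    if kind == "count":
        delta = (new - old) / old * 100  # relative change in percent
        line = f"- {name}: {new:,} ({delta:+.1f}%)"
    else:
        delta = new - old  # change in percentage points
        line = f"- {name}: {new}% ({delta:+d} pts)"
    return line if abs(delta) >= THRESHOLD else None


bullets = [line for m in metrics if (line := highlight(*m)) is not None]
print("\n".join(bullets))
# - New signups: 1,847 (+13.8%)
# - New dashboard adoption: 34% (+6 pts)
# - Onboarding conversion: 71% (-7 pts)
```

Under this rule WAU (+2.4%) is left out, while the onboarding drop is kept because the check uses the absolute size of the change.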

Add another data source

Pull in another data source without starting over. Claude can open it in a new tab and add its numbers to your summary.

Can you also pull our revenue metrics from Stripe? I need MRR, new subscriptions this week, and churn rate. Add them to the summary.
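
MRR (monthly recurring revenue) and churn rate also have more than one definition in common use. A minimal sketch of one simple version, assuming MRR spreads annual plans evenly over 12 months and churn is cancellations divided by subscribers at the start of the period. The data and function names are hypothetical, no Stripe API is involved, and Stripe's dashboard may calculate these figures differently.

```python
# Assumption: only monthly and yearly billing intervals exist.
MONTHS_PER_INTERVAL = {"month": 1, "year": 12}


def mrr_cents(subscriptions):
    """Sum each active plan's price, normalized to one month."""
    return sum(price / MONTHS_PER_INTERVAL[interval] for price, interval in subscriptions)


def churn_rate(active_at_start, canceled_in_period):
    """Assumed definition: cancellations as a share of starting subscribers."""
    return canceled_in_period / active_at_start


# Hypothetical active subscriptions: (price in cents, billing interval).
active = [(2_000, "month"), (2_000, "month"), (24_000, "year")]

mrr = mrr_cents(active)
churn = churn_rate(active_at_start=120, canceled_in_period=3)

print(f"${mrr / 100:.2f}")  # $60.00
print(f"{churn:.1%}")       # 2.5%
```

It is worth stating the churn window (weekly or monthly) in the prompt so the number lines up with the rest of the report.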

5. Tricks, tips, and troubleshooting

Schedule weekly metrics pulls

Click the clock icon in the extension panel to schedule this workflow. Set it to run Monday morning, and Claude will have your metrics summary ready before your weekly product sync. No more last-minute scrambling to pull numbers.

Drag all your analytics tabs into one group

When your metrics span several tools, drag Amplitude, Mixpanel, and any other dashboards into Claude's tab group. A green banner confirms Claude can access all of them. Claude can then read across every tool in the group, with no manual switching.

Save your workflow as a shortcut

Once you have a metrics pull that covers what you need, save it as a shortcut by clicking the shortcut icon below a successful prompt. You can then schedule when the workflow runs next, or trigger it manually by typing "/" and selecting the shortcut.

Grant Claude permission on your analytics platforms

If Claude asks for permission on every dashboard page, go to Settings → Permissions and enable "Always allow actions on this site" for Amplitude, Mixpanel, and other trusted work tools. Persistent access speeds up multi-page navigation significantly.

6. Ready to try for yourself?

Claude in Chrome is available to all paid plan users. Install the extension, log into your analytics tools, and describe the metrics you need. Claude navigates the dashboards and compiles a summary ready to paste into your team update.
