Quickly prep for your week

Prepare for and prioritize your upcoming week by connecting your calendar and email.

15 min · Claude

1. Describe the task

Planning your week typically means opening your calendar, scanning your inbox, and maybe checking a few documents, then working out in your head which meetings need prep, what's urgent, and how to divide your time. Claude can read your calendar and inbox together, spot connections you'd miss while switching between tools, and create a structured overview of what needs attention and when you actually have time to handle it.

To start, tell Claude which dates to analyze, where to search, and what format to use for the output document.

Help me plan my upcoming week: October 21-25.

Using my M365 connector, look at my Outlook calendar and find all meetings that need prep or where I'm making decisions. Show me where I'm overbooked, where I have real focus time, and any scheduling problems I need to fix now.

From my Outlook inbox, summarize any weekend emails I need to handle, any threads from last week that become urgent this week if ignored, and anyone blocked waiting for my response.

Create an overview document of my must-dos, daily structure, preparation I still need to do, blocks of time I need for deep work, and email triage of high-priority vs can-wait.

2. Give Claude context

To analyze your week effectively, Claude needs access to your workspaces. The Microsoft 365 connector gives it access to your Outlook calendar, email, SharePoint documents, OneDrive files, and Teams conversations.

Required context

Find the Microsoft 365 connector in Settings > Connectors and connect your account.

Claude can then search all of your connected tools at once to identify which meetings need prep, what's urgent in your inbox, and how your schedule and communications relate to each other.

3. What Claude creates

Claude reads your sources together, analyzes what matters, and shows you how to prepare for the week ahead.

Done! I've searched your calendar and found 10 events for October 21-25:

Monday 10/21:

  • Engineering Sync - 10:00 AM to 10:30 AM (30 minutes)
    • Notes: No prep needed
  • Marketing Planning - 2:00 PM to 3:00 PM (60 minutes)

Tuesday 10/22:

  • Product Strategy - 11:00 AM to 12:30 PM (90 minutes)
    • Notes: Q4 resource allocation, 12-page pre-read unread
  • VP Check-in - 3:00 PM to 3:30 PM (30 minutes)

Wednesday 10/23:

  • Board Meeting - 9:00 AM to 11:00 AM (2 hours)
    • Notes: Presenting budget section
  • Customer Success - 1:00 PM to 1:45 PM (45 minutes)
    • Notes: Can reschedule if needed

Thursday 10/24:

  • Design Review - 10:00 AM to 10:30 AM (30 minutes)
  • Finance Sync - 3:00 PM to 3:30 PM (30 minutes)

Friday 10/25:

  • Retro + One-on-ones - 9:00 AM to 1:00 PM (4 hours)

Calendar shows 65% booked. Reality: 85% with prep time. Monday 11 AM-12:30 PM is your only 90-minute focus block before Wednesday's board meeting.

Your Emails:

Found 15 emails requiring action:

  • Urgent (respond today):
    • Sarah Chen: budget data - sent Fri 4:47 PM, 2 follow-ups, blocking Q4 forecast
    • Legal: contract signature - Tuesday deadline
    • IT: software access - 2 weeks old, likely blocking someone
  • High priority (this week):
    • Engineering roadmap comments - Tuesday meeting agenda depends on this
    • CFO Q3 numbers - needed tonight for Wed board presentation
    • Design team: rebrand timeline - before Thu meeting
    • Customer Success: expansion deal - time-sensitive
  • Medium priority (batch Thursday):
    • 8 threads - industry updates, partnership intros

3 threads become urgent by Wednesday if you don't handle them Monday.

Week Analysis:

Critical gap: Board presentation Wed 9 AM, zero prep time Tuesday. Board deck (47 slides) sent Friday evening, unreviewed.

Fix this: Block Tuesday 7-9 PM for review, OR arrive Wed 7 AM. Don't wing it.

Thursday is your only real focus day: 4+ hours unstructured time. First substantial block all week. Protect this for Q4 plan draft and batch email processing.

Action Items Right Now:

  1. Block Tuesday 7-9 PM or Wed 7 AM for board prep
  2. Respond to Sarah Chen
  3. Open Marcus's product strategy doc
  4. Protect Thursday from new meetings

View your formatted document
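
To see where a claim like "4+ hours unstructured time" on Thursday can come from, here is a minimal sketch of finding focus blocks as gaps between meetings. It illustrates the idea and is not how Claude computes it. The 9 AM to 5 PM workday, the two-hour minimum, and the names `focus_blocks` and `at` are assumptions; only the two Thursday meetings come from the sample calendar.

```python
from datetime import datetime, timedelta


def at(hhmm):
    """Parse a 24-hour HH:MM string into a comparable datetime."""
    return datetime.strptime(hhmm, "%H:%M")


# Assumption: the workday bounds and minimum block length are illustrative defaults.
def focus_blocks(meetings, day_start="09:00", day_end="17:00", min_minutes=120):
    """Return free (start, end) gaps of at least min_minutes within the workday."""
    minimum = timedelta(minutes=min_minutes)
    cursor, end_of_day = at(day_start), at(day_end)
    blocks = []
    # Walk meetings in start order; cursor marks when you are next free.
    for start, end in sorted((at(s), at(e)) for s, e in meetings):
        gap_end = min(start, end_of_day)
        if gap_end - cursor >= minimum:
            blocks.append((cursor, gap_end))
        # max() keeps overlapping meetings from moving the cursor backward.
        cursor = max(cursor, end)
    # Check the stretch between the last meeting and the end of the day.
    if end_of_day - cursor >= minimum:
        blocks.append((cursor, end_of_day))
    return [(s.strftime("%H:%M"), e.strftime("%H:%M")) for s, e in blocks]


# Thursday 10/24 from the sample: Design Review and Finance Sync.
thursday = [("10:00", "10:30"), ("15:00", "15:30")]
print(focus_blocks(thursday))  # [('10:30', '15:00')]
```

That gap is 4.5 hours. Lowering `min_minutes` to 90 would also surface the 3:30 PM to 5:00 PM stretch, so it helps to tell Claude how long a block must be to count as focus time for you.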

4. Follow-up prompts

Continue the conversation with Claude to refine, expand, or explore further.

Draft urgent responses

Ask Claude to write replies based on the email triage in your overview. Claude can identify urgent emails and draft replies using the email thread and relevant documents, and you can copy the drafts into your email client. Specify which emails to respond to and what each response should accomplish.

Draft three email responses: Reply to Finance (confirm I'll send the Q3 budget variance data by end of day Tuesday, apologize for delay). Reply to Legal (confirm vendor agreement will be signed and returned by Tuesday 3 PM). Reply to IT (approve contractor access request for the staging environment, apologize for 4-day response delay).
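
Deciding which replies to draft first depends on how you define the urgent, high, and medium tiers. One possible way to make those criteria explicit is the rough rule-based sketch here; Claude reads the threads themselves rather than applying a fixed rule like this. The thresholds, the year 2024, and the names `Thread` and `triage` are assumptions for illustration.

```python
from dataclasses import dataclass
from datetime import date
from typing import Optional


# Hypothetical structure: only the two signals this rule uses, plus a label.
@dataclass
class Thread:
    subject: str
    due: Optional[date] = None
    blocking_someone: bool = False


def triage(thread, today, week_end):
    """Assign a tier using assumed thresholds."""
    # Urgent: someone is blocked, or the deadline is tomorrow or earlier.
    if thread.blocking_someone:
        return "urgent"
    if thread.due is not None and (thread.due - today).days <= 1:
        return "urgent"
    # High: due later, but still within the week being planned.
    if thread.due is not None and thread.due <= week_end:
        return "high"
    # Everything else can be handled in one batch.
    return "medium"


# Assumption: the year is 2024, when October 21 falls on a Monday.
monday, friday = date(2024, 10, 21), date(2024, 10, 25)
inbox = [
    Thread("Budget data", blocking_someone=True),
    Thread("Contract signature", due=date(2024, 10, 22)),
    Thread("Rebrand timeline", due=date(2024, 10, 24)),
    Thread("Industry update"),
]
tiers = {t.subject: triage(t, monday, friday) for t in inbox}
print(tiers)
```

A fixed rule will not match every judgment call: the engineering roadmap comments, tied to a Tuesday meeting, would come out urgent here but are high priority in the sample. Stating your own thresholds in the prompt makes the tiers more predictable.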

Create meeting prep materials

After identifying which meetings need prep, Claude can search email threads, SharePoint documents, and OneDrive files to gather relevant background. It pulls context from where your work actually lives, so you don't have to hunt through each system.

For my Wednesday board meeting, search my emails and documents for budget discussions, Q3 performance data, and board questions sent ahead. Create a one-page brief: decisions they expect, questions raised in advance, key numbers needed, topics requiring more input.

Adjust the output to your needs

Claude can quickly restructure your document. Whether you want it more compact, more detailed, or styled differently, Claude adjusts it to match how you actually work.

Tighten the spacing so more content fits on one page. Change the font from Times New Roman to Arial. For each meeting, add the attendees and their email addresses.

5. Tricks, tips, and troubleshooting

Use your organization's search project for company-wide information

When you connect tools like calendar and email individually, Claude searches what your account can access in those tools. To search across your organization's tools in one place (team documents in SharePoint, company-wide Slack channels, other people's shared files), look for a project in your sidebar named "Ask [Your Company Name]". This is a separate project your admin sets up that connects to company-wide sources. When you use that project, Claude searches across the tools connected to it: shared documents, team channels, company knowledge bases. Results follow your own permissions in each tool. The exception is a custom connector set up with a shared credential, such as an API key, where everyone sees what that credential can access.
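
The difference between the two permission models comes down to whose identity is checked. This toy model is a sketch of that rule, not of how connectors are implemented; the `Connector` class, the user names, the documents, and the credential name are all hypothetical.

```python
from dataclasses import dataclass
from typing import Dict, Optional, Set


# Hypothetical model: each document lists the identities allowed to read it.
@dataclass
class Connector:
    acl: Dict[str, Set[str]]
    shared_credential: Optional[str] = None


def visible_documents(connector, user):
    """Return the documents a search would surface for this user."""
    # A shared credential replaces the user's own identity in the check.
    identity = connector.shared_credential or user
    return sorted(doc for doc, allowed in connector.acl.items() if identity in allowed)


# Assumption: names and documents are made up for illustration.
acl = {
    "board-deck": {"alice", "team-api-key"},
    "team-roadmap": {"alice", "bob", "team-api-key"},
}
per_user = Connector(acl)
shared = Connector(acl, shared_credential="team-api-key")

print(visible_documents(per_user, "bob"))  # ['team-roadmap']
print(visible_documents(shared, "bob"))    # ['board-deck', 'team-roadmap']
```

With per-user permissions, Bob sees only what his own account can open. With the shared credential, he sees everything the key can reach, including a document his account cannot.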

Be specific about timeframes and priorities

Claude searches more effectively when you provide clear parameters. "Plan my week" searches all meetings and emails. "Plan my week, focusing on client meetings and budget proposal items" tells Claude exactly which calendar entries and email threads to prioritize.

Create a variety of outputs

Beyond creating a Word document, Claude can save your weekly plan as a spreadsheet, add it to your Notion workspace, or send it as a Slack message to yourself. The file is convenient for reference, but if you want your plan living in the tools you use daily, enable those connectors and ask Claude to output there instead.

Turn this workflow into a Skill

Once you've refined this workflow, save it as a Skill so Claude can complete the task automatically in any chat. Skills teach Claude to complete a task the way you do: searching the right sources, including the right information and styling, and saving the result in the correct format. Learn more about how to create a custom Skill using Claude.
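
As a rough picture of what such a Skill might contain, this sketch writes a SKILL.md file whose steps restate the planning prompt from this guide. It assumes the Skill layout of a folder holding a SKILL.md file with `name` and `description` frontmatter, so check the current Skills documentation for exact requirements. The name `weekly-prep`, the wording, and the `write_skill` helper are hypothetical.

```python
from pathlib import Path

# Assumption: the skill name and all instruction wording are illustrative.
SKILL_NAME = "weekly-prep"
SKILL_MD = f"""---
name: {SKILL_NAME}
description: Plans the upcoming week from Outlook calendar and email. Use when asked to prep or plan the week.
---

# Weekly prep

1. Confirm the date range to plan.
2. Search the Outlook calendar for meetings that need prep or a decision.
3. Flag overbooked days, real focus time, and scheduling problems.
4. Summarize weekend emails, threads turning urgent, and anyone blocked.
5. Create an overview document with must-dos, daily structure, remaining
   prep, deep work blocks, and high-priority vs. can-wait email triage.
"""


def write_skill(parent_dir):
    """Create the skill folder under parent_dir and write SKILL.md into it."""
    folder = Path(parent_dir) / SKILL_NAME
    folder.mkdir(parents=True, exist_ok=True)
    path = folder / "SKILL.md"
    path.write_text(SKILL_MD, encoding="utf-8")
    return path
```

Calling `write_skill(".")` creates `weekly-prep/SKILL.md` in the current directory. The description says both what the Skill does and when to use it, and any formatting preferences you settled on, such as font and spacing, can be added as further steps.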

6. Ready to try for yourself?

Connect Claude to your Microsoft 365 workspaces and prepare for the week ahead. Claude can search your calendar, email, and other tools to show what needs attention and when you have time to handle it.