Reconcile and draft the journal entries

Intercompany breaks sorted, journal entries (JEs) drafted with memo and support.

10 min · Finance · Claude Cowork

Set up

Try a plugin

The Finance plugin ships with /journal-entry and seven other close-week skills as a starting point. It already knows how to match across ledgers and structure a JE. If your admin manages plugins and it's not available yet, skip this step. The prompt below works without it.

Finance: Streamline finance and accounting workflows, from journal entries and reconciliation to financial statements and variance analysis. Speed up audit prep and month-end close, and keep your books clean.
/journal-entry: Prepare journal entries with proper debits, credits, and supporting documentation for month-end close.
/variance-analysis: Decompose financial variances into drivers with narrative explanations and waterfall analysis.

Connect your tools

Claude Cowork can do more when it works directly with your systems. You control permissions and access.

Navigate to Customize → Connectors in Cowork to set up.

NetSuite: Pull GL detail and intercompany subledgers directly from the system of record.
Microsoft 365: Build the recon workbook in Excel with working formulas, tie-outs, and a JE upload tab.
Google Drive (optional): Read the FX rate sheet and prior-period recon from the shared close folder.

Set your working folder

Drag the files you'll use (both entity exports, the FX rate sheet, your JE template, last month's recon) into one folder and point Cowork at it. Cowork reads from it and writes the matched workbook and JE draft back to it. Create a Cowork project from your intercompany folder so the FX policy, materiality threshold, and JE template stay attached every close.

FY26-Close / Intercompany / March
File                      Date          Size
subledger-US-mar.xlsx     Apr 2, 2026   312 KB
subledger-EMEA-mar.xlsx   Apr 2, 2026   288 KB
fx-rates-mar-2026.xlsx    Mar 31, 2026  9 KB
JE-template.xlsx          Jan 8, 2026   14 KB

In Cowork's chat bar: FY26-Close / Intercompany / March

The prompt

Copy this into Claude Cowork

Reconcile the March intercompany balances across both subledgers. Normalize FX to USD at the month-end rate, fuzzy-match by amount and reference, and sort the differences into timing, rounding, and true breaks. For every true break, draft the journal entry with Dr/Cr, memo, and support reference, and write the recon workbook to this folder.

Working folder: FY26-Close / Intercompany / March

Why this works

Prompt

Give it your own categories. "Timing, rounding, true breaks" is your classification, stated once, so the workbook comes back already sorted your way.
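
To see what "your classification" can mean in practice, here is a minimal sketch of the three buckets as rules. It is not how Cowork sorts differences. The rule order, the function name, the sample amounts, and the definition of timing (the two sides post on opposite sides of period end) are assumptions; the $25 limit borrows the figure from this guide's rounding tip.

```python
from datetime import date
from decimal import Decimal

PERIOD_END = date(2026, 3, 31)
ROUNDING_LIMIT = Decimal("25.00")  # assumption: use your own policy figure


def classify(us_usd, emea_usd, us_posted, emea_posted):
    """Hypothetical helper: bucket one matched pair.

    Assumption: both amounts are already in USD and carry the same sign.
    """
    diff = abs(us_usd - emea_usd)
    # An amount gap at or above the limit will not clear on its own.
    if diff >= ROUNDING_LIMIT:
        return "true break"
    # Amounts agree, but only one side posted inside the period.
    if (us_posted <= PERIOD_END) != (emea_posted <= PERIOD_END):
        return "timing"
    # Same side of period end: a small gap is rounding, no gap is a match.
    return "rounding" if diff else "matched"


# Illustrative amounts only.
print(classify(Decimal("5000.00"), Decimal("5000.00"),
               date(2026, 3, 30), date(2026, 4, 1)))   # timing
print(classify(Decimal("5000.00"), Decimal("3800.00"),
               date(2026, 3, 30), date(2026, 3, 31)))  # true break
```

Checking the amount first keeps a real disagreement from being filed as timing just because the posting dates straddle period end.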

Prompt

Specify the matching method. References rarely line up perfectly across entities; asking for a fuzzy match catches the near-misses an exact-match VLOOKUP drops.
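
One way to match by amount and reference is sketched here, using Python's difflib similarity ratio and a greedy best-score-first pairing. Both techniques are swapped in for illustration; the guide does not say which method Cowork uses. The function names, tolerances, references, and amounts are all hypothetical.

```python
import re
from decimal import Decimal
from difflib import SequenceMatcher


def normalize(ref):
    """Hypothetical helper: uppercase and keep only letters and digits."""
    return re.sub(r"[^A-Z0-9]", "", ref.upper())


def fuzzy_match(left, right, amount_tol=Decimal("25"), min_score=0.8):
    """Pair (reference, usd_amount) rows. Both defaults are assumptions."""
    candidates = []
    for i, (left_ref, left_amt) in enumerate(left):
        for j, (right_ref, right_amt) in enumerate(right):
            if abs(left_amt - right_amt) > amount_tol:
                continue  # amounts too far apart to pair automatically
            score = SequenceMatcher(
                None, normalize(left_ref), normalize(right_ref)
            ).ratio()
            if score >= min_score:
                candidates.append((score, i, j))

    # Take the best-scoring pairs first; each row is used at most once.
    candidates.sort(key=lambda c: c[0], reverse=True)
    used_left, used_right, pairs = set(), set(), []
    for _, i, j in candidates:
        if i not in used_left and j not in used_right:
            used_left.add(i)
            used_right.add(j)
            pairs.append((left[i][0], right[j][0]))

    open_left = [r for i, r in enumerate(left) if i not in used_left]
    open_right = [r for j, r in enumerate(right) if j not in used_right]
    return pairs, open_left, open_right


# Illustrative rows only.
us = [("IC-INV-1042", Decimal("5000.00")),
      ("MGMT-FEE-03", Decimal("1200.00")),
      ("LOAN-INT-Q1", Decimal("900.00"))]
emea = [("MGMTFEE-3", Decimal("1199.40")),
        ("ic inv 1042", Decimal("5000.00"))]
pairs, open_us, open_emea = fuzzy_match(us, emea)
print(pairs, open_us, open_emea)
```

The amount check matters because sequential references such as 1042 and 1043 look nearly identical as text. Rows left open on either side still need review, since a pair with a large amount gap lands there too.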

Prompt

Name every part of the output. Asking for Dr/Cr, memo, and support reference means the draft is one review away from posting.
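
Naming the parts also gives the reviewer something to check. A minimal sketch, assuming a draft is complete only when debits equal credits and both memo and support reference are filled in. The field names, account names, amount, and support reference are hypothetical and are not taken from JE-template.xlsx.

```python
from dataclasses import dataclass
from decimal import Decimal

ZERO = Decimal("0.00")


@dataclass(frozen=True)
class Line:
    """Hypothetical JE line; your template's columns may differ."""
    account: str
    debit: Decimal = ZERO
    credit: Decimal = ZERO


def draft_entry(lines, memo, support_ref):
    """Hypothetical helper: reject a draft with a missing part."""
    if not memo.strip() or not support_ref.strip():
        raise ValueError("memo and support reference are required")
    debits = sum((line.debit for line in lines), ZERO)
    credits = sum((line.credit for line in lines), ZERO)
    if debits != credits or debits == ZERO:
        raise ValueError(f"Dr {debits} and Cr {credits} must match and be nonzero")
    return {"lines": lines, "total": debits, "memo": memo, "support": support_ref}


# Illustrative break: EMEA has not booked a fee that US billed.
entry = draft_entry(
    [Line("Management fee expense", debit=Decimal("1200.00")),
     Line("Intercompany payable, US", credit=Decimal("1200.00"))],
    memo="Book March management fee billed by US",
    support_ref="Recon workbook, true breaks tab, row 4",
)
print(entry["total"])  # 1200.00
```

A check like this confirms the draft is complete and balanced. Whether the accounts are the right ones is still the reviewer's call.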

Source

Supply the reference data yourself. Cowork reads the month-end rate from the file you trust, not a number it looked up.
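
The FX step comes down to one multiplication per row, with the rate taken only from your sheet. A minimal sketch, assuming the rate sheet has been exported to CSV with hypothetical columns currency and usd_per_unit. The rates are placeholders, not March 2026 rates, and half-up rounding to cents is an assumed policy.

```python
import csv
import io
from decimal import ROUND_HALF_UP, Decimal

# Assumption: CSV export of the rate sheet. Placeholder rates, not real data.
RATE_SHEET = """currency,usd_per_unit
EUR,1.0850
GBP,1.2700
USD,1.0000
"""


def load_rates(text):
    """Hypothetical helper: map each currency to USD per one unit."""
    rows = csv.DictReader(io.StringIO(text))
    return {row["currency"]: Decimal(row["usd_per_unit"]) for row in rows}


def to_usd(amount, currency, rates):
    """Hypothetical helper: convert at the sheet's rate, or fail loudly."""
    if currency not in rates:
        raise ValueError(f"no month-end rate supplied for {currency}")
    # Assumption: round half-up to cents after converting.
    return (amount * rates[currency]).quantize(Decimal("0.01"), ROUND_HALF_UP)


rates = load_rates(RATE_SHEET)
print(to_usd(Decimal("10000.00"), "EUR", rates))  # 10850.00
```

Failing on a missing currency, instead of falling back to another source, keeps every converted amount traceable to the file you supplied.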

Get a better draft

Practice

Add last month's recon. Drop the prior workbook in the folder and Cowork matches your tab structure, column names, and tie-out cells.

Practice

Set the rounding threshold. Add "treat anything under $25 as rounding" so you're not clearing pennies by hand.
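
A small sketch of how that sentence could be read, assuming "under $25" applies to the absolute USD difference on each item and excludes exactly $25.00. The function name and the differences are hypothetical, and reporting the net of the cleared items is an added suggestion.

```python
from decimal import Decimal


def split_rounding(diffs, limit=Decimal("25.00")):
    """Hypothetical helper: separate rounding items from items to review."""
    # Assumption: "under" is strict, so exactly 25.00 goes to review.
    rounding = [d for d in diffs if abs(d) < limit]
    review = [d for d in diffs if abs(d) >= limit]
    # Net of everything cleared as rounding, kept visible for the reviewer.
    return rounding, review, sum(rounding, Decimal("0.00"))


# Illustrative differences only.
diffs = [Decimal(x) for x in ("0.04", "-12.50", "24.99", "25.00", "-310.00")]
rounding, review, net_cleared = split_rounding(diffs)
print(len(rounding), len(review), net_cleared)  # 3 2 12.53
```

Many small items can add up, so it may be worth asking Cowork to show the net next to the rounding bucket.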

Make Cowork work for you

A plugin skill is a starting point. Customize it with your own practices and expertise, or save what you've done as a skill of your own. A few minutes of conversation and it runs with your standards from then on.

Make what we've done in this task so far into a skill, or edit the /journal-entry skill with my feedback.

Working folder: FY26-Close / Intercompany

Make it repeatable

Run it on a schedule

Intercompany is due the same day every close. Type /schedule in the prompt, or open Scheduled in the Cowork sidebar, to set a recurring run. The customized skill then runs against the newest exports automatically.

/schedule Every Monday at 9am, if new subledger exports are in FY26-Close/Intercompany, run /journal-entry against them and write the recon workbook and JE draft to that folder.

Working folder: FY26-Close / Intercompany

Scheduled task (active)
Intercompany recon and JE draft

Runs /journal-entry against the newest subledger exports, sorts breaks, and writes the JE draft to the close folder.

Every Monday at 9:00am
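
The "if new subledger exports are in" condition is what keeps a weekly schedule from redoing old work. A minimal sketch of one possible reading, not how Cowork's scheduler decides: it assumes "new" means modified since the last run, that file names follow the subledger-US-mar.xlsx pattern, and that both entities must have a fresh export. The function names and timestamps are hypothetical.

```python
import os
import tempfile
from pathlib import Path


def new_exports(folder, last_run):
    """Hypothetical helper: exports modified after last_run (epoch seconds)."""
    return sorted(
        path for path in folder.rglob("subledger-*.xlsx")
        if path.stat().st_mtime > last_run
    )


def ready_to_run(folder, last_run, entities=("US", "EMEA")):
    """Assumption: run only when every entity has a fresh export."""
    names = [path.name for path in new_exports(folder, last_run)]
    return all(
        any(name.startswith(f"subledger-{entity}-") for name in names)
        for entity in entities
    )


# Demo in a throwaway folder with made-up modification times.
with tempfile.TemporaryDirectory() as tmp:
    march = Path(tmp) / "March"
    march.mkdir()
    for name, mtime in [("subledger-US-mar.xlsx", 2000),
                        ("subledger-EMEA-mar.xlsx", 500)]:
        (march / name).touch()
        os.utime(march / name, (mtime, mtime))
    only_us_fresh = ready_to_run(Path(tmp), last_run=1000)
    both_fresh = ready_to_run(Path(tmp), last_run=100)

print(only_us_fresh, both_fresh)  # False True
```

If you want that both-sides rule, say so in the /schedule prompt so a fresh export is not reconciled against a stale one.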

Share with your teammates

Your customized /journal-entry now carries your match logic, your FX policy, and your JE template. Share it so every entity controller runs the same recon, with the same buckets and the same memo format.

What changes for close week