Reconcile transactions across your accounts

Hand Cowork your bank exports and ledger files. It matches transactions across sources, flags discrepancies, and outputs an annotated reconciliation report.

15 min · Finance · Claude Cowork

1. Describe the task

In Cowork, Claude reads your bank statements and chart of accounts from a folder, then cross-references every transaction against the source documents.
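
To make "cross-referencing" concrete, here is a minimal sketch of one common approach: pair each bank row with a ledger row that has the same amount and a nearby date, then treat whatever is left over as a candidate discrepancy. This is not how Cowork is documented to work. The `Txn` fields, the `match` helper, the three-day window, and the sample rows are all hypothetical.

```python
from dataclasses import dataclass
from datetime import date
from decimal import Decimal


@dataclass(frozen=True)
class Txn:
    # Hypothetical fields; real exports name their columns differently.
    ref: str
    posted: date
    amount: Decimal  # assumption: deposits positive, withdrawals negative


def match(bank, ledger, window_days=3):
    """Pair each bank row with at most one ledger row of the same amount."""
    unused = list(ledger)
    pairs, bank_only = [], []
    for b in bank:
        # window_days is an assumed allowance for posting delays.
        candidates = [
            t for t in unused
            if t.amount == b.amount
            and abs((t.posted - b.posted).days) <= window_days
        ]
        if candidates:
            # Prefer the closest date, and use each ledger row only once.
            best = min(candidates, key=lambda t: abs((t.posted - b.posted).days))
            unused.remove(best)
            pairs.append((b.ref, best.ref))
        else:
            bank_only.append(b.ref)
    return pairs, bank_only, [t.ref for t in unused]


# Made-up rows for illustration only.
bank = [
    Txn("BK-1", date(2024, 1, 10), Decimal("-234.00")),
    Txn("BK-2", date(2024, 1, 31), Decimal("-35.00")),
    Txn("BK-3", date(2024, 1, 31), Decimal("12.45")),
]
ledger = [
    Txn("GL-1", date(2024, 1, 10), Decimal("-234.00")),
    Txn("GL-2", date(2024, 1, 11), Decimal("-234.00")),
]

pairs, bank_only, ledger_only = match(bank, ledger)
print(pairs)        # [('BK-1', 'GL-1')]
print(bank_only)    # ['BK-2', 'BK-3']
print(ledger_only)  # ['GL-2']
```

Rows that appear only on the bank side usually point to something not yet booked, such as a fee. Rows that appear only in the ledger may be duplicates or payments that have not cleared. The sketch uses `Decimal` so that cent amounts compare exactly.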

Focus your prompt on what you need back: a reconciliation report, correcting journal entries, or both. Claude handles the matching while you work on something else.

I need to reconcile my January 2024 bank statement. I've uploaded my checking account statement export and my current chart of accounts.

Can you analyze the transactions, match them to the right accounts, and flag anything that doesn't line up? If there are discrepancies, I'd love journal entries to fix them.

2. Give Claude context

Cowork is a workspace in Claude. It is available in the Claude Desktop app and, with remote sessions (check availability for your plan), on web and mobile. When you start a task from the Claude Desktop app, Claude reaches your local files through the app while it's open, and the files it uses are processed on Anthropic's servers. Claude then checks the transactions on your bank statements against your chart of accounts and identifies the ones that don't line up.
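
The chart of accounts matters because it defines where each transaction can go. As a rough illustration of that step, the sketch below uses simple keyword rules (a stand-in technique, not Claude's method) to assign bank descriptions to accounts and sets aside anything unclear. The account IDs, account names, rules, and descriptions are hypothetical.

```python
# Hypothetical chart of accounts: ID -> name.
ACCOUNTS = {"4900": "Interest Income", "6100": "Bank Fees", "6200": "Office Supplies"}

# Hypothetical keyword rules: text fragment -> account ID.
RULES = [("interest", "4900"), ("service fee", "6100"), ("office", "6200")]


def categorize(description):
    """Return an account ID, or None if zero or several accounts match."""
    text = description.lower()
    hits = {account for keyword, account in RULES if keyword in text}
    return hits.pop() if len(hits) == 1 else None


for description in ["MONTHLY SERVICE FEE", "INTEREST PAYMENT", "ACH TRANSFER 0042"]:
    # A None result falls through to the default label.
    label = ACCOUNTS.get(categorize(description), "needs categorization")
    print(description, "->", label)
```

Returning `None` for ambiguous descriptions, rather than picking the first hit, keeps doubtful transactions visible for review.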

What to expect: After your first prompt in Cowork, Claude may ask clarifying questions about your accounts, then build a plan you can review in the sidebar. Your answers help Claude match transactions to the right accounts and produce a more complete reconciliation.

Required context

To get started:

  • Download Claude Desktop and start a Cowork session
  • Select Work in a folder in the chat bar to give Cowork access to the folder with your financial files, or use the + button to add individual files

3. What Claude creates

Claude analyzes both files, matches transactions to accounts, and flags what needs fixing. The response shows the reconciliation logic, the specific discrepancies found, and correctly formatted journal entries ready for review.

Bank Statement Summary

I've analyzed your January 2024 checking account statement:

  • Total transactions: 147
  • Total deposits: $45,230.00
  • Total withdrawals: $38,892.45

Transaction Matching Results

  • 128 matched to existing categories (87%)
  • 13 need new categorization
  • 6 have discrepancies requiring journal entries

Discrepancies Identified

  1. Bank fee not recorded - $35.00
  2. Interest income missing - $12.45
  3. Duplicate payment - $234.00

Journal Entries to Correct

I've prepared 13 journal entries totaling $2,563.23 in adjustments. All entries balance and use your chart of accounts IDs.
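
Before you accept a response like the one above, you can check the claim that entries balance. This minimal sketch writes the three listed discrepancies as double-entry lines and confirms that debits equal credits. The account IDs are hypothetical, and it assumes the $234.00 payment was recorded twice in the ledger but left the bank only once. If it was actually paid twice, the correction would differ.

```python
from decimal import Decimal

ZERO = Decimal("0")

# Hypothetical account IDs; substitute the ones in your chart of accounts.
CHECKING, INTEREST_INCOME, BANK_FEES, EXPENSE = "1000", "4900", "6100", "6200"

# Each line is (account ID, debit, credit).
entries = {
    "Bank fee not recorded": [
        (BANK_FEES, Decimal("35.00"), ZERO),
        (CHECKING, ZERO, Decimal("35.00")),
    ],
    "Interest income missing": [
        (CHECKING, Decimal("12.45"), ZERO),
        (INTEREST_INCOME, ZERO, Decimal("12.45")),
    ],
    # Assumption: the duplicate exists only in the ledger, so it is reversed.
    "Duplicate payment": [
        (CHECKING, Decimal("234.00"), ZERO),
        (EXPENSE, ZERO, Decimal("234.00")),
    ],
}


def is_balanced(lines):
    """True when total debits equal total credits."""
    return sum(debit for _, debit, _ in lines) == sum(credit for _, _, credit in lines)


all_lines = [line for lines in entries.values() for line in lines]
total_debits = sum(debit for _, debit, _ in all_lines)
# Checking is an asset account, so debits raise it and credits lower it.
net_cash = sum(debit - credit for account, debit, credit in all_lines if account == CHECKING)

print(all(is_balanced(lines) for lines in entries.values()))  # True
print(total_debits)  # 281.45
print(net_cash)      # 211.45
```

The same habit applies to the summary figures: 128 + 13 + 6 = 147 transactions, and 128 / 147 is about 87%. The three listed discrepancies sum to $281.45, less than the $2,563.23 reported, so review the full set of entries to see what makes up the rest.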

4. Follow-up prompts

Continue the conversation with Claude to export the entries, document the reconciliation, or look for patterns.

Export journal entries as CSV

Get a CSV file you can import into your accounting system.

"These entries look correct. Please export them as a CSV file I can import."
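
Import formats vary by accounting system, so it helps to tell Claude which columns yours expects. As a minimal sketch, assuming a hypothetical layout of `entry_id`, `date`, `account_id`, `debit`, `credit`, and `memo`, the code below writes journal lines to CSV and reads them back to confirm each entry still balances.

```python
import csv
import io
from collections import defaultdict
from decimal import Decimal

# Assumed column layout; check your accounting system's import template.
FIELDS = ["entry_id", "date", "account_id", "debit", "credit", "memo"]


def to_csv(rows):
    """Serialize journal lines (dicts keyed by FIELDS) to CSV text."""
    buffer = io.StringIO()
    writer = csv.DictWriter(buffer, fieldnames=FIELDS, lineterminator="\n")
    writer.writeheader()
    writer.writerows(rows)
    return buffer.getvalue()


def unbalanced_entries(text):
    """Return the IDs of entries whose debits and credits differ."""
    net = defaultdict(Decimal)
    for row in csv.DictReader(io.StringIO(text)):
        net[row["entry_id"]] += Decimal(row["debit"]) - Decimal(row["credit"])
    return [entry_id for entry_id, amount in net.items() if amount != 0]


# Hypothetical entry ID, date, and account IDs.
rows = [
    {"entry_id": "JE-1", "date": "2024-01-31", "account_id": "6100",
     "debit": "35.00", "credit": "0.00", "memo": "Bank fee"},
    {"entry_id": "JE-1", "date": "2024-01-31", "account_id": "1000",
     "debit": "0.00", "credit": "35.00", "memo": "Bank fee"},
]

csv_text = to_csv(rows)
print(csv_text)
print(unbalanced_entries(csv_text))  # []
```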

Create a reconciliation summary

Generate a formal reconciliation report for your records or auditor.

"Create a reconciliation summary document I can save for my January records."
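
A reconciliation summary typically shows the adjusted bank balance agreeing with the adjusted book balance. This sketch works through that arithmetic with the deposit, withdrawal, and discrepancy amounts from the sample response. The opening balance and the unadjusted book balance are made up, and it assumes no deposits in transit, no outstanding checks, and a duplicate payment that exists only in the ledger.

```python
from decimal import Decimal

# Bank side. The opening balance is hypothetical.
opening = Decimal("10000.00")
deposits = Decimal("45230.00")
withdrawals = Decimal("38892.45")
deposits_in_transit = Decimal("0.00")  # assumption
outstanding_checks = Decimal("0.00")   # assumption

statement_end = opening + deposits - withdrawals
adjusted_bank = statement_end + deposits_in_transit - outstanding_checks

# Book side. The unadjusted balance is hypothetical.
book_balance = Decimal("16126.10")
adjustments = {
    "Bank fee not recorded": Decimal("-35.00"),
    "Interest income missing": Decimal("12.45"),
    "Duplicate payment reversed": Decimal("234.00"),  # assumed ledger-only duplicate
}
adjusted_book = book_balance + sum(adjustments.values())

# A zero difference means the two sides agree.
difference = adjusted_bank - adjusted_book
print(adjusted_bank)  # 16337.55
print(adjusted_book)  # 16337.55
print(difference)     # 0.00
```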

Analyze adjustment patterns

Identify recurring issues in how transactions are recorded so you can fix the root cause.

"Which expense categories needed the most adjustments? Are there patterns I should address in how I record transactions?"
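
One simple way to answer that question is to group adjustments by category and rank them by how often they occur and how much they move. The sketch below does that; the `rank_categories` helper, the category names, and the rows are hypothetical.

```python
from collections import defaultdict
from decimal import Decimal


def rank_categories(adjustments):
    """Return (category, count, total size), most frequently adjusted first."""
    counts = defaultdict(int)
    totals = defaultdict(Decimal)
    for category, amount in adjustments:
        counts[category] += 1
        # abs() keeps increases and decreases from cancelling out.
        totals[category] += abs(amount)
    ranked = [(c, counts[c], totals[c]) for c in counts]
    # Sort by count, then by total size as a tie-breaker.
    return sorted(ranked, key=lambda row: (row[1], row[2]), reverse=True)


# Made-up adjustments for illustration only.
adjustments = [
    ("Office Supplies", Decimal("-234.00")),
    ("Bank Fees", Decimal("35.00")),
    ("Office Supplies", Decimal("18.50")),
]

ranking = rank_categories(adjustments)
for category, count, total in ranking:
    print(category, count, total)
# Office Supplies 2 252.50
# Bank Fees 1 35.00
```

A high count tends to suggest a recording habit worth changing, while a single large amount is more likely a one-off error.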

5. Tricks, tips, and troubleshooting

Use the sidebar panels to track progress

The Outputs panel shows files Claude creates, like your journal entries spreadsheet, as they're generated. The Context panel shows which source files Claude is referencing.

Grant folder access for seamless file output

Before starting, point Cowork to the folder where you want the final journal entries saved. Claude can write the reconciliation output directly there.

Let Claude work through multiple months in parallel

If you're catching up on several months of reconciliation, Claude can coordinate parallel workstreams, analyzing January while also working on February.
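
Months reviewed separately still have to connect: each closing balance should equal the next month's opening balance. As a loose analogy (not a description of how Cowork schedules its workstreams), this sketch closes several months with a thread pool and then checks that handoff. The `close_month` helper and all balances are hypothetical.

```python
from concurrent.futures import ThreadPoolExecutor
from decimal import Decimal

# Hypothetical data: month -> (opening balance, signed transaction amounts).
months = {
    "2024-01": (Decimal("1000.00"), [Decimal("500.00"), Decimal("-200.00")]),
    "2024-02": (Decimal("1300.00"), [Decimal("-50.00")]),
    "2024-03": (Decimal("1200.00"), [Decimal("75.00")]),
}


def close_month(item):
    """Return (month, opening balance, closing balance) for one month."""
    name, (opening, amounts) = item
    return name, opening, sum(amounts, opening)


# map() yields results in input order, so the months stay chronological.
with ThreadPoolExecutor() as pool:
    results = list(pool.map(close_month, sorted(months.items())))

# Flag neighbours where one closing balance differs from the next opening.
gaps = [
    (earlier[0], later[0])
    for earlier, later in zip(results, results[1:])
    if earlier[2] != later[1]
]
print(gaps)  # [('2024-02', '2024-03')]
```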

Start another task while this one runs

Open a new session from the sidebar for other work while Cowork reconciles. A grey dot appears in the sidebar when the reconciliation session needs your attention.

6. Ready to try for yourself?

Give Cowork your source files and let Claude do the cross-referencing. Review the matches, refine as needed, and export the result when you're ready.