Regulatory and compliance

What changed, what applies to you, what to do by when.

10 min · Legal · Claude Cowork

Set up

Try a plugin

The Regulatory Legal plugin ships with /policy-diff and other regulatory-change skills as a starting point, already structured to read a new rule against your current policies and pull out which ones it touches and where the gaps are. It's one of twelve practice-area plugins for legal teams. If your admin manages plugins and it's not available yet, skip this step. The prompt below works without it.

Regulatory Legal: Watches regulatory feeds, diffs new rules against your policy library, tracks comment deadlines and open gaps, and writes the digest your team reads Monday morning.

/policy-diff: Diff a specific regulatory change against the indexed policy library.
/reg-feed-watcher: Check regulatory feeds now and report what’s new since the last check, filtered by your materiality threshold.
/cold-start-interview: Build your watchlist, index the policy library, and learn your materiality threshold so the monitor surfaces signal instead of noise.

Connect your tools

Claude can do more when it works directly with your systems. You control permissions and access.

Add a connector for each tool you want Claude to use.

Google Drive
Microsoft 365
CoCounsel Legal (Thomson Reuters): Ground the applicability brief in authoritative content with citations you can verify.

Set the working folder

Put the regulation PDF, your product descriptions, and your current policies in one folder on your machine. Then, in the Claude desktop app, choose Add folder and select it. Save it as a project so your product context, instructions, and memory stay attached for the next rule that drops. Claude reads from the folder and writes the applicability brief and action table back to it.

Regulatory / EU-AI-Act
File                                  Date           Size
eu-ai-act-final-text.pdf              Apr 22, 2026   4.1 MB
product-descriptions.docx             Mar 3, 2026    88 KB
current-privacy-and-ai-policies.pdf   Jan 12, 2026   612 KB

In Cowork’s chat bar: Regulatory / EU-AI-Act
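
The brief is only as good as the folder it reads from, so it can help to confirm all three inputs are there before you run the prompt. Here is a minimal sketch, assuming the example file names above and a local path of Regulatory/EU-AI-Act. The missing_inputs helper is hypothetical and not part of Claude.

```python
from pathlib import Path

# File names from the example folder; replace them with your own.
EXPECTED_INPUTS = [
    "eu-ai-act-final-text.pdf",
    "product-descriptions.docx",
    "current-privacy-and-ai-policies.pdf",
]


def missing_inputs(folder: Path) -> list[str]:
    """Hypothetical helper: list expected files that are absent or empty."""
    missing = []
    for name in EXPECTED_INPUTS:
        path = folder / name
        if not path.is_file() or path.stat().st_size == 0:
            missing.append(name)
    return missing


if __name__ == "__main__":
    # Assumed path, relative to the current directory.
    gaps = missing_inputs(Path("Regulatory/EU-AI-Act"))
    print("Missing: " + ", ".join(gaps) if gaps else "All inputs present")
```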

The prompt

Copy this into Claude

Read this regulation against our product descriptions and current policies. Draft the compliance brief: what changed from the prior rule, which provisions apply to us and why, and for each what we need to do and by when. Save it to the folder for product and compliance leads.

Working folder: Regulatory / EU-AI-Act

Why this works

Prompt

Compare against your own documents. "Against our product descriptions and current policies" turns a 400-page rule into an applicability call, so the brief talks about your products by name, not the regulation in the abstract.

Prompt

Ask for what's changed since last time. "What changed from the prior rule" skips the parts you already comply with and puts the new obligations at the top of the brief.

Prompt

Pair each action with a deadline. "What we need to do and by when" turns every applicable provision into a dated task you can hand to an owner, not a paragraph of analysis.

Source

Let the working folder supply context. The regulation, your product descriptions, and your policies sit in the working folder, so the brief is written against what you actually ship and the action table is saved next to the source text.
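
Taken together, the three prompt clauses act like a filter: keep what changed, keep what applies to your products, and pair each action with a deadline. The sketch below is a rough model of that logic, not how Claude produces the brief. The Action fields, helper names, provision IDs, products, and dates are all made-up placeholders, and exact text comparison stands in for the legal reading of what changed.

```python
from dataclasses import dataclass
from datetime import date


@dataclass(frozen=True)
class Action:
    """Hypothetical row of the action table."""
    provision: str
    products: tuple[str, ...]  # empty when the provision does not apply to you
    action: str
    deadline: date


def changed_provisions(prior: dict[str, str], current: dict[str, str]) -> set[str]:
    """Return IDs that are new or whose text differs from the prior rule."""
    return {pid for pid, text in current.items() if prior.get(pid) != text}


def action_table(actions: list[Action], changed: set[str]) -> list[Action]:
    """Keep changed provisions that touch a product, each with its action and deadline."""
    return [a for a in actions if a.provision in changed and a.products]


# Placeholder data, not taken from any real regulation.
prior = {"P1": "Keep logs.", "P2": "Notify users."}
current = {
    "P1": "Keep logs.",
    "P2": "Notify users in writing.",
    "P3": "Register the system.",
    "P4": "Label exports.",
}
actions = [
    Action("P1", ("Product A",), "Keep logging", date(2030, 1, 1)),
    Action("P2", ("Product A",), "Update notice", date(2030, 6, 1)),
    Action("P3", ("Product B",), "File registration", date(2030, 3, 1)),
    Action("P4", (), "None", date(2030, 2, 1)),
]

table = action_table(actions, changed_provisions(prior, current))
print([row.provision for row in table])  # ['P2', 'P3']
```

P1 drops out because it is unchanged, and P4 because it touches no product. A plain text comparison like this one would count renumbered provisions as new and miss repealed ones, so those cases still need a reviewer.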

Get a better draft

Practice

Add an example to match. Drop a past applicability brief you like into the folder and Claude matches your structure and voice.

Practice

Ask it to flag uncertainty. Add "flag any provision where you're not sure it applies to us" so you know which applicability calls to check first when you review the draft.

Make Claude work for you

Tell Claude your own rules for this task, such as your jurisdictions and your memo format, then save what you've done as a skill of your own. A few minutes of conversation and it runs with your standards from then on.

Make what we've done in this task so far into a skill called /applicability-brief.

Working folder: Regulatory / EU-AI-Act

Review the skill, and save it if Claude hasn't already.

Make it repeatable

Run it on every new regulation

When a final rule drops, the applicability brief should already be in progress. Ask Claude to set up a scheduled task, or open Scheduled in the sidebar, so that /applicability-brief runs each weekday on any new regulation you add to a watch folder. Create that folder as Regulatory/Watch, next to EU-AI-Act, and give Claude access to the parent Regulatory folder.

Set up a scheduled task for weekdays at 9am: check Regulatory/Watch for any new file, run /applicability-brief on it against our product descriptions and policies in Regulatory/EU-AI-Act, and write the applicability brief and action table to a subfolder named for the regulation.

Working folder: Regulatory
Scheduled task (Active): New-regulation applicability brief

Runs /applicability-brief on every new file in Regulatory/Watch and writes the brief and action table to a subfolder named for the regulation.

Schedule: weekdays at 9am

To use a folder on your computer during a scheduled task, keep your computer on and awake with the Claude desktop app open so Claude can access it.
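
The task depends on what counts as a "new file". One way to picture it is the minimal sketch below, which assumes regulations arrive as PDFs, output subfolders sit inside Regulatory/Watch, and a file is new until a subfolder with its name exists. The pending_regulations helper is hypothetical, and Claude may track new files differently.

```python
from pathlib import Path


def pending_regulations(watch: Path) -> list[tuple[Path, Path]]:
    """Hypothetical helper: pair each unprocessed PDF with its output subfolder."""
    pending = []
    for pdf in sorted(watch.glob("*.pdf")):  # assumption: PDFs only
        # Assumption: the subfolder lives in the watch folder, named for the file.
        out_dir = watch / pdf.stem
        if pdf.is_file() and not out_dir.is_dir():
            pending.append((pdf, out_dir))
    return pending


if __name__ == "__main__":
    for pdf, out_dir in pending_regulations(Path("Regulatory/Watch")):
        print(f"Needs a brief: {pdf.name} -> {out_dir}")
```

Because this check looks for missing output rather than a timestamp, a file added while your computer was asleep would still be picked up on the next run.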

Share with your teammates

Your /applicability-brief skill now carries your jurisdictions and your memo format. Share it so product, privacy, and compliance all read the same brief, and the action table follows the same structure every time a rule drops.

Going forward