Renewal risk audit

Every account renewing this quarter, scored on usage, sentiment, and open commitments.

15 min · Sales · Claude Cowork

1. Set up

Try a plugin

The Sales plugin ships with /pipeline-review and other account-health skills as a starting point, already structured to score a book of business and flag what's at risk. If your admin manages plugins and it's not available yet, skip this step. The prompt below works without it.

Sales: Prospect, craft outreach, and build deal strategy faster. Prep for calls, manage your pipeline, and write personalized messaging that moves deals forward.
/pipeline-review: Analyze pipeline health, prioritize deals, flag risks, and get a weekly action plan.
/call-prep: Prepare for a sales call with account context, attendee research, and a suggested agenda.

Connect your tools

Claude Cowork is more powerful when it works directly with your systems. You control permissions and access.

Navigate to Customize → Connectors in Cowork to set up.

Salesforce: Pull the renewal book, ARR, owner, and any logged exec commitments straight from CRM.
Gong: Read the last QBR and recent call sentiment for each account.
Zendesk (optional, custom connector): Factor open and recently escalated support tickets into the risk score.

Set your working folder

Drag the files you'll use (a CRM export of the renewal book, a product-usage CSV, last quarter's QBR notes) into one folder and point Cowork at it. Cowork reads from it and writes the risk audit and the artifact link back to it. Create a Cowork project from your renewal folder so your scoring rubric and the exec-commitment tracker stay attached.

Renewals / FY26-Q3
q3-renewal-book.csv         Apr 27, 2026    48 KB
usage-90d-by-account.csv    Apr 27, 2026   112 KB
exec-commitments-open.md    Apr 20, 2026     4 KB

In Cowork’s chat bar: Renewals / FY26-Q3
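
Cowork reads these files without any code from you, but a quick script can help you sanity-check the exports first. This is a minimal sketch, assuming the renewal book has a renewal_date column in ISO format and the usage file reports active users for the first and last 30 days of the window. The column names, function names, and sample rows are all hypothetical; match them to your own exports.

```python
import csv
import io
from datetime import date, timedelta

# Made-up sample rows; the column names are assumptions, not a real export format.
RENEWAL_BOOK = """account,owner,arr,renewal_date
Account A,Owner 1,120000,2026-06-15
Account B,Owner 2,80000,2026-09-30
"""
USAGE = """account,active_users_first_30d,active_users_last_30d
Account A,200,150
Account B,50,60
"""


def renewing_within(book_csv, today, days=90):
    """Return the rows whose renewal date falls between today and today + days."""
    cutoff = today + timedelta(days=days)
    rows = csv.DictReader(io.StringIO(book_csv))
    return [r for r in rows if today <= date.fromisoformat(r["renewal_date"]) <= cutoff]


def usage_trends(usage_csv):
    """Map each account to its fractional change in active users (None if no baseline)."""
    trends = {}
    for r in csv.DictReader(io.StringIO(usage_csv)):
        first = int(r["active_users_first_30d"])
        last = int(r["active_users_last_30d"])
        trends[r["account"]] = (last - first) / first if first else None
    return trends


in_window = renewing_within(RENEWAL_BOOK, date(2026, 4, 27))
trends = usage_trends(USAGE)
for row in in_window:
    print(row["account"], trends.get(row["account"]))  # prints: Account A -0.25
```

An account that prints None has no usage baseline or is named differently in the two files; fix that before you run the audit.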

2. The prompt

Copy this into Claude Cowork

Audit my Q3 renewal book. For every account renewing in the next 90 days, score renewal risk red/yellow/green based on product-usage trend, recent sentiment, and open exec commitments. Explain the signal that drove each score, and publish it as an artifact I can share with leadership.

Working folder: Renewals / FY26-Q3

Why this works

Prompt

Name the inputs to weigh. Usage trend, recent sentiment, and open commitments are the inputs that predict churn; naming them keeps the score explainable.

Prompt

Ask for the reason behind each score. Every red then says why the account is at risk, which gives you something to act on.

Prompt

Say how you'll share the output. An artifact means leadership opens one link, not last Tuesday's spreadsheet.

Source

Pull from the authoritative source. The renewal date, ARR, and owner come from Salesforce, so the audit and the forecast agree.
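
To make "explainable score" concrete, here is one way the three named inputs could map to a color plus a reason. It is a sketch of a simple worst-signal-wins rule, not how Cowork or /pipeline-review scores accounts. The thresholds, sentiment labels, field names, and function names are all assumptions.

```python
from dataclasses import dataclass


@dataclass
class Signals:
    # Hypothetical fields, one group per input named in the prompt.
    usage_trend: float        # fractional change, e.g. -0.25 means down 25%
    sentiment: str            # assumed labels: "positive", "mixed", "negative"
    open_commitments: int
    overdue_commitments: int


def score(s):
    """Return (level, reasons), keeping only the reasons that drove the level."""
    findings = []

    # Assumed thresholds: down 20% or more is red, down 5% or more is yellow.
    if s.usage_trend <= -0.20:
        findings.append(("red", f"usage down {-s.usage_trend:.0%}"))
    elif s.usage_trend <= -0.05:
        findings.append(("yellow", f"usage down {-s.usage_trend:.0%}"))

    if s.sentiment == "negative":
        findings.append(("red", "negative recent sentiment"))
    elif s.sentiment == "mixed":
        findings.append(("yellow", "mixed recent sentiment"))

    if s.overdue_commitments > 0:
        findings.append(("red", f"{s.overdue_commitments} overdue exec commitment(s)"))
    elif s.open_commitments > 0:
        findings.append(("yellow", f"{s.open_commitments} open exec commitment(s)"))

    if not findings:
        return "green", ["no risk signal"]
    # The worst single signal sets the color.
    level = "red" if any(lvl == "red" for lvl, _ in findings) else "yellow"
    return level, [reason for lvl, reason in findings if lvl == level]


print(score(Signals(-0.25, "mixed", 1, 0)))  # prints: ('red', ['usage down 25%'])
```

Letting the worst signal win, instead of averaging, keeps a healthy usage number from hiding an overdue commitment.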

Get a better draft

Practice

Add your scoring rubric. Drop your team's red/yellow/green definitions into the project so the scores use the same terms as your forecast call.

Practice

Ask for next actions. Add "for every red, suggest the next action and who runs it" so the audit is also the save plan.
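
Turning the audit into a save plan amounts to mapping the signal behind each red to an action and a role. A minimal sketch, assuming each audit row records its risk level and driving signal; the plays, roles, row fields, and function name below are hypothetical placeholders for your team's own.

```python
# Hypothetical plays: driving signal -> (next action, who runs it).
PLAYS = {
    "usage": ("Run an adoption review", "CSM"),
    "sentiment": ("Schedule an exec check-in", "AE"),
    "commitments": ("Close or re-date the open commitment", "Exec sponsor"),
}
FALLBACK = ("Review the account manually", "CSM")


def save_plan(audit):
    """Return (account, action, role) for every red row in the audit."""
    plan = []
    for row in audit:
        if row["risk"] != "red":
            continue
        # Unmapped signals get the fallback play, so no red is left without an owner.
        action, role = PLAYS.get(row["signal"], FALLBACK)
        plan.append((row["account"], action, role))
    return plan


# Made-up audit rows.
audit = [
    {"account": "Account A", "risk": "red", "signal": "usage"},
    {"account": "Account B", "risk": "green", "signal": None},
]
print(save_plan(audit))  # prints: [('Account A', 'Run an adoption review', 'CSM')]
```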

3. Make Cowork work for you

A plugin skill is a starting point. Customize it with your own practices and expertise, or save what you've done as a skill of your own. A few minutes of conversation and it runs with your standards from then on.

Make what we've done in this task so far into a skill, or edit the /pipeline-review skill with my feedback.

Working folder: Renewals

4. Make it repeatable

Share it as an artifact

A spreadsheet is a snapshot. Ask Cowork to publish the audit as an artifact and leadership opens one link, with filters for segment, owner, and risk.

Publish that renewal-risk table as an artifact for sales leadership, filterable by segment and owner.

Working folder: Renewals / FY26-Q3

Run it on a schedule

Risk moves week to week. Type /schedule in the prompt, or open Scheduled in the Cowork sidebar, and the customized skill rescores the book and refreshes the artifact before your Monday forecast call.

/schedule Every Monday at 7am, rerun the renewal risk audit on the current 90-day book, refresh the artifact, and DM me any account that moved to red since last week.

Working folder: Renewals

Scheduled task (active)
Weekly renewal risk audit

Rescores the 90-day renewal book on usage, sentiment, and open commitments, refreshes the artifact, and DMs new reds.

Every Monday at 7:00am
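
"Moved to red since last week" is a comparison between two runs of the audit. The sketch here shows one reading of that rule, assuming each run is saved as a mapping from account to risk level. The function name and sample scores are hypothetical, and this is not a description of how the scheduled task works internally.

```python
def new_reds(previous, current):
    """Return accounts that are red now and were not red in the previous run."""
    # Assumption: an account missing from the previous run counts as "not red",
    # so one that enters the 90-day window already red is reported too.
    return sorted(
        account
        for account, risk in current.items()
        if risk == "red" and previous.get(account) != "red"
    )


# Made-up scores from two consecutive Mondays.
last_week = {"Account A": "yellow", "Account B": "red", "Account C": "green"}
this_week = {"Account A": "red", "Account B": "red", "Account C": "green", "Account D": "red"}

print(new_reds(last_week, this_week))  # prints: ['Account A', 'Account D']
```

Account B stays out of the DM because it was already red. If you don't want accounts that are new to the window, like Account D, say so in the /schedule prompt.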

5. Share with your teammates

Your customized skill now carries your scoring rubric, your usage thresholds, and your save-play library. Share it so every CSM and AE in the segment runs the same audit and the forecast call argues about action, not definitions.

What changes for the renewal motion