Repurpose content across channels

A blog post, a LinkedIn thread, and short social posts from one webinar, each in your voice.

10 min · Marketing · Claude Cowork

Set up

Try a plugin

The Marketing plugin holds skills for content and campaign work. Describe the task and the relevant skill runs. If your admin manages plugins and this one isn't available yet, skip this step. The prompt below works without it.

Marketing: Create content, plan campaigns, and analyze performance across marketing channels. Maintain brand voice consistency, track competitors, and report on what’s working.

/draft-content: Draft blog posts, social media, email newsletters, landing pages, press releases, and case studies with channel-specific formatting and SEO recommendations.

/brand-review: Review content against your brand voice, style guide, and messaging pillars.

/campaign-plan: Generate a full campaign brief with objectives, audience, messaging, channel strategy, content calendar, and success metrics.

Connect your tools

Claude does more when it can read from and write to your systems directly. You control permissions and access.

Add a connector for each tool you want Claude to use.

HubSpot: Read your published blog posts so the new draft matches your live voice and structure.

Google Drive (optional): Write the long-form drafts to Docs for review and pull brand assets from Drive.

Notion (optional): Read the content calendar so the angles don't duplicate what's already scheduled.

Set your working folder

Drag the files you'll use (transcript, slides, attendee questions, your brand-voice guide) into one folder on your machine, then give Claude access to it in the Claude desktop app. Claude reads from it and writes the drafts back to it. If you'll do this after every webinar, create a project from the parent Webinars folder so instructions, memory, and scheduled runs stay attached.

Webinars / apr-platform-overview

File                                  Date            Size
platform-overview-transcript.txt      Apr 10, 2026    62 KB
platform-overview-slides.pdf          Apr 9, 2026     3.1 MB
attendee-questions.txt (optional)     Apr 10, 2026    8 KB
brand-voice-guide.pdf (optional)      Jan 14, 2026    412 KB

In Cowork’s chat bar: Webinars / apr-platform-overview
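
Dragging the files works fine, but if you'd rather script the step, here is a minimal sketch that copies them into one working folder and reports anything required that's missing. The file names come from the example folder; the gather_files helper is hypothetical, and treating the two files not marked optional as required is an assumption.

```python
import shutil
from pathlib import Path

# Names come from the example folder. Assumption: files not marked
# optional are required.
REQUIRED = ("platform-overview-transcript.txt", "platform-overview-slides.pdf")
OPTIONAL = ("attendee-questions.txt", "brand-voice-guide.pdf")


def gather_files(source_dir: Path, working_dir: Path) -> list:
    """Hypothetical helper: copy the known files into working_dir and
    return the required names that are still missing there."""
    working_dir.mkdir(parents=True, exist_ok=True)
    for name in REQUIRED + OPTIONAL:
        source = source_dir / name
        if source.is_file():
            # copy2 also carries over the file's modification time.
            shutil.copy2(source, working_dir / name)
    return [name for name in REQUIRED if not (working_dir / name).is_file()]
```

An empty result means the transcript and slides are in place and the folder is ready to share with Claude.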

The prompt

Copy this into Claude

Draft a blog post, a LinkedIn thread, and three short social posts from this webinar. Match the voice of our recent HubSpot posts, and lead each piece with the strongest point from the talk rather than a recap of the agenda.

Working folder: Webinars / apr-platform-overview

Why this works

Prompt

Name each output format. "Blog post, LinkedIn thread, three social posts" tells the skill which channels to write for, so the same insight becomes a 1,000-word article with H2s for the blog and a seven-part, hook-first sequence for the thread.

Source

Point to real examples for voice. The skill already knows generic marketing register; naming where your published posts live sends Claude to read them through the connector and mirror their sentence length and structure.

Cowork

Drafts save back to the same folder. Claude reads the transcript and slides where they sit and writes each draft as its own file alongside them. Review the drafts locally, then publish from wherever you normally do.
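
Because each draft is a plain file, part of the local review can be mechanical. This is a rough sketch that checks drafts against the shapes mentioned above (about 1,000 words with H2s, a seven-part thread). It assumes the blog draft is Markdown and the thread posts are separated by --- lines; those formats, the 15% tolerance, and the review_drafts helper are all hypothetical.

```python
import re

BLOG_WORDS = 1000   # target length from the blog example
THREAD_PARTS = 7    # part count from the thread example
TOLERANCE = 0.15    # assumption: allow 15% over or under the word target


def review_drafts(blog: str, thread: str) -> list:
    """Hypothetical helper: return a list of format issues, empty if none."""
    issues = []

    # Count word-like tokens, which skips Markdown markers such as "##".
    words = len(re.findall(r"\w[\w'-]*", blog))
    if abs(words - BLOG_WORDS) > TOLERANCE * BLOG_WORDS:
        issues.append(f"blog has {words} words, target is about {BLOG_WORDS}")

    # Assumption: the blog is Markdown, so an H2 line starts with "## ".
    if not re.search(r"^## ", blog, flags=re.MULTILINE):
        issues.append("blog has no H2 headings")

    # Assumption: thread posts are separated by a line containing only "---".
    chunks = re.split(r"^---[ \t]*$", thread, flags=re.MULTILINE)
    parts = [chunk for chunk in chunks if chunk.strip()]
    if len(parts) != THREAD_PARTS:
        issues.append(f"thread has {len(parts)} parts, expected {THREAD_PARTS}")

    return issues
```

A check like this only covers shape. Whether a piece sounds like you and leads with the strongest point still needs a human read.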

Get a better draft

Practice

Add an example to match. Drop a past piece you like into the folder and Claude mirrors its structure and voice.

Practice

Ask for options. Add "draft three versions with different angles" and pick the one that works best, or mix the best lines.

Make Claude work for you

Tell Claude your own rules for this task, such as your brand's word counts and voice references, then save what you've done as a skill of your own. After a few minutes of conversation, the skill runs with your standards from then on.

Make what we've done in this task so far into a skill called /repurpose-webinar.

Working folder: Webinars

Review the skill, and save it if Claude hasn't already.

Make it repeatable

Run it on a schedule

Webinars run on a calendar, so schedule the repurposed drafts for the morning after your webinar. Ask Claude to set up a scheduled task, or open Scheduled in the sidebar, and /repurpose-webinar runs against the newest transcript automatically.

Set up a scheduled task: run /repurpose-webinar every Friday at 9am against the newest transcript in the Webinars folder, and write the blog, thread, and social drafts to that webinar's folder.

Working folder: Webinars

Scheduled task (active): Webinar repurpose drafts

Runs /repurpose-webinar against the newest transcript in Webinars and writes the blog, thread, and social drafts to that webinar's folder.

Every Friday at 9:00am
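
The task depends on what counts as the "newest transcript." One plausible reading, sketched here, is the most recently modified transcript in any webinar subfolder, with drafts written to that file's parent folder. This illustrates the idea and is not how Claude necessarily picks the file; the *-transcript.txt pattern, the use of modification time, and the newest_transcript helper are assumptions.

```python
from pathlib import Path
from typing import Optional


def newest_transcript(webinars_dir: Path) -> Optional[Path]:
    """Hypothetical helper: return the most recently modified transcript,
    or None if there are no transcripts yet."""
    # Assumption: one subfolder per webinar, with a transcript named like
    # apr-platform-overview/platform-overview-transcript.txt.
    transcripts = webinars_dir.glob("*/*-transcript.txt")
    # Assumption: "newest" means the latest modification time.
    return max(transcripts, key=lambda path: path.stat().st_mtime, default=None)


def drafts_folder(webinars_dir: Path) -> Optional[Path]:
    """Hypothetical helper: the folder holding the newest transcript."""
    transcript = newest_transcript(webinars_dir)
    return transcript.parent if transcript is not None else None
```

Under this reading, editing an old transcript makes it the newest one, and a week without a webinar selects last week's file again. If either case matters to you, spell out the rule you want in the scheduled task prompt.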

To use a folder on your computer during a scheduled task, keep your computer on and awake with the Claude desktop app open so Claude can access it.
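
To know when your computer needs to be awake, you can work out the next Friday 9am run from the current time. A minimal sketch, assuming the schedule follows your computer's local clock; the next_run helper is hypothetical.

```python
from datetime import datetime, timedelta

FRIDAY = 4    # datetime.weekday() counts Monday as 0
RUN_HOUR = 9  # 9am, assumed to be local time


def next_run(now: datetime) -> datetime:
    """Hypothetical helper: the first Friday 9am strictly after `now`."""
    candidate = now.replace(hour=RUN_HOUR, minute=0, second=0, microsecond=0)
    # Move forward to Friday; this adds 0 days if today is already Friday.
    candidate += timedelta(days=(FRIDAY - now.weekday()) % 7)
    # If this Friday's slot has already arrived, use the following week.
    if candidate <= now:
        candidate += timedelta(days=7)
    return candidate


# Thursday afternoon, the day before the run.
print(next_run(datetime(2026, 4, 9, 16, 0)))  # 2026-04-10 09:00:00
```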

Share with your teammates

Your /repurpose-webinar skill now carries your brand's word counts, structure, and voice references. Share it so every content writer starts from the same baseline and no one re-derives the house style.

Going forward