Research and compare travel destinations

Create a visual comparison spreadsheet from research with images, ratings, and insights to simplify your travel planning.

15 min · Personal · Claude

1. Describe the task

With Claude, research that would typically take hours across multiple tools (searching sites, taking notes, and organizing data) happens within a single conversation. Describe the options you're comparing and get back a structured spreadsheet.

Tell Claude which destinations you're considering, when you're traveling, and what matters most to you. Ask for a comparison spreadsheet that covers the dimensions you care about: culture, costs, activities, food, relaxation, ideal trip length, and more.

I'm planning a June vacation leaving from San Francisco, and I'm deciding between 5 destinations: Lisbon, Reykjavik, Dubrovnik, Kyoto, and Oaxaca.

Can you research these places and create a comparison spreadsheet that helps me visualize the differences across various dimensions? I want to see them side-by-side so I can compare easily.

Use color-coding or visual indicators to help me spot patterns quickly (like heat maps). Include hyperlinks to official tourism sites so I can learn more, and add cell comments explaining ratings when it's helpful and a small image of the place at the top (small, thumbnail sized photos - verify and resize if too big).

Make it look really polished and professional - something I'd feel confident sharing with my travel group. The layout should be clean and sophisticated - think premium travel magazine quality, not a basic spreadsheet. I want all five destinations visible at once so I can compare them easily.

2. Give Claude context

Claude can search online for current travel information and generate a spreadsheet file with features like conditional formatting, formulas, and embedded images.

Required context

Toggle Web Search on in the chat bar before starting. Claude will handle both the research and the spreadsheet design. If you have the new Claude experience, there's no Web Search toggle; Claude searches the web when it helps.

3. What Claude creates

Claude researches each destination and produces a multi-sheet spreadsheet file with visual comparisons, ratings across 10+ dimensions, cost breakdowns, and direct links to tourism resources, all formatted so the trade-offs between destinations are easy to see.

I've researched all five destinations and created a side-by-side comparison spreadsheet for your June trip.

What's inside:

Layout: All five destinations appear as columns so you can compare at a glance. Each destination has a small thumbnail image at the top, then ratings, travel logistics, and budget details flow down the rows.

Sections included:

  • Travel Logistics: Flight times, costs, June weather, ideal trip duration
  • Experience Ratings: Overall scores plus individual ratings for culture, food, relaxation, adventure, nightlife, shopping, safety (with heat map visualization)
  • Best For: Family-friendliness and couples appeal ratings
  • Budget Analysis: Hotel per night, daily expenses, 7-day total with automatic cost calculations
  • Key Highlights: One-line summaries of what makes each place special
  • Official Links: Clickable links to tourism websites

Visual features:

  • Heat maps across all rating rows (warm colors = high scores, cool = lower)
  • Icon indicators on overall scores (green circles for top performers)
  • Data bars on 7-day costs for instant budget comparison
  • Cell comments explaining how ratings were determined
  • Clean luxury editorial design (cream-bronze palette, sophisticated typography)
  • Frozen panes so headers stay visible as you scroll
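
To show what "automatic cost calculations" can mean in practice, here is a minimal Python sketch of one way a 7-day total could be computed, both directly and as a spreadsheet formula. It assumes the total is the flight plus seven hotel nights plus seven days of expenses; your spreadsheet may define it differently. The function names, row numbers, and prices are hypothetical placeholders, not researched figures.

```python
def trip_total(flight: float, hotel_per_night: float, daily: float, days: int = 7) -> float:
    """Assumed definition: flight + one hotel night and one day of expenses per trip day."""
    return flight + days * (hotel_per_night + daily)


def total_formula(col: str, flight_row: int, hotel_row: int, daily_row: int, days: int = 7) -> str:
    """Build the equivalent Excel formula for one destination's column."""
    return f"={col}{flight_row}+{days}*({col}{hotel_row}+{col}{daily_row})"


# Hypothetical prices, for illustration only.
print(trip_total(flight=1000, hotel_per_night=150, daily=80))  # 2610

# Hypothetical layout: flight in row 5, hotel in row 20, daily expenses in row 21.
print(total_formula("B", 5, 20, 21))  # =B5+7*(B20+B21)
```

Because the cell holds a formula rather than a fixed number, the total updates when you edit a hotel or flight price.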

4. Follow-up prompts

Continue the conversation with Claude to refine, expand, or explore further.

Refine the comparison

If certain factors matter more to you, such as adventure activities or family-friendliness, Claude can reweight the analysis, add new dimensions, or adjust the criteria to match your priorities.

The current ratings weigh all factors equally, but I care most about culture and food. Can you add a 'weighted score' column that emphasizes those dimensions? Also add a 'language barrier' rating since I don't speak these languages.
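
A weighted score like the one this prompt asks for can be sketched as a weighted average. This is one reasonable approach, not necessarily the one Claude will choose. It assumes ratings on a 1 to 10 scale and treats a high language-barrier rating as bad, so that rating is inverted first. The destinations, ratings, weights, and names below are all hypothetical.

```python
# Assumption: for these dimensions a higher rating is worse.
LOWER_IS_BETTER = {"language_barrier"}


def weighted_score(ratings: dict[str, int], weights: dict[str, int]) -> float:
    """Weighted average of 1-10 ratings (assumed scale)."""
    total = 0
    for dimension, weight in weights.items():
        rating = ratings[dimension]
        if dimension in LOWER_IS_BETTER:
            rating = 11 - rating  # flip the scale: 1 becomes 10, 10 becomes 1
        total += weight * rating
    return total / sum(weights.values())


# Hypothetical ratings, for illustration only.
destinations = {
    "Destination A": {"culture": 9, "food": 8, "relaxation": 5, "language_barrier": 7},
    "Destination B": {"culture": 6, "food": 6, "relaxation": 10, "language_barrier": 2},
}
equal = {"culture": 1, "food": 1, "relaxation": 1, "language_barrier": 1}
mine = {"culture": 3, "food": 3, "relaxation": 1, "language_barrier": 1}

for name, ratings in destinations.items():
    print(name, weighted_score(ratings, equal), weighted_score(ratings, mine))
# Destination A 6.5 7.5
# Destination B 7.75 6.875
```

With equal weights Destination B leads, but tripling culture and food puts Destination A ahead, which is why it helps to state your priorities explicitly.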

Generate a presentation

Claude can transform the spreadsheet data into a visual presentation for group decision-making.

Create a PowerPoint presentation from this analysis: one slide per destination with key stats, images, and pros/cons. Make it visual and compelling since I'll be presenting to my family to decide together.

Create a detailed itinerary

Once you've chosen a destination, Claude can research and build a day-by-day itinerary.

I've decided on Kyoto! Can you create a 7-day itinerary with specific recommendations for temples to visit, neighborhoods to explore, restaurants for each meal, and day-trip options? Include approximate costs and booking information.

5. Tricks, tips, and troubleshooting

Request advanced spreadsheet features

If you want a specific Excel feature, ask for it by name. Claude can add heat maps, frozen panes, data bars, dropdown filters, conditional formatting, clickable links, cell comments, formulas, charts, and more. Naming what you need, such as "add heat maps to show patterns" or "include dropdown menus for filtering," tells Claude exactly which features to build in.
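
If you're curious what these features look like under the hood, here is a minimal sketch using the openpyxl library. The choice of library is an assumption, not a statement of how Claude builds the file, and the function name, colors, values, and link are hypothetical placeholders.

```python
from openpyxl import Workbook
from openpyxl.comments import Comment
from openpyxl.formatting.rule import ColorScaleRule, DataBarRule


def build_comparison() -> Workbook:
    wb = Workbook()
    ws = wb.active
    # Hypothetical data: destinations as columns, dimensions as rows.
    ws.append(["Dimension", "Destination A", "Destination B"])
    ws.append(["Culture", 9, 6])
    ws.append(["Food", 8, 6])
    ws.append(["7-day total", 2610, 1900])
    ws.append(["Official link", "Tourism site", "Tourism site"])

    # Heat map: cool blue for low ratings, white midpoint, warm orange for high.
    ws.conditional_formatting.add("B2:C3", ColorScaleRule(
        start_type="num", start_value=1, start_color="5B9BD5",
        mid_type="num", mid_value=5.5, mid_color="FFFFFF",
        end_type="num", end_value=10, end_color="F4B183"))

    # Data bars scaled from zero to the largest total.
    ws.conditional_formatting.add("B4:C4", DataBarRule(
        start_type="num", start_value=0, end_type="max", color="B08D57"))

    # Keep the header row and the label column visible while scrolling.
    ws.freeze_panes = "B2"

    # Cell comment explaining a rating.
    ws["B2"].comment = Comment("Placeholder explanation of the rating.", "Planner")

    # Clickable links (placeholder URL).
    for ref in ("B5", "C5"):
        ws[ref].hyperlink = "https://example.com"
        ws[ref].style = "Hyperlink"
    return wb
```

Calling build_comparison().save("comparison.xlsx") writes the file. Anchoring the color scale to the fixed values 1 and 10 keeps a given rating the same color everywhere it appears.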

Ask Claude to verify layout before finishing

For better results the first time, include a quality check in your prompt: "Make sure column widths and row heights accommodate the content, and images are properly sized as small thumbnails that don't overlap text." This prompts Claude to review its own work for common spreadsheet issues: cut-off text, images covering data, and cells that are too cramped or too spacious. Even a short "verify everything displays correctly" helps Claude catch these details before you open the file.
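
One way to picture such a check is the minimal sketch below, which shrinks an image to fit its cell and estimates whether wrapped text fits a row. It assumes a 96 DPI display, roughly 7 pixels per column-width unit plus 5 pixels of padding, and about 15 points per line of text. These are approximations that vary by font, and the function names are hypothetical.

```python
import textwrap


def cell_size_px(col_width: float, row_height_pt: float) -> tuple[int, int]:
    """Approximate cell size in pixels (assumed 7 px per width unit + 5 px, 96 DPI)."""
    return round(col_width * 7 + 5), round(row_height_pt * 96 / 72)


def fit_thumbnail(img_w: int, img_h: int, box_w: int, box_h: int) -> tuple[int, int]:
    """Shrink the image to fit the box, keeping its aspect ratio; never enlarge it."""
    scale = min(box_w / img_w, box_h / img_h, 1.0)
    return max(1, round(img_w * scale)), max(1, round(img_h * scale))


def text_fits(text: str, col_width: int, row_height_pt: float) -> bool:
    """Estimate whether wrapped text fits, assuming about 15 pt per line."""
    line_count = len(textwrap.wrap(text, width=col_width))
    return line_count * 15 <= row_height_pt


box = cell_size_px(20, 90)                      # (145, 120)
print(fit_thumbnail(1600, 1200, *box))          # (145, 109)
print(text_fits("Short highlight", 20, 15))     # True
```

Scaling both sides by the same factor keeps the photo from distorting, and capping the factor at 1.0 leaves already small images untouched.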

Use Web Search for current data

Travel information changes constantly: prices fluctuate, attractions update their hours, and conditions vary. With Web Search enabled, Claude draws on current information from multiple sources instead of relying only on older training data. This matters most for costs, seasonal weather, recent reviews, and travel advisories.

6. Ready to try for yourself?

Claude can research and structure comparisons for any decision where you're weighing multiple options, whether that's destinations, products, investments, or job offers.