See budget futures side by side, in chat with Claude

Type your budget split and the thing that might change, and Claude draws three scenarios next to each other with a toggle between dollars and percentages. Click any scenario for a one-line read on where the real pressure lands.

15 min · Finance · Claude

1. Describe the task

Scenario planning is more tedious than hard: open the spreadsheet, clone the tab, adjust the numbers, compare. When the board call is in an hour, what you want is to see several futures side by side and spot at a glance which one hurts most. Give Claude your budget in a sentence along with the thing that might change, and stacked bars stream in next to each other with a toggle between dollars and percentages. Clicking any scenario gets you a one-line read on what it means for the organization, which is usually the sentence you need for the board.

Here, an executive director (ED) might lose a major grant and needs to walk into a board call with a clear picture of how that loss compares with a flat budget and with slight growth. Claude draws the three scenarios side by side, and the proportional cut to programs is flagged before the ED has even clicked in.

We might lose our $400K federal grant next year. Current budget is about $2.1M: roughly 60% programs, 25% ops, 15% fundraising. Show me three scenarios side by side: we lose the grant, we stay flat, it grows a bit. I want to flip between dollars and percentages, and if I click a scenario, give me the one-line version of what it actually means.

2. Give Claude context

The numbers you type in the prompt are the context, and rough is fine since this is a shape comparison rather than a budget. A total figure with a percentage split across your main categories is enough, and if you know which categories are fixed (for example, "ops is mostly rent"), mention it so Claude holds that line steady across scenarios.

Required context

Nothing to upload. Type the numbers directly in your prompt.

3. What Claude creates

Claude draws three stacked bars side by side with a toggle at the top that switches between dollar amounts and percentage splits. The dollar view shows you what gets smaller, while the percentage view shows whether the balance between categories shifts or everything just shrinks proportionally. Categories that drop get flagged, and clicking any scenario opens a one-sentence note below the chart that translates the numbers into what they would mean for operations.

Figure: Claude's response with three budget scenario cards side by side (Grant Lost at $1.70M, Stays Flat at $2.10M ringed as the base case, and Modest Growth at $2.35M). Each card is split into programs, operations, and fundraising, with a dollar/percentage toggle at top right, a one-line read for each scenario below the chart, and follow-up buttons to hold fundraising flat or show a two-year taper.
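
If you want to sanity-check the numbers behind the two views, here is a minimal sketch of the arithmetic, assuming every category scales with the total. The totals and the 60/25/15 split come from this example; the function names and the rule for flagging a drop are hypothetical, not a description of how Claude builds the chart.

```python
# Split and totals taken from the example budget.
SPLIT = {"programs": 0.60, "ops": 0.25, "fundraising": 0.15}
BASE_TOTAL = 2_100_000
SCENARIOS = {
    "Grant Lost": BASE_TOTAL - 400_000,
    "Stays Flat": BASE_TOTAL,
    "Modest Growth": 2_350_000,
}


def allocate(total):
    """Hypothetical helper. Dollar view, assuming a proportional split."""
    return {name: round(total * share) for name, share in SPLIT.items()}


def as_percent(budget):
    """Hypothetical helper. Percentage view: each category's share of the total."""
    total = sum(budget.values())
    return {name: round(100 * amount / total, 1) for name, amount in budget.items()}


def drops(budget, base):
    """Hypothetical flag rule (assumption): any category below its base-case dollars."""
    return {name: base[name] - budget[name] for name in base if budget[name] < base[name]}


base = allocate(BASE_TOTAL)
for label, total in SCENARIOS.items():
    budget = allocate(total)
    print(label, budget, as_percent(budget), "drops:", drops(budget, base))
```

Under that assumption, losing the grant takes $240K from programs, $100K from ops, and $60K from fundraising, while the percentage view stays at 60/25/15 in all three scenarios. The shares only move once you change how the cut is distributed.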

4. Follow-up prompts

Continue the conversation with Claude to refine, expand, or explore further.

Click a button to redraw with a constraint

A proportional cut is rarely what you'd actually do, so this follow-up button holds one category fixed and spreads the gap across the others, showing you where the pressure really lands. Scenario A here is the lost-grant case.

Rerun Scenario A but hold fundraising at the current dollar amount. Show me where the extra cut goes and rewrite the one-liner.
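
To see roughly what a constraint like this does to the numbers, here is a small sketch, assuming the categories you don't hold fixed absorb the whole gap in proportion to their current size. That redistribution rule and the function name are assumptions for illustration; Claude or your finance team may spread the cut differently.

```python
# Current dollars: 60/25/15 of the $2.1M example budget.
CURRENT = {"programs": 1_260_000, "ops": 525_000, "fundraising": 315_000}


def cut_with_fixed(current, new_total, fixed):
    """Hypothetical helper: keep `fixed` categories at today's dollars.

    Assumption: the remaining categories share what is left in proportion
    to their current size.
    """
    held = sum(current[name] for name in fixed)
    if held > new_total:
        raise ValueError("fixed categories exceed the new total")
    flexible = sum(amount for name, amount in current.items() if name not in fixed)
    remaining = new_total - held
    return {
        name: amount if name in fixed else round(remaining * amount / flexible)
        for name, amount in current.items()
    }


# Grant lost: $2.1M - $400K = $1.7M.
proportional = cut_with_fixed(CURRENT, 1_700_000, fixed=set())
constrained = cut_with_fixed(CURRENT, 1_700_000, fixed={"fundraising"})

# Positive values are the extra cut relative to the proportional version.
extra_cut = {name: proportional[name] - constrained[name] for name in CURRENT}
print(constrained)
print(extra_cut)
```

On these assumptions, the $60K that fundraising no longer gives up lands as roughly $42K more from programs and $18K more from ops. Passing {"ops"} instead would model the "ops is mostly rent" case.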

Ask Claude to stretch one scenario across time

A one-time cut looks different from a taper, so asking Claude to redraw with a second year can change the read on what's survivable.

What if the grant doesn't drop all at once? Say we lose half in year one and the rest in year two. Redraw Scenario A across two years and tell me if that changes the read.
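
The taper in that prompt is easy to check by hand or with a few lines of code. This is a minimal sketch, assuming nothing else in the budget changes and no replacement funding arrives; the function name is hypothetical.

```python
BASE_TOTAL = 2_100_000  # current budget from the example
GRANT = 400_000         # the federal grant at risk


def taper(base_total, grant, loss_schedule):
    """Hypothetical helper: return (total, % drop from prior year) per year.

    `loss_schedule` lists the fraction of the grant lost in each year.
    Assumption: all other revenue stays flat.
    """
    years = []
    previous = base_total
    for fraction in loss_schedule:
        total = previous - round(grant * fraction)
        years.append((total, round(100 * (previous - total) / previous, 1)))
        previous = total
    return years


print(taper(BASE_TOTAL, GRANT, [1.0]))       # [(1700000, 19.0)]
print(taper(BASE_TOTAL, GRANT, [0.5, 0.5]))  # [(1900000, 9.5), (1700000, 10.5)]
```

Both paths end at $1.7M, but the taper turns one cut of about 19% into two cuts of about 10% and leaves $200K more to work with in year one.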

Ask Claude to write the board-ready version

The bars show you the shape, but what the board needs is a sentence, and Claude can translate each scenario into what you'd actually say.

For each of the three scenarios, write me the one sentence I'd say to the board. The real tradeoff, not the numbers.

5. Tricks, tips, and troubleshooting

How you word your prompt shapes what you get

Asking for scenarios "side by side" with a toggle "between dollars and percentages" is what gets you a comparison view rather than three separate charts. Adding the decision context (for example, "board call in an hour") tells Claude this is about seeing the shape fast, not building a model you'd hand to finance. The same approach works on any multi-scenario question, whether that's staffing plans, program expansion, or anything else where you're weighing a few futures and need to see which one hurts most.

Check the visual against your own understanding

The proportional cut Claude draws first is a starting point rather than a recommendation; you're the one who knows which categories have slack and which are mostly fixed costs. If Scenario A's one-liner doesn't match your sense of where the pain would land, tell Claude what you're seeing, and the next version will be closer to what you'd actually present.

What to do with the visual next

Hover over the chart for options to copy the three-bar comparison as an image for a board deck, or ask Claude to turn it into an artifact if you want to pull it up live in the meeting and click through scenarios with the board watching. You can also ask Claude for talking points, one sentence per scenario, so you walk in ready.

6. Ready to try for yourself?

Try it on the budget question you've been re-cutting in a spreadsheet. Type your rough split and the thing that might change, and let Claude show you the scenarios side by side. Hover over the chart for options to copy an image for the deck.