See what your campaign goal actually requires

Type a campaign goal and Claude draws the gift pyramid inline, tiered from the lead gift down, with each tier showing how many gifts you need and how many qualified prospects it realistically takes to close them. Drag the goal and the whole shape rebuilds. Use it when you want to know whether a campaign is feasible before you say yes to it.

15 min · Claude

1. Describe the task

Every development director has built a gift pyramid at some point, usually in a spreadsheet the week before a feasibility study. The tiers themselves are simple enough to fill in, but what the spreadsheet tends to hide is the prospect math sitting behind each tier. Closing three gifts at the $100K level means having nine to twelve qualified prospects at that level, and most mid-size organizations have four or five. That gap is the actual feasibility question, and it's the number that doesn't show up until someone forces it to.
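
The prospect math behind a single tier is small enough to write down. Here is a minimal sketch using the $100K numbers from this paragraph: multiply gifts by the prospect-to-gift ratio, then subtract the qualified prospects you already have. The function name prospect_gap and its parameters are hypothetical, chosen only for illustration.

```python
# Hypothetical helper for illustration, not part of any product or library.
def prospect_gap(gifts: int, ratio: int, pipeline: int) -> int:
    """Qualified prospects still missing for one tier (0 if already covered)."""
    return max(gifts * ratio - pipeline, 0)


# Three $100K gifts: a 3-to-1 ratio with five prospects is the best case,
# a 4-to-1 ratio with four prospects is the worst case.
best_case = prospect_gap(gifts=3, ratio=3, pipeline=5)
worst_case = prospect_gap(gifts=3, ratio=4, pipeline=4)
print(best_case, worst_case)  # prints: 4 8
```

Even in the best case, that tier is four qualified prospects short before anyone makes an ask.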

Here a development director is weighing a $2M capital campaign and wants to see what it would require before committing to a feasibility study. Claude draws the pyramid inline with the prospect math visible at every tier, and clicking any tier names the gap between what the campaign needs and what a typical organization of that size has in its pipeline.

We're thinking about a $2M capital campaign. Show me what the gift pyramid needs to look like, meaning how many donors at each tier and how many qualified prospects I'd realistically need behind each one. Let me drag the goal and watch the shape change, and flag the tiers where I'm probably thin.

2. Give Claude context

A goal number is enough to get the shape. Claude uses standard campaign math (roughly a third of the goal from the top one or two gifts, tapering down through five or six tiers, with a 3-to-1 or 4-to-1 prospect-to-gift ratio at each level) to fill in the rest. Asking Claude to "flag where I'm probably thin" is what gets you the prospect gap called out rather than just the gift counts.
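
To see why one number is enough, here is a rough sketch of that campaign math. It assumes a six-tier template where the top two gifts cover about a third of the goal. The specific percentages, gift counts, and per-tier ratios are illustrative assumptions, as are the names Tier and build_pyramid, and Claude's own tiers may differ.

```python
from typing import NamedTuple


class Tier(NamedTuple):
    gift_size: int  # dollars per gift at this level
    gifts: int      # gifts the campaign needs to close
    prospects: int  # qualified prospects behind those gifts


# Assumed template: (gift size in basis points of the goal, gift count, ratio).
# Size times count sums to 10,000 basis points, i.e. 100% of the goal.
TEMPLATE = [
    (2000, 1, 4),
    (1250, 1, 4),
    (500, 4, 4),
    (250, 8, 3),
    (125, 12, 3),
    (50, 25, 3),
]


def build_pyramid(goal: int) -> list[Tier]:
    """Hypothetical helper: scale the template to a campaign goal in dollars."""
    return [
        Tier(goal * bps // 10_000, gifts, gifts * ratio)
        for bps, gifts, ratio in TEMPLATE
    ]


pyramid = build_pyramid(2_000_000)
for tier in pyramid:
    print(f"${tier.gift_size:>8,}  gifts={tier.gifts:<3} prospects={tier.prospects}")

print(sum(t.gifts for t in pyramid), sum(t.prospects for t in pyramid))  # prints: 51 159
```

In this simplified version, raising the goal keeps the counts fixed and raises every gift size. That is still enough to open a gap, because fewer of your prospects qualify at the higher level.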

Required context

Nothing to upload. Type the numbers directly in your prompt.

3. What Claude creates

Claude draws a tiered pyramid with each tier showing three numbers: the gift range, the number of gifts the campaign needs at that level, and the number of qualified prospects it realistically takes to close them. A slider above the pyramid lets you drag the goal and watch every tier rebuild. Click any tier and a short note compares the prospect requirement against a typical pipeline, which is where the feasibility question lives.

[Image: Claude's response with an interactive gift pyramid for a $2M campaign. It shows a draggable campaign-goal slider; summary cards for total gifts needed (94), qualified prospects (288), and thin tiers (2); and a seven-tier table starting at a $200K lead gift, listing gifts, prospects, ratio, and a Thin or Watch status on the top four tiers. Notes explain why the $200K and $140K tiers are flagged Thin.]
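
One plausible way to produce a Thin or Watch flag is to compare prospects on hand to prospects needed. This is a sketch under assumptions, not how Claude necessarily decides: the 50% and 100% coverage cutoffs, the OK label, the sample tiers, and the name tier_status are all hypothetical.

```python
# Assumed cutoffs: under half covered is Thin, partly covered is Watch.
THIN_BELOW = 0.5
WATCH_BELOW = 1.0


def tier_status(needed: int, on_hand: int) -> str:
    """Hypothetical helper: label a tier by how much of its requirement is covered."""
    coverage = on_hand / needed
    if coverage < THIN_BELOW:
        return "Thin"
    if coverage < WATCH_BELOW:
        return "Watch"
    return "OK"


# Made-up tiers: name -> (prospects needed, prospects on hand).
tiers = {"top": (12, 4), "middle": (9, 5), "base": (30, 35)}
statuses = {name: tier_status(*counts) for name, counts in tiers.items()}
thin_count = sum(status == "Thin" for status in statuses.values())

print(statuses)    # prints: {'top': 'Thin', 'middle': 'Watch', 'base': 'OK'}
print(thin_count)  # prints: 1
```

Using coverage rather than a raw count keeps the flag comparable across tiers: being five prospects short matters far more when you need nine than when you need ninety.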

4. Follow-up prompts

Continue the conversation with Claude to refine, expand, or explore further.

Click a tier to see the gap

Click any tier and Claude compares the prospect requirement against a typical pipeline for an organization your size, naming the gap and the two or three ways campaigns usually close it.

Focus on the $100K to $250K tier. How many qualified prospects do I realistically need, how many does a typical org my size have at that level, and what do campaigns usually do when the gap is that big?

Ask Claude to redraw with a constraint

The top of the pyramid carries most of the weight, so telling Claude your lead gift is capped changes everything below it.

Redraw this assuming our lead gift tops out at $250K. What does that do to the rest of the pyramid, and where does the pressure move?
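
To get a feel for where the pressure moves, here is a minimal sketch that asks what each lower tier would need if it absorbed the whole shortfall on its own. The $250K cap comes from the prompt; the $400K planned lead gift, the lower tier sizes and ratios, and the name absorb_shortfall are assumptions for illustration.

```python
import math


def absorb_shortfall(planned_lead: int, cap: int, gift_size: int, ratio: int) -> tuple[int, int]:
    """Hypothetical helper: extra (gifts, prospects) if one tier covers the capped amount."""
    shortfall = max(planned_lead - cap, 0)  # a cap above the plan changes nothing
    extra_gifts = math.ceil(shortfall / gift_size)  # round up: partial gifts don't exist
    return extra_gifts, extra_gifts * ratio


# Assumed lower tiers: (gift size in dollars, prospect-to-gift ratio).
lower_tiers = [(100_000, 4), (50_000, 3), (25_000, 3), (10_000, 3)]
extra = {
    size: absorb_shortfall(planned_lead=400_000, cap=250_000, gift_size=size, ratio=ratio)
    for size, ratio in lower_tiers
}
print(extra)
# prints: {100000: (2, 8), 50000: (3, 9), 25000: (6, 18), 10000: (15, 45)}
```

Under these assumptions, the same $150K hole costs 8 more prospects at the $100K level or 45 more at the $10K level. A real redraw would likely spread it across several tiers.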

Ask Claude to turn the pyramid into a cultivation timeline

A gift pyramid is a snapshot, but feasibility also depends on time. Claude can stretch each tier across the months it typically takes to cultivate those prospects and close their gifts.

For each tier, give me a rough cultivation timeline, meaning how long from first real conversation to close, and lay it out so I can see whether an 18-month campaign is realistic given where our pipeline actually is today.
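
The 18-month check can be roughed out as time to fill the pipeline plus time to cultivate. This sketch assumes tiers run in parallel, new prospects are qualified one after another, and the last one found still needs a full cultivation cycle. Every gap and duration here is a made-up placeholder, and months_to_close is a hypothetical name, so swap in your own figures.

```python
CAMPAIGN_MONTHS = 18  # from the prompt


def months_to_close(gap: int, months_per_new_prospect: int, cultivation_months: int) -> int:
    """Hypothetical helper: months to fill the gap, then cultivate the last prospect found."""
    return gap * months_per_new_prospect + cultivation_months


# Placeholder inputs: tier -> (prospect gap, months per new prospect, cultivation months).
tiers = {
    "lead": (3, 2, 15),
    "$100K": (8, 1, 9),
    "$25K": (0, 1, 4),
}
timeline = {name: months_to_close(*inputs) for name, inputs in tiers.items()}
too_slow = [name for name, months in timeline.items() if months > CAMPAIGN_MONTHS]

print(timeline)  # prints: {'lead': 21, '$100K': 17, '$25K': 4}
print(too_slow)  # prints: ['lead']
```

Because the tiers overlap, the slowest one sets the campaign length. With these placeholders the lead tier runs three months past the window even though it has a smaller gap than the $100K tier.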

5. Tricks, tips, and troubleshooting

How you word your prompt shapes what you get

Asking for "qualified prospects I'd realistically need" is what surfaces the 3-to-1 math alongside the gift counts. A plainer "show me a gift pyramid" tends to produce the tiers without the pipeline reality check, which leaves you with the spreadsheet you already know how to build. "Flag where I'm thin" tells Claude to compare the requirements against a typical pipeline instead of only stating them.

Check the visual against your own understanding

The prospect ratios Claude uses are sector rules of thumb, and your actual close rate might be better or worse. If you've run a campaign before and know your top tier closes about one gift for every two qualified prospects (2-to-1), tell Claude and the prospect counts will drop accordingly. The pyramid is a stress test, not a verdict on whether to launch.
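
A ratio is just the inverse of a close rate, so you can sanity-check the counts yourself. This minimal sketch compares the rule-of-thumb ratios with a rate taken from a past campaign; the 5-of-11 history and the name prospects_needed are hypothetical.

```python
import math
from fractions import Fraction


def prospects_needed(gifts: int, close_rate: Fraction) -> int:
    """Hypothetical helper: prospects required at a given close rate, rounded up."""
    return math.ceil(gifts / close_rate)


# Three top-tier gifts at 4-to-1, 3-to-1, and 2-to-1.
by_ratio = {ratio: prospects_needed(3, Fraction(1, ratio)) for ratio in (4, 3, 2)}
print(by_ratio)  # prints: {4: 12, 3: 9, 2: 6}

# Assumed history: a past campaign closed 5 gifts from 11 qualified prospects.
from_history = prospects_needed(3, Fraction(5, 11))
print(from_history)  # prints: 7
```

A close rate drawn from a handful of past asks can swing a lot, so it is worth looking at both your own number and the rule of thumb.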

What to do with the visual next

Hover over the pyramid for options to copy it as an image for a board or campaign committee deck. Ask Claude to turn it into an artifact if you want to bring it into a feasibility conversation live and drag the goal while stakeholders watch the prospect requirements move. You can also ask Claude to write the feasibility memo version, turning each tier's gap into a paragraph you'd hand to a consultant or board chair.

6. Ready to try for yourself?

Try it on the campaign number someone floated in a board meeting. Type the goal and let Claude show you what it actually requires at every tier, then click into the ones where you suspect you're thin.