See your theory of change in chat with Claude

Describe your program and Claude draws the causal chain inline, inputs through impact, with every arrow clickable to show the assumption behind it. For when you know what you do but have never drawn why it works.

15 min · Claude

1. Describe the task

Most nonprofits have a theory of change somewhere, either implicit in how the team talks about the work or drawn up once for a funder and rarely revisited. The boxes in a logic model are usually easy to fill in. The arrows between those boxes are harder, and they are where programs tend to fall apart, because each arrow rests on assumptions that rarely get written down. Claude can draw the whole chain inline as you describe your program and make every arrow clickable, so you can see what each link is actually assuming. Clicking through them is often the first time those assumptions get stated plainly.

Here a program officer runs a youth mentoring program and wants to see where the logic might be thin before the next evaluation conversation. Claude draws the chain from inputs to graduation rates, and clicking any arrow surfaces what has to be true for that step to hold.

I run a youth mentoring program. We pair high schoolers with adult mentors for weekly meetings over a year, and the goal is higher graduation rates. Show me our theory of change, and I want to be able to click the arrows between boxes to see what assumption each one is riding on. Where are the weak links?

2. Give Claude context

No files are needed for this. A sentence or two about who you serve, what you do, and what outcome you're aiming for is enough for Claude to fill in the causal logic that connects them. Asking "where are the weak links" in the prompt tells Claude to focus on the arrows rather than just drawing boxes.

Required context

Nothing to upload.

Optional context

If you have a formal logic model or a paragraph from a grant narrative handy, paste it so the chain gets built from your framing rather than a generic one. That said, starting vague often surfaces assumptions you didn't realize you were making.

3. What Claude creates

Claude draws your program's causal chain as connected boxes running from inputs through outcomes to impact, with every arrow between them clickable. The boxes will look familiar, since they follow the standard logic model categories, but the arrows carry the reasoning. Click one and a short note appears naming the assumption that link depends on, often an assumption you have never seen written down.

[Image: Claude's interactive theory-of-change diagram. Connected boxes run from inputs through outcomes to impact: program inputs, consistent meetings, trusting relationship, engagement and belief, navigating obstacles, future orientation, on-track behavior, and graduation. Color-coded arrows join the boxes, with amber marking links that rest on assumption more than data. The diagram includes a legend for weak assumption versus stronger evidence, a note to click any arrow to see its underlying assumption, and follow-up buttons asking what would break a link and what should be measured.]
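
If it helps to see the structure without the visual, here is a minimal sketch of the same idea: boxes in order, and one assumption attached to each arrow. This is not how Claude builds the diagram. The box names come from the diagram, but the straight-line ordering, the assumption wording, the evidence flags, and the names Arrow and weak_links are all hypothetical.

```python
from dataclasses import dataclass


@dataclass(frozen=True)
class Arrow:  # hypothetical name for one link in the chain
    source: str
    target: str
    assumption: str
    has_evidence: bool  # False plays the role of an amber arrow


# Box names from the diagram; treating them as one straight line is an assumption.
BOXES = [
    "program inputs", "consistent meetings", "trusting relationship",
    "engagement and belief", "navigating obstacles", "future orientation",
    "on-track behavior", "graduation",
]

# Hypothetical assumptions and evidence flags, one per arrow, for illustration only.
LINKS = [
    ("Mentors and students can keep a weekly slot", True),
    ("Time together turns into trust", False),
    ("Trust in a mentor carries over to school", False),
    ("Engaged students ask for help when stuck", True),
    ("Solving problems now builds longer-term goals", False),
    ("Goals change day-to-day attendance and coursework", False),
    ("Staying on track is enough to graduate", True),
]

# Pair each box with the next one and attach that arrow's assumption.
chain = [
    Arrow(src, dst, assumption, evidence)
    for src, dst, (assumption, evidence) in zip(BOXES, BOXES[1:], LINKS)
]


def weak_links(arrows):
    """Return the arrows that rest on assumption more than data."""
    return [a for a in arrows if not a.has_evidence]


for arrow in weak_links(chain):
    print(f"{arrow.source} -> {arrow.target}: {arrow.assumption}")
```

The assumption lives on the arrow rather than on either box, which is why a list of boxes alone cannot show you where the logic is thin.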

4. Follow up prompts

Continue the conversation with Claude to refine, expand, or explore further.

Ask Claude to expand on one arrow

Click any arrow and Claude expands on what's underneath it, naming the assumption, the things that typically break it, and what early signal would tell you whether it's holding.

Focus on the link between contact hours and stronger school connection. What would have to be true for that to hold, and what would the early warning signs be if it isn't?

Ask Claude to redraw with one thing added

Describe a change to the program and Claude redraws the chain with the new component slotted in, surfacing the assumptions you've just introduced alongside the ones you already had.

Redraw this with a family engagement component added alongside the mentoring. What new assumptions does that introduce, and does it change any of the existing arrows?
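
One way to picture what that prompt asks for is a comparison of the chain before and after the change: which arrows are new, and which existing arrows now rest on a different assumption. The sketch below assumes each arrow is a (source, target) pair mapped to its assumption. The assumption wording, the placement of family engagement, and the name compare_chains are hypothetical.

```python
def compare_chains(before, after):  # hypothetical helper
    """Return (new arrows, existing arrows whose assumption changed)."""
    added = sorted(set(after) - set(before))
    changed = sorted(
        arrow for arrow in set(before) & set(after)
        if before[arrow] != after[arrow]
    )
    return added, changed


# Hypothetical slice of the original chain.
before = {
    ("program inputs", "consistent meetings"): "Students can keep a weekly slot",
    ("consistent meetings", "trusting relationship"): "Time together builds trust",
}

# Hypothetical redraw with a family engagement component slotted in.
after = {
    ("program inputs", "consistent meetings"): "Staff can run both components well",
    ("consistent meetings", "trusting relationship"): "Time together builds trust",
    ("program inputs", "family engagement"): "Families have time to take part",
    ("family engagement", "consistent meetings"): "Families encourage attendance",
}

added, changed = compare_chains(before, after)
print("New arrows:", added)
print("Changed arrows:", changed)
```

The changed list is the easy one to overlook: a new component can alter what an old arrow depends on even when both of its boxes stay the same.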

Ask Claude what to measure

Claude takes the assumptions it flagged as shakiest and proposes one concrete thing to track for each, turning the theory of change into a data plan you can bring to an evaluation conversation.

For each of the arrows you flagged as weak, give me one thing I could measure this year to know whether the assumption is holding.
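
The data plan that comes out of this can be as small as one row per weak arrow. Here is a minimal sketch, assuming you keep the plan as a CSV file and want any arrow without a measure to stand out. The choice of weak arrows, the measures, and the name build_plan are hypothetical.

```python
import csv
import io


def build_plan(weak_arrows, measures):  # hypothetical helper
    """Return CSV text with one measure per weak arrow, marking any gaps."""
    buffer = io.StringIO()
    writer = csv.writer(buffer, lineterminator="\n")
    writer.writerow(["from", "to", "measure"])
    for source, target in weak_arrows:
        # Arrows with no measure yet get a visible placeholder.
        measure = measures.get((source, target), "NOT YET CHOSEN")
        writer.writerow([source, target, measure])
    return buffer.getvalue()


# Hypothetical weak arrows and measures, for illustration only.
weak_arrows = [
    ("consistent meetings", "trusting relationship"),
    ("future orientation", "on-track behavior"),
]
measures = {
    ("consistent meetings", "trusting relationship"): "Mid-year student survey on trust",
}

plan = build_plan(weak_arrows, measures)
print(plan)
```

Looping over the weak arrows rather than the measures keeps an untracked assumption in the plan instead of letting it drop out.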

5. Tricks, tips, and troubleshooting

How you word your prompt shapes what you get

Asking "where are the weak links" is what gets you clickable arrows with assumptions under them rather than just a static diagram. A plain "draw my theory of change" tends to produce the boxes without the stress test. The same phrasing works on any chain of cause and effect, whether that's a policy argument, a product strategy, or any other plan whose steps sound right but haven't been tested.

Check the visual against your own understanding

The assumptions Claude surfaces are a reading of your program, not a verdict. If Claude marks an arrow weak that you've got solid data on, that's useful confirmation. If Claude marks strong an arrow you've been privately worried about, it's worth telling Claude what you've seen so the note under that arrow can be rewritten around your evidence.

What to do with the visual next

Hover over the chain for options to copy it as an image for a slide, or ask Claude to turn it into an artifact if you want to reopen it later and click through again. You can also ask Claude to write the narrative version, which turns the boxes and arrows into paragraphs and gives you a starting draft for the logic model section of your next proposal.

6. Ready to try for yourself?

Try it on the program you run but have never drawn. Describe it in a sentence or two and let Claude show you which arrows are carrying the most weight. Hover over the chain for options to copy an image, or ask Claude to turn it into an artifact.