Size a market using your research

With Cowork, ask Claude a market question and get back an analysis with professional deliverables. Claude does the research and calculations, then produces a PowerPoint presentation, an Excel workbook with detailed methodology, and a Markdown source document with citations.

15 min · Claude Cowork

1. Describe the task

In Cowork, Claude runs market sizing end to end: research, analysis, and formatted deliverables. Give it existing research or company data as a starting point, or let it work from scratch.

Describe the market you're sizing and specify your outputs, such as a presentation, an Excel workbook, and a source document with citations. Claude handles the methodology and saves the finished files to your computer. For example:

I need a market sizing analysis for the enterprise project management software space in North America.

Include TAM/SAM/SOM calculations with your methodology, key market drivers and growth projections, competitive landscape overview, and investment implications.

Output as:

  • Executive PowerPoint (10-12 slides)
  • Excel workbook with detailed calculations
  • Markdown source document with all citations

Source all claims.

2. Give Claude context

Cowork is a workspace in Claude. It's available in the Claude Desktop app and, with remote sessions (check availability for your plan), on web and mobile. When you start a task from the Claude Desktop app, Claude reaches your local files through the app while it's open, and the files it uses are processed on Anthropic's servers. Claude saves deliverables to your computer the same way. The more context you provide, the more targeted the analysis.

What to expect: After your initial prompt in Cowork, Claude may ask you about market focus, geographic scope, time horizon, and existing assumptions. It then builds a plan you can review in the sidebar. These steps help it produce a more targeted, finished analysis with less back-and-forth.

Required context

To get started:

  • Download Claude Desktop and start a Cowork session
  • Select "Work in a folder" in the chat bar to give Cowork access to your existing research, company data, or templates
  • Optionally, use the + button to add individual files

3. What Claude creates

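Claude researches the market, applies the TAM/SAM/SOM framework (total addressable market, serviceable addressable market, and serviceable obtainable market), and generates three coordinated deliverables. A sample response: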

I'll research the North American enterprise project management software market.

Done. I've created three files:

1. Enterprise_PM_Market_Sizing.pptx

  • TAM: $12.4B (2024), growing 11.2% annually
  • SAM: $4.8B (enterprise segment)
  • SOM: $720M

2. PM_Market_Calculations.xlsx

  • All calculations with methodology

3. Market_Sizing_Sources.md

  • All data points cited
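
Headline numbers like these are easier to review once you see the ratios they imply. Here is a minimal sketch that takes the sample TAM, SAM, SOM, and growth rate as given, derives each layer's share of the one above it, and compounds the TAM forward. It assumes all three figures are for 2024 and that growth stays constant. The five-year horizon and the `project` helper are hypothetical, and this is not the methodology inside Claude's workbook.

```python
# Figures from the sample response, in millions of USD.
# Assumption: SAM and SOM are also 2024 figures.
TAM = 12_400
SAM = 4_800
SOM = 720
GROWTH = 0.112  # 11.2% annual TAM growth


def project(value: float, rate: float, years: int) -> float:
    """Hypothetical helper: compound a value at a constant annual rate."""
    return value * (1 + rate) ** years


# Each layer of the funnel as a share of the layer above it.
sam_share = SAM / TAM
som_share = SOM / SAM

# Assumption: a five-year horizon with constant growth.
tam_2029 = project(TAM, GROWTH, 5)

print(f"SAM / TAM: {sam_share:.1%}")         # SAM / TAM: 38.7%
print(f"SOM / SAM: {som_share:.1%}")         # SOM / SAM: 15.0%
print(f"TAM 2029: ${tam_2029 / 1000:.1f}B")  # TAM 2029: $21.1B
```

The implied 15% capture of the SAM is the kind of assumption worth tracing back to the workbook and the source document before you present it.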

4. Follow-up prompts

Continue the conversation with Claude to refine, expand, or explore further.

Drill into a specific segment

Go deeper on the most attractive part of the market. Focus the research on a particular vertical, company size, or geographic sub-market.

"Drill into the mid-market segment (100-500 employees). What's the specific opportunity there and who's winning that space?"

Build a sensitivity model

Make the calculations interactive. Create an Excel model where you can adjust key assumptions and see how the market size changes.

"Turn the Excel into a sensitivity model. Let me adjust the growth rate, market penetration, and competitive capture assumptions to see different scenarios."
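
The logic behind such a model can be sketched as a one-at-a-time sensitivity analysis: hold every assumption at its base value, move one to a low and then a high case, and measure the swing in SOM. This sketch assumes market penetration means SAM as a share of TAM and competitive capture means SOM as a share of SAM, with base values taken from the sample figures. The low/high ranges, the three-year horizon, and the function names are hypothetical.

```python
TAM = 12_400  # sample 2024 TAM, in millions of USD
YEARS = 3     # hypothetical horizon

# Base case implied by the sample figures.
# Assumption: penetration = SAM / TAM, capture = SOM / SAM.
BASE = {"growth": 0.112, "penetration": 4_800 / 12_400, "capture": 0.15}

# Hypothetical low/high cases; replace them with your own.
RANGES = {
    "growth": (0.08, 0.14),
    "penetration": (0.30, 0.45),
    "capture": (0.10, 0.20),
}


def som(growth: float, penetration: float, capture: float) -> float:
    """Projected SOM after YEARS of constant TAM growth."""
    return TAM * (1 + growth) ** YEARS * penetration * capture


def swings() -> list[tuple[str, float, float]]:
    """Vary one assumption at a time; sort by largest SOM swing first."""
    rows = []
    for name, (low, high) in RANGES.items():
        rows.append((name, som(**{**BASE, name: low}), som(**{**BASE, name: high})))
    return sorted(rows, key=lambda row: row[2] - row[1], reverse=True)


print(f"Base SOM: ${som(**BASE):,.0f}M")
for name, low_som, high_som in swings():
    print(f"{name:<12} ${low_som:,.0f}M to ${high_som:,.0f}M")
```

With these placeholder ranges, capture moves the result most and growth moves it least. The ranking depends on the ranges you choose, so it's worth sourcing them as carefully as the base case.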

Generate competitor profiles

Research the competitive landscape in detail. Pull together profiles on the key players with recent moves, positioning, and market share estimates.

"Create detailed competitor profiles for the top 5 players. Include recent product launches, funding, reported revenue if available, and positioning."

5. Tricks, tips, and troubleshooting

Start another task while this one runs

Cowork handles the full research and formatting loop, so you can open a new session from the sidebar for other work. A grey dot appears in the sidebar when the running task needs your attention.

Review the plan before it runs

Cowork builds a research plan that you can see in the sidebar. Check that the plan covers the right segments, geographies, and frameworks before Claude starts pulling data.

Triangulate estimates

Cross-check bottom-up calculations against the top-down figures in analyst reports. Claude surfaces the data; you decide what it means.
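
A minimal sketch of that cross-check: build a bottom-up estimate as accounts × seats × annual price per seat, then flag any analyst figure it differs from by more than a chosen tolerance. Every segment, count, price, report name, and report figure here is a made-up placeholder rather than market data, and the 20% tolerance is an arbitrary choice.

```python
# Hypothetical segments: (accounts, seats per account, USD per seat per year).
SEGMENTS = {
    "500-4,999 employees": (20_000, 300, 300),
    "5,000+ employees": (2_500, 3_000, 350),
}

# Hypothetical top-down estimates, in millions of USD.
ANALYST_ESTIMATES = {"Report A": 4_800, "Report B": 6_200}

TOLERANCE = 0.20  # assumption: flag gaps larger than 20%


def bottom_up(segments: dict[str, tuple[int, int, int]]) -> float:
    """Sum annual spend across segments, in millions of USD."""
    total = sum(accounts * seats * price for accounts, seats, price in segments.values())
    return total / 1_000_000


def relative_gap(estimate: float, reference: float) -> float:
    """Signed gap of the estimate relative to the reference figure."""
    return (estimate - reference) / reference


estimate = bottom_up(SEGMENTS)
flagged = []
for report, figure in ANALYST_ESTIMATES.items():
    gap = relative_gap(estimate, figure)
    if abs(gap) > TOLERANCE:
        flagged.append(report)
    print(f"{report}: bottom-up differs by {gap:+.1%}")

print("Review:", flagged)  # Review: ['Report B']
```

A flagged gap doesn't tell you which number is wrong. Compare how each source defines the segment, geography, and base year before adjusting either estimate.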

6. Ready to try for yourself?

Give Cowork a market sizing question. Come back to a deck, a model, and sourced documentation ready to present.