Source insights from your tools to build a deck

Claude chases leads across scattered sources, surfaces what no single source shows on its own, and builds a presentation around the through-line.

15 min · Claude Cowork

1. Describe the task

Claude follows leads across your connected tools without needing direction at each step. Give it a starting point and it pulls search terms from what it finds, traces people to their updates and updates to the data they reference, and reconciles sources that disagree. By the time it builds the deck, it's working from evidence it gathered and cross-referenced itself.

State the decision the deck has to support, lay out the path Claude should follow through your tools, and spell out the deliverables you expect back. The prompt below does all three: it anchors on the consolidation question, names the tracker to start from and the trail to follow outward, and asks for the deck, the appendix, and the brief by name.

I’m prepping for board meeting Friday. Q3 was the quarter where everything happened at once: we shipped the platform consolidation, closed the Apex partnership, and lost two enterprise accounts.

Start with the Q3 project tracker in my local files; it has the key people, channels, and documents. Follow each person across their channels, emails, and the documents they reference. Check the numbers you find against the live sources: the finance report on Drive and the Looker dashboard probably won’t agree on revenue. Figure out which is current, and grab the latest NPS from Delighted while you’re at it.

The board needs to understand whether the consolidation bet is paying off despite the churn. Create a PowerPoint deck (12–15 slides) with speaker notes, an Excel data appendix, and a two-page Word brief. Make an argument, not a summary.

2. Give Claude context

In Claude Desktop, give Claude access to your local files. Then point it at a Slack channel, a Drive folder, or an email thread as a starting point.

Connect Slack and Google Drive through connectors. Claude in Chrome reads current numbers from live dashboards like Looker and Delighted.

What Claude gives you back is mostly determined by what you let it read. One more connected source usually improves the deck more than another rewrite of the prompt, so spend your setup time on access to the channels where the quarter was discussed, the folder with the finance report, and the dashboards you want checked.

Required context

  • Claude Desktop with access to local files
  • At least one connected source: Slack, Google Drive, or email
  • Claude in Chrome for the dashboard checks the example prompt asks for

Optional context

  • Previous quarter’s board deck (for continuity and comparison)

3. What Claude creates

Claude works outward from the starting point you give it, pulls context from each source it finds, and saves three files locally: a presentation with narrative structure, a supporting data appendix, and an executive pre-read. Through Claude in Chrome, it opens the dashboards you named in new browser tabs and pulls the live numbers directly.

Here’s what I found and how I pieced it together:

I started with the Q3 project tracker, which pointed me to #platform-consolidation on Slack. The kickoff thread from July identified the core team: @maria (engineering), @james (partnerships), and @priya (customer success). From there:

  • @maria’s weekly updates in #engineering-updates gave me the velocity metrics and the 22% cost reduction from consolidation.
  • @james’s messages in #partnerships led me to the Apex term sheet in your local files and the close date (September 28).
  • @priya flagged the two enterprise losses in #customer-success. I found the full churn details in a CSV on your desktop and the related email thread where both customers cited migration friction.
  • The finance team’s Q3 report on Drive shows $4.2M revenue, but I pulled the Looker dashboard via Chrome and it shows $4.6M — the difference is the Apex revenue that closed after the report was finalized. I used $4.6M and noted the discrepancy in the appendix.
  • Current NPS from Delighted (via Chrome): 47, down from 52 last quarter. The drop tracks with the two enterprise losses.

The quarter’s argument in one sentence: The platform consolidation cut engineering costs 22% and landed the Apex partnership, but migration friction cost you two enterprise accounts — and the retention data shows that’s a fixable execution problem, not a product problem.

I’ve saved three files:

  1. Q3 Board Presentation (q3-board-deck.pptx): 14 slides with speaker notes and anticipated board questions.
  2. Data Appendix (q3-data-appendix.xlsx): Six tabs covering revenue reconciliation, customer retention, NPS trends, engineering velocity, pipeline, and Apex partnership economics.
  3. Executive Brief (q3-executive-brief.docx): Two-page pre-read framing the consolidation bet and what the churn data actually shows.
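
The revenue call in that sample response comes down to a small piece of arithmetic you can rerun yourself. This is a minimal sketch, not how Claude does it: the $4.2M and $4.6M figures come from the example, while the reconcile helper is hypothetical and the $0.4M Apex amount is an assumption inferred from the gap between them.

```python
from decimal import Decimal


def reconcile(report, dashboard, late_items):
    """Hypothetical helper: return (gap, unexplained) between two revenue figures."""
    gap = dashboard - report
    # Subtract revenue that closed after the report was finalized.
    unexplained = gap - sum(late_items.values(), Decimal("0"))
    return gap, unexplained


report = Decimal("4.2")     # finance report on Drive, in $M
dashboard = Decimal("4.6")  # Looker dashboard, in $M
# Assumption: $0.4M is inferred from the gap, not read from the term sheet.
late_items = {"Apex": Decimal("0.4")}

gap, unexplained = reconcile(report, dashboard, late_items)
print(f"gap ${gap}M, unexplained ${unexplained}M")  # gap $0.4M, unexplained $0.0M
```

The check only means something if the Apex amount comes from an independent source such as the term sheet. Any nonzero remainder suggests the late close doesn't account for the whole difference.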

4. Follow-up prompts

Treat the first deck as a draft you can steer. Each follow-up below pushes on something the first pass produced: the slide count, the framing each board member needs, and the weak points in the argument.

Tighten the deck before you rehearse

Fourteen slides is more deck than most board slots hold. Cutting is easier when the appendix can absorb the detail.

Cut the deck to ten slides without losing the argument. Fold the engineering velocity detail into the appendix, merge the churn slides, and keep the revenue reconciliation slide intact. Update the speaker notes to match.

Pre-brief each board member on what matters to them

Claude already knows the quarter’s full context. Use that to draft targeted pre-reads before the meeting.

Draft a Slack message for each board member based on what they’ll care about most. The CFO gets the revenue reconciliation and Apex economics. The product lead gets the consolidation impact and engineering velocity. The customer advocate gets the churn story and the NPS data. Personalize each one — don’t just cut the same deck three ways.

Stress-test the narrative before you present it

The hardest board questions come from the data you glossed over. Claude has read every source behind the deck, so it can point to where the argument is weakest.

You’ve seen all the raw data. Play devil’s advocate — what are the three toughest questions the board could ask about this quarter, and where is our narrative weakest? Then update the speaker notes with how to handle each one, citing specific data points from the appendix.

5. Tricks, tips, and troubleshooting

Point Claude at a starting resource and tell it to follow what it finds

Claude can pull search terms from what it reads, so a document that names people, channels, and files gives it more threads to follow across your tools. A project tracker or kickoff doc works well. Once you've connected the tools you'd like Claude to access, tell it to work outward: "Follow each person across their channels, emails, and the documents they reference. Check data against other sources." It can sustain that work across as many steps as the task requires.
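
One way to picture why the starting document matters is as a breadth-first walk over a graph of leads. This is an analogy, not a description of how Claude works internally. The people, channels, and files come from the Q3 example; the links table, the follow_leads function, and the max_steps limit are hypothetical.

```python
from collections import deque


def follow_leads(start, links, max_steps=50):
    """Hypothetical model: visit each source reachable from start once, nearest first."""
    queue, seen, visited = deque([start]), {start}, []
    while queue and len(visited) < max_steps:
        source = queue.popleft()
        visited.append(source)
        for lead in links.get(source, []):
            if lead not in seen:  # skip sources already queued or read
                seen.add(lead)
                queue.append(lead)
    return visited


# Assumption: a simplified map of which source points to which in the Q3 example.
links = {
    "Q3 project tracker": ["#platform-consolidation"],
    "#platform-consolidation": ["@maria", "@james", "@priya"],
    "@maria": ["#engineering-updates"],
    "@james": ["#partnerships"],
    "@priya": ["#customer-success"],
    "#partnerships": ["Apex term sheet"],
    "#customer-success": ["churn CSV", "churn email thread"],
}

print(len(follow_leads("Q3 project tracker", links)))  # 11
print(len(follow_leads("@maria", links)))              # 2
```

In this toy map, starting from the tracker reaches every source, while starting from one person's updates never gets to the term sheet or the churn data.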

Check the reconciled numbers before the board does

When sources disagree, Claude chooses a figure and notes the discrepancy in the appendix. Before the deck leaves your desk, open the revenue reconciliation tab, confirm the chosen figure matches the system you treat as the source of truth, and spot-check the slide that cites it.
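
To find every slide that needs a spot-check, you can search the deck for a figure directly, since a .pptx file is a ZIP archive of XML parts. The sketch below assumes the usual ppt/slides/slideN.xml layout and that the figure appears as slide text in exactly the form you search for; the slides_citing function is hypothetical.

```python
import re
import xml.etree.ElementTree as ET
import zipfile

# DrawingML namespace used for paragraphs (a:p) and their text (a:t).
A = "{http://schemas.openxmlformats.org/drawingml/2006/main}"


def slides_citing(pptx, figure):
    """Hypothetical helper: return slide file numbers whose text contains figure."""
    hits = []
    with zipfile.ZipFile(pptx) as deck:
        for name in deck.namelist():
            # Assumption: slides are stored as ppt/slides/slideN.xml.
            match = re.fullmatch(r"ppt/slides/slide(\d+)\.xml", name)
            if not match:
                continue
            root = ET.fromstring(deck.read(name))
            for para in root.iter(A + "p"):
                # Join the pieces, since one figure can be split across text runs.
                text = "".join(t.text or "" for t in para.iter(A + "t"))
                if figure in text:
                    hits.append(int(match.group(1)))
                    break
    return sorted(hits)
```

Calling slides_citing("q3-board-deck.pptx", "$4.6M") lists the slides to review, and the same call with "$4.2M" shows where the older figure still appears. The numbers come from file names, which may not match display order, and the search skips speaker notes, charts, and images.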

Give it last quarter’s deck

Drop the previous board deck in with your local files. Claude picks up the structure the board has already seen and keeps the metrics comparable quarter over quarter.

6. Ready to try for yourself?

Point Claude at your quarter.