SOX & controls documentation

Process narrative, risk and control matrix (RCM), and flowchart, drafted from your walkthrough notes.

10 min · Finance · Claude Cowork

Set up

Try a plugin

The Finance plugin ships with /sox-testing and other close and compliance skills as a starting point, already structured to list the controls to test and build testing workpapers. If your admin manages plugins and it's not available yet, skip this step. The prompt below works without it.

Finance: Streamline finance and accounting workflows, from journal entries and reconciliation to financial statements and variance analysis. Speed up audit prep and month-end close, and keep your books clean.
/sox-testing: Generate SOX sample selections, testing workpapers, and control assessments.

Connect your tools

Claude is more powerful when it works directly with your systems. You control permissions and access. Learn about tool access.

Add a connector for each tool you want Claude to use.

Set your working folder

Drag the files you'll use (your walkthrough notes, prior-year narrative, the RCM template, system screenshots) into one folder on your machine, then give Claude access to it in the Claude desktop app. Claude reads from it and writes the narrative, matrix, and flowchart back to it. If you'll document several processes this cycle, create a project from the parent Controls folder so the template and house style stay attached.

Controls / Order-to-Cash
walkthrough-notes-OTC.docx      Aug 21, 2026    38 KB
RCM-template.xlsx               Jan 12, 2026    24 KB
prior-year-narrative-OTC.pdf    Mar 9, 2025     312 KB
system-screenshots/             Aug 21, 2026    6 items

In Cowork's chat bar: Controls / Order-to-Cash

The prompt

Copy this into Claude

Here's how this process runs. Write the process narrative in our standard format, build the risk and control matrix mapping each risk to its control, owner, and frequency, and draw the flowchart. Flag any step where a control looks missing or a segregation of duties issue shows up.

Working folder: Controls / Order-to-Cash

Why this works

Prompt

Start from the current state. "Here's how this process actually runs" anchors the documentation in operational reality, not last year's narrative, so the matrix matches what auditors will walk.

Prompt

Ask for related outputs in one prompt. Naming the narrative, the matrix, and the flowchart in one prompt keeps them consistent with each other; the same step number means the same thing in every file.
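
If you want to spot-check that consistency yourself, here is a minimal sketch. It assumes you've exported the three files to plain text and that each one labels steps as "Step 1", "Step 2", and so on. The label format, function names, and sample text are all hypothetical.

```python
import re

# Assumption: every file labels steps as "Step <number>". Adjust to your convention.
STEP_PATTERN = re.compile(r"\bStep\s+(\d+)\b", re.IGNORECASE)


def step_numbers(text: str) -> set:
    """Return every step number mentioned in the text."""
    return {int(n) for n in STEP_PATTERN.findall(text)}


def missing_steps(documents: dict) -> dict:
    """For each document, list steps that another document mentions but it does not."""
    found = {name: step_numbers(text) for name, text in documents.items()}
    all_steps = set().union(*found.values())
    return {
        name: sorted(all_steps - steps)
        for name, steps in found.items()
        if all_steps - steps
    }


# Hypothetical package text, for illustration only.
package = {
    "narrative": "Step 1: order entered. Step 2: credit checked. Step 3: invoice issued.",
    "matrix": "Step 1, risk A. Step 2, risk B.",
    "flowchart": "Step 1 -> Step 2 -> Step 3",
}
print(missing_steps(package))  # {'matrix': [3]}
```

This only compares numbers. It can't tell you whether Step 2 describes the same activity in every file, and a step absent from the matrix may simply carry no risk, so treat each result as a question for the reviewer.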

Prompt

Ask it to flag what's missing. Asking Claude to "flag any step where a control looks missing" lets you find the gaps while you're documenting, when they're still easy to fix.
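
The two flags the prompt asks for can be written as plain rules: a step has no control mapped to it, or one performer holds two duties that should be separated. The sketch below shows one way to express them. It is not how Claude performs the review, and the fields, duty names, incompatible pairs, and sample steps are all assumptions to replace with your own policy.

```python
from dataclasses import dataclass
from itertools import combinations
from typing import Optional


@dataclass(frozen=True)
class Step:
    """One process step (hypothetical fields)."""
    number: int
    duty: str
    performer: str
    control_id: Optional[str]  # None means no control is mapped to this step


# Assumption: example pairs only. Use your own segregation of duties policy.
INCOMPATIBLE = {
    frozenset({"enter order", "approve credit"}),
    frozenset({"issue invoice", "apply cash"}),
}


def steps_without_control(steps: list) -> list:
    """Return the numbers of steps that have no control mapped."""
    return [s.number for s in steps if not s.control_id]


def sod_conflicts(steps: list) -> list:
    """Return (step, step, performer) where one performer holds incompatible duties."""
    return [
        (a.number, b.number, a.performer)
        for a, b in combinations(steps, 2)
        if a.performer == b.performer and frozenset({a.duty, b.duty}) in INCOMPATIBLE
    ]


# Hypothetical order-to-cash steps, for illustration only.
steps = [
    Step(1, "enter order", "Sales ops", "C-01"),
    Step(2, "approve credit", "Credit manager", "C-02"),
    Step(3, "issue invoice", "AR clerk", None),
    Step(4, "apply cash", "AR clerk", "C-04"),
]
print(steps_without_control(steps))  # [3]
print(sod_conflicts(steps))          # [(3, 4, 'AR clerk')]
```

Storing each pair as a frozenset makes the match independent of which duty comes first. A flagged pair still needs judgment, since a compensating control may already cover it.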

Source

Let the working folder supply the format. Your RCM template and prior-year narrative sit in the working folder, so "our standard format" resolves to your actual columns and headings without you pasting them in.
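
To confirm the draft matrix really followed your template, you could compare header rows. This is a rough sketch that assumes both workbooks are exported to CSV with column names in the first row. The sample columns borrow the words from the prompt and are not taken from a real template.

```python
import csv
import io


def header(csv_text: str) -> list:
    """Return the first CSV row, with surrounding whitespace trimmed."""
    return [cell.strip() for cell in next(csv.reader(io.StringIO(csv_text)))]


def compare_columns(template_csv: str, draft_csv: str) -> dict:
    """Report columns the draft lacks, columns it added, and whether headers match exactly."""
    template, draft = header(template_csv), header(draft_csv)
    return {
        "missing": [c for c in template if c not in draft],
        "extra": [c for c in draft if c not in template],
        "exact_match": template == draft,  # also False if only the order differs
    }


# Assumption: hypothetical column names, standing in for your RCM template.
template_csv = "Risk,Control,Owner,Frequency\n"
draft_csv = "Risk,Control,Owner,Notes\n"
print(compare_columns(template_csv, draft_csv))
# {'missing': ['Frequency'], 'extra': ['Notes'], 'exact_match': False}
```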

Get a better draft

Practice

Add an example to match. Drop an example you like into the folder and Claude matches its structure and voice.

Practice

Ask it to flag uncertainty. Add "flag anything you're not confident about" so you know where to look first when you review the draft.

Make Claude work for you

Tell Claude your own rules for this task, such as your RCM columns and your control-ID scheme, then save what you've done as a skill of your own. After a few minutes of conversation, the skill applies your standards every time it runs.

Make what we've done in this task so far into a skill called /controls-package.

Working folder: Controls / Order-to-Cash

Review the skill, and save it if Claude hasn't already.
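
A control-ID scheme is easier to review when it's precise enough to test. As a sketch, assume a hypothetical scheme of a three-letter process code, a hyphen, the letter C, and two digits (OTC-C01). The check below takes a list with one entry per defined control and reports IDs that break the pattern or are assigned twice.

```python
import re
from collections import Counter

# Assumption: hypothetical scheme such as "OTC-C01". Replace with your own.
CONTROL_ID = re.compile(r"[A-Z]{3}-C\d{2}")


def check_control_ids(ids: list) -> tuple:
    """Return (malformed IDs, IDs that appear more than once)."""
    malformed = [i for i in ids if not CONTROL_ID.fullmatch(i)]
    duplicates = sorted(i for i, count in Counter(ids).items() if count > 1)
    return malformed, duplicates


print(check_control_ids(["OTC-C01", "OTC-C02", "OTC-C02", "otc-3"]))
# (['otc-3'], ['OTC-C02'])
```

Run it on the list of control definitions rather than on raw matrix rows, because one control can legitimately appear against several risks.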

Make it repeatable

Run it on every walkthrough

Give Claude access to the parent Controls folder, where process owners drop their walkthrough notes. Then ask Claude to set up a scheduled task, or open Scheduled in the sidebar to create one. Each time the task runs, it applies /controls-package to any new walkthrough in the Controls folder.

Set up a scheduled task for weekdays at 9am: check Controls for any new walkthrough file, run /controls-package against it, and write the narrative, RCM, and flowchart to a subfolder named for the process. Skip any walkthrough older than its package, and never overwrite an existing file.

Working folder: Controls

Scheduled task (Active): Controls documentation package

Runs /controls-package on every new walkthrough in Controls and writes the narrative, matrix, and flowchart to a process subfolder.

Every weekday at 9am

To use a folder on your computer during a scheduled task, keep your computer on and awake with the Claude desktop app open so Claude can access it.
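
The scheduled prompt carries two safeguards: skip a walkthrough that is older than its package, and never overwrite a file. The sketch below shows one way to read those rules, not what the scheduled task runs internally. It assumes "older" means file modification time and that generated files start with "package-". The prefix, the "-v2" suffix, and the function names are hypothetical.

```python
import tempfile
from pathlib import Path

PACKAGE_PREFIX = "package-"  # Assumption: hypothetical naming for generated files


def needs_package(walkthrough: Path, package_dir: Path) -> bool:
    """True if no package exists yet or the walkthrough is newer than the latest one."""
    if not package_dir.is_dir():
        return True
    times = [
        p.stat().st_mtime
        for p in package_dir.iterdir()
        if p.is_file() and p.name.startswith(PACKAGE_PREFIX)
    ]
    # An equal timestamp counts as already packaged.
    return not times or walkthrough.stat().st_mtime > max(times)


def write_new(path: Path, text: str) -> Path:
    """Write text without overwriting, adding -v2, -v3, ... if the name is taken."""
    path.parent.mkdir(parents=True, exist_ok=True)
    candidate, version = path, 1
    while True:
        try:
            # Mode "x" raises FileExistsError instead of truncating an existing file.
            with candidate.open("x", encoding="utf-8") as f:
                f.write(text)
            return candidate
        except FileExistsError:
            version += 1
            candidate = path.with_name(f"{path.stem}-v{version}{path.suffix}")


with tempfile.TemporaryDirectory() as tmp:
    controls = Path(tmp)  # stands in for the Controls folder
    notes = controls / "walkthrough-notes-OTC.docx"
    notes.write_text("placeholder", encoding="utf-8")
    package_dir = controls / "Order-to-Cash"
    print(needs_package(notes, package_dir))  # True
    target = package_dir / "package-narrative.txt"
    print(write_new(target, "draft 1").name)  # package-narrative.txt
    print(write_new(target, "draft 2").name)  # package-narrative-v2.txt
```

The two rules meet when a process owner updates their notes: the walkthrough is now newer than its package, but the old files can't be replaced. A version suffix is one way to resolve that, and it's worth telling Claude which naming you prefer.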

Share with your teammates

Your /controls-package skill now carries your RCM columns, your control-ID scheme, and your narrative voice. Share it so every process owner produces the same package, and internal audit sees one consistent format across the cycle.

Going forward