Write the sprint retro and on-call handoff

What shipped, what slipped, and what the next on-call needs to know.

10 min · Engineering · Claude Cowork

Set up

Try a plugin

The Engineering plugin ships with /tech-debt and /standup, already structured to read a closed cycle and a window of channel history, then split the output into discussion themes and operational items to watch. If your admin manages plugins and this one isn't available yet, skip this step. The prompt below works without it.

Engineering: Skills for postmortems, design docs, on-call handoffs, and cost reviews
/tech-debt: Draft the sprint retro from the closed cycle and team channel
/standup: Write the on-call handoff from the week's alerts and pages

Connect your tools

Claude does more when it reads your systems directly instead of working from what you paste in. You control permissions and access.

Add a connector for each tool you want Claude to use.

Linear: Read the closed cycle: what was planned, what shipped, what carried over and why.
Slack: Pull the team and on-call channels for the context the tickets don't capture: the why-it-slipped and the 2am page.
PagerDuty (optional): List every page in the rotation so toil is counted, not estimated.
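
To see what "counted, not estimated" means for the handoff, here is a minimal sketch. The (service, timestamp) shape, the service names, the sample pages, and the 9-to-6 weekday working hours are all assumptions for illustration, not PagerDuty's export format.

```python
from collections import Counter
from datetime import datetime

# Hypothetical, made-up pages: (service, local ISO timestamp).
pages = [
    ("api-gateway", "2026-04-15T02:10"),   # Wednesday, overnight
    ("api-gateway", "2026-04-17T14:30"),   # Friday, working hours
    ("queue-worker", "2026-04-18T11:05"),  # Saturday
]


def is_off_hours(ts: datetime) -> bool:
    # Assumption: working hours are Monday to Friday, 09:00 to 17:59.
    return ts.weekday() >= 5 or not 9 <= ts.hour < 18


def count_toil(pages):
    # Return pages per service and the number of off-hours pages.
    per_service = Counter(service for service, _ in pages)
    off_hours = sum(is_off_hours(datetime.fromisoformat(ts)) for _, ts in pages)
    return per_service, off_hours


per_service, off_hours = count_toil(pages)
print(dict(per_service), off_hours)
```

"Two of three pages came off-hours" gives the next rotation something concrete; "it was a noisy week" doesn't.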

Set your working folder

Keep your retro template, the running action-items list, and last sprint's retro in one folder. Claude reads the format from there and writes both docs back so the retro and the handoff live next to their predecessors. Create a project from the folder so your team's definition of "shipped" and the discussion-prompt style carry over every cycle.

Platform / retros / 2026-sprint-08
retro-template.md · Jan 6, 2026 · 2 KB
sprint-07-retro.md · Apr 13, 2026 · 6 KB
retro-action-items.md · Apr 13, 2026 · 3 KB

In Cowork’s chat bar: Platform / retros / 2026-sprint-08

The prompt

Copy this into Claude

Read the just-closed Linear cycle and two weeks of #team-platform and #oncall-platform. Write the sprint retro (shipped, slipped with reasons, themes worth discussing) and a separate on-call handoff (open alerts, toil, what the next rotation should watch). Pull quotes where they help. Keep each section to what's discussable in a 30-minute meeting.

Working folder: Platform / retros / 2026-sprint-08
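
The shipped-versus-slipped split depends on your team's definition of "shipped", so it helps to state it. A minimal sketch, assuming only deployed work counts; the field names, states, and PLAT- ticket IDs are hypothetical, not Linear's data model or how Claude does it.

```python
# Assumption: this team counts only deployed work as shipped.
SHIPPED_STATES = {"deployed"}

# Hypothetical, made-up cycle data.
issues = [
    {"id": "PLAT-1", "planned": True, "state": "deployed"},
    {"id": "PLAT-2", "planned": True, "state": "merged"},
    {"id": "PLAT-3", "planned": False, "state": "deployed"},
]


def split_cycle(issues, shipped_states=SHIPPED_STATES):
    # Shipped: reached a shipped state, whether planned or not.
    shipped = [i["id"] for i in issues if i["state"] in shipped_states]
    # Slipped: planned for the cycle but not in a shipped state at close.
    slipped = [
        i["id"] for i in issues
        if i["planned"] and i["state"] not in shipped_states
    ]
    return shipped, slipped


shipped, slipped = split_cycle(issues)
print(shipped, slipped)
```

Count "merged" as shipped and PLAT-2 moves from one list to the other, which is why the definition belongs in your project.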

Why this works

Prompt: Ask for the reason behind each item. The retro is about why, not the list. Asking for reasons forces Claude to synthesize instead of copying ticket titles.

Prompt: Split outputs that serve different purposes. The retro is a conversation; the handoff is operational. Mixing them buries both.

Prompt: Set a length limit. A 30-minute budget kills the exhaustive list and surfaces what's worth talking about.

Source: Combine complementary sources. Tickets say what moved; Slack says why. Together they tell the whole story.
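
Pairing the two sources can be sketched as a simple join: match each slipped ticket to the channel messages that mention its ID. The PLAT- ID pattern and the sample messages are assumptions, and exact ID matching is a stand-in for the looser reading Claude can do.

```python
import re

# Assumption: ticket IDs look like PLAT-123.
TICKET_ID = re.compile(r"\bPLAT-\d+\b")

# Hypothetical, made-up inputs.
slipped = ["PLAT-2", "PLAT-7"]
messages = [
    "PLAT-2 is blocked on the schema review",
    "PLAT-1 is out",
]


def attach_context(slipped, messages):
    # Map each slipped ticket to the messages that mention it.
    context = {ticket: [] for ticket in slipped}
    for message in messages:
        for ticket in set(TICKET_ID.findall(message)):
            if ticket in context:
                context[ticket].append(message)
    return context


context = attach_context(slipped, messages)
# Tickets with no matching message slipped without a stated reason.
unexplained = [ticket for ticket, quotes in context.items() if not quotes]
print(context, unexplained)
```

The matches are candidate quotes for the retro. The unexplained tickets are the ones to ask about in the meeting.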

Get a better draft

Practice: Add an example to match. Drop an example you like into the folder and Claude matches your structure and voice.

Practice: Ask it to flag uncertainty. Add "flag anything you're not confident about" so you know where to look first when you review the draft.

Make Claude work for you

A plugin skill is a starting point. Customize it with your own practices and expertise, or save what you've done as a skill of your own. After a few minutes of conversation, it runs with your standards from then on.

Make what we've done in this task so far into a skill, or edit the /tech-debt skill with my feedback.

Working folder: Platform / retros

Make it repeatable

Run it when the cycle closes

Retro prep shouldn't be the TPM's Friday afternoon. Ask Claude to set up a scheduled task, or open Scheduled in the sidebar, and the customized skill drafts both docs the moment the cycle ends.

Set up a scheduled task for every Friday at 3pm: run /tech-debt on the cycle that just closed and /standup on the last two weeks, write both to Platform/retros/<sprint>/, and post the handoff to #oncall-platform.

Platform / retros
Scheduled task · Active
Sprint retro + on-call handoff

At cycle close, runs /tech-debt and /standup, writes both to the dated retro folder, and posts the handoff to the on-call channel.

Every Friday at 3:00pm
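
If your cycles run two weeks, a weekly schedule fires twice per cycle. A minimal sketch of the check that tells a post-close Friday from a mid-cycle one, assuming fixed 14-day cycles; the close date and the function name are hypothetical.

```python
from datetime import date


def cycle_closed_this_week(today: date, known_close: date, cycle_days: int = 14) -> bool:
    # Days elapsed since the most recent close, assuming fixed-length cycles.
    days_since_close = (today - known_close).days % cycle_days
    # On a weekly schedule, only the first run after a close falls under 7 days.
    return days_since_close < 7


# Hypothetical close date; assumes the cycle closes before the 3pm run.
known_close = date(2026, 4, 24)
fridays = [date(2026, 4, 24), date(2026, 5, 1), date(2026, 5, 8)]
runs = [cycle_closed_this_week(day, known_close) for day in fridays]
print(runs)  # [True, False, True]
```

You can state the same rule in the task prompt, for example "skip the retro if no cycle closed in the last seven days."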

Share with your teammates

Your customized /tech-debt now knows your tracker, your channels, your template, and what counts as a theme versus a status update. Share it so every squad runs the same retro prep and on-call handoffs read the same way org-wide.

What changes for retro day