Stress-test your financial plan across scenarios

Claude Opus 5.5 tests a financial plan against a full range of possible outcomes, traces how each risk cascades through the rest, and builds a working model you can adjust yourself.

15 min · Personal · Claude

1. Describe the task

Claude Opus 5.5 reads across your full set of financial documents before building anything. It connects variables that most calculators treat independently (tax brackets, withdrawal sequences, Social Security timing) and reasons through how a change in one cascades into the others over decades.
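One such link is that a larger 401(k) withdrawal can also make more of your Social Security benefit taxable. Here is a minimal sketch of that interaction, not Claude's own model. It assumes married filing jointly with the federal $32,000 and $44,000 provisional-income thresholds (confirm them against current IRS guidance) and no tax-exempt interest. The function name and dollar amounts are hypothetical.

```python
def taxable_social_security(benefit, other_income):
    """Hypothetical helper: portion of annual benefits subject to federal tax."""
    # Assumption: married-filing-jointly thresholds, no tax-exempt interest.
    lower, upper = 32_000, 44_000
    provisional = other_income + 0.5 * benefit
    if provisional <= lower:
        return 0.0
    if provisional <= upper:
        # Middle tier: up to 50% of the benefit becomes taxable.
        return min(0.5 * benefit, 0.5 * (provisional - lower))
    # Top tier: 85 cents per extra dollar, capped at 85% of the benefit.
    middle_tier = min(0.5 * benefit, 0.5 * (upper - lower))
    return min(0.85 * benefit, middle_tier + 0.85 * (provisional - upper))


benefit = 60_000  # hypothetical combined annual benefit
before = 30_000 + taxable_social_security(benefit, 30_000)
after = 40_000 + taxable_social_security(benefit, 40_000)
print(f"{after - before:,.0f}")  # prints 18,500
```

With these inputs, an extra $10,000 withdrawal adds $18,500 of income subject to tax, which a calculator that treats the two variables separately would miss.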

Describe your situation and what you want to understand. Your financial documents, covered in the next section, provide the detail. Opus 5.5 determines the approach, runs the analysis, and produces working spreadsheets and scenario explorers. From there, you can keep working in Claude for Excel.

I’m 52, hoping to retire at 62. My partner and I have about $1.2M across a 401(k), Roth IRA, and taxable brokerage. I make $185K, he makes $95K, we spend about $8,500/month. Mortgage is paid off in 2031. Not sure if we should be doing Roth conversions now while we’re in a lower bracket.

I’ve uploaded our tax returns, investment statements, Social Security estimates, and budget. Where does this plan break and what are the highest-leverage moves?
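A rough baseline makes it easier to sanity-check whatever comes back. This minimal sketch projects the prompt's $1.2M from age 52 to 62 and compares it with current spending. The 4% real return and $40,000 yearly contribution are assumptions, not figures from the prompt, and the helper name is hypothetical.

```python
def project_balance(balance, contribution, real_return, years):
    """Hypothetical helper: grow the balance, then add a year-end contribution."""
    for _ in range(years):
        balance = balance * (1 + real_return) + contribution
    return balance


annual_spend = 8_500 * 12  # $102,000, from the prompt's monthly figure
at_62 = project_balance(
    balance=1_200_000,
    contribution=40_000,  # assumption
    real_return=0.04,     # assumption, after inflation
    years=62 - 52,
)
withdrawal_rate = annual_spend / at_62
print(f"{withdrawal_rate:.1%}")  # prints 4.5%
```

This single-path estimate ignores taxes, Social Security, the 2031 mortgage payoff, and market volatility, which are the gaps a fuller analysis has to fill.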

2. Give Claude context

The more complete your uploads, the more connections Claude can find across your tax situation, investment accounts, and benefit estimates.

Required context

Upload your financial documents: tax returns, investment account statements, Social Security benefit estimates, and a monthly expense breakdown.

Tax Return (PDF)
Account Statement (PDF)
Tax Return (PDF)

Optional context

If your plan has complex, interdependent variables, raise the effort level in the model menu.

3. What Claude creates

Opus 5.5 produces a working financial model with probability distributions across a range of modeled scenarios, an interactive scenario explorer, and a clear action plan. Keep in mind that Claude's outputs depend on the documents you provide, so review any strategies with a qualified financial professional before acting on them. Here’s the kind of analysis you’ll get:

I’ve read through all your documents. Before building anything, I want to flag something: your mortgage payoff in 2031, your peak earnings window, and the Roth conversion opportunity all overlap. That’s actually a timing advantage most calculators would miss. Here’s what I found.

Financial snapshot: Combined income, savings by account type, monthly spending, savings rate, and estimated Social Security benefits.

Monte Carlo results: Estimated success rate to age 92 based on historical return distributions, median portfolio at key ages, and the 10th-percentile downside. These results shift meaningfully when you change the underlying assumptions, which the scenario explorer lets you do.

Potential vulnerabilities in the model: Sequence-of-returns risk. A bear market in your first two retirement years drops estimated success rates significantly. The same downturn a decade later barely registers.

Three strategies with the largest impact on estimated success rate: Roth conversion ladder, delaying Social Security to 70, and a two-year cash buffer, each with a modeled impact on the probability distribution.

Interactive scenario explorer: Toggle strategies on and off and watch the probability distribution shift. Adjust returns, inflation, and spending assumptions.

Downloadable spreadsheet: Adjustable inputs, Monte Carlo results, Roth conversion schedule, withdrawal sequence, and year-by-year tax projections.

Important: This analysis models scenarios based on the inputs you provided and general financial principles. It does not account for your full financial picture, tax situation, or personal circumstances the way a licensed advisor would. Review any strategies with a fee-only financial planner or CPA before making changes to your plan.
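The Monte Carlo and sequence-of-returns items above can be sketched in a few lines. This is a simplified illustration, not the model Claude builds: it swaps in normally distributed real returns for the historical distributions mentioned above and leaves out taxes and Social Security. The $2.25M starting balance, 5% mean, 12% volatility, two-year 20% annual decline, and function names are all assumptions.

```python
import random
import statistics


def run_path(balance, spend, returns):
    """Withdraw at the start of each year, then apply that year's return."""
    for r in returns:
        if balance <= spend:
            return 0.0  # the plan fails: this withdrawal empties the portfolio
        balance = (balance - spend) * (1 + r)
    return balance


def simulate(balance, spend, years, shock_year=None, trials=5_000, seed=0):
    """Return (success rate, median, 10th percentile) of final balances."""
    rng = random.Random(seed)  # same seed, so scenarios share random draws
    finals = []
    for _ in range(trials):
        # Assumption: 5% mean real return, 12% volatility.
        returns = [rng.gauss(0.05, 0.12) for _ in range(years)]
        if shock_year is not None:
            # Assumption: a bear market is two straight years of -20%.
            returns[shock_year] = returns[shock_year + 1] = -0.20
        finals.append(run_path(balance, spend, returns))
    success = sum(f > 0 for f in finals) / trials
    tenth = statistics.quantiles(finals, n=10)[0]
    return success, statistics.median(finals), tenth


results = {}
for label, shock in [("baseline", None), ("early bear", 0), ("late bear", 10)]:
    # Assumption: $2.25M at 62; $102,000 a year for 30 years (to age 92).
    results[label] = simulate(2_250_000, 102_000, 30, shock)
    success, median, tenth = results[label]
    print(f"{label}: {success:.0%} success, median {median:,.0f}, p10 {tenth:,.0f}")
```

Order matters only because withdrawals happen along the way. Starting from 100 and spending 10 a year, returns of -50% then +50% leave 52.5, while the reverse order leaves 62.5. How small the late downturn's effect is depends on the inputs; with no Social Security income to offset withdrawals, it still lowers the success rate here, but by less than the early one.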

4. Follow-up prompts

Continue the conversation with Claude to refine, expand, or explore further.

Stress-test a life change

Opus 5.5 keeps the full complexity in view when you throw a wrench in the plan. Describe a scenario and it re-runs the entire analysis, tracing how one changed variable ripples through income, taxes, withdrawal sequences, and the long-term success rate without simplifying away the interactions.

What if I lose my job at 57 and can only find work at $120K? How does that change the Roth conversion window?
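One piece of that answer is bracket headroom: how much can be converted before the next tax rate applies. A minimal sketch follows, assuming 2024 married-filing-jointly figures (a $29,200 standard deduction and a 22% bracket ending at $201,050), wages as the only income, and no pre-tax contributions. These figures change yearly, and the helper name is hypothetical.

```python
def conversion_headroom(gross_income, deduction, bracket_top):
    """Hypothetical helper: dollars convertible before leaving the target bracket."""
    taxable = max(0, gross_income - deduction)
    return max(0, bracket_top - taxable)


# Assumption: 2024 married-filing-jointly values; update for the year modeled.
DEDUCTION = 29_200
TOP_OF_22 = 201_050

current = conversion_headroom(185_000 + 95_000, DEDUCTION, TOP_OF_22)
after_job_change = conversion_headroom(120_000 + 95_000, DEDUCTION, TOP_OF_22)
print(current, after_job_change)  # prints 0 15250
```

Under these assumptions, the pay cut opens some room to convert at 22%, but it also leaves less cash to pay the conversion tax.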

Take the model into Excel

Opus 5.5 produces downloadable spreadsheets you can open in Claude for Excel to keep adjusting. Change an assumption, test a new scenario, or extend the projections without rebuilding anything from scratch.

I want to play with the inflation assumptions. What happens to the withdrawal sequence if we get a 5% inflation year in 2029?
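A one-year inflation spike matters because it raises the price level for every year that follows. This minimal sketch assumes a 2025 base year, 2.5% baseline inflation, a 2065 horizon, and that all spending tracks inflation. The helper name is hypothetical.

```python
def spending_path(base, first_year, last_year, baseline, overrides):
    """Hypothetical helper: nominal spending per year, with per-year rate overrides."""
    path = {first_year: base}
    for year in range(first_year + 1, last_year + 1):
        path[year] = path[year - 1] * (1 + overrides.get(year, baseline))
    return path


# Assumptions: 2025 base year, 2.5% baseline inflation, horizon of 2065.
steady = spending_path(102_000, 2025, 2065, 0.025, {})
spiked = spending_path(102_000, 2025, 2065, 0.025, {2029: 0.05})

for year in (2028, 2029, 2065):
    print(year, f"{spiked[year] / steady[year] - 1:.1%}")
# prints:
# 2028 0.0%
# 2029 2.4%
# 2065 2.4%
```

The gap never closes on its own, so every later withdrawal is larger and the first account in the sequence runs out sooner.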

Ask what you’re missing

Opus 5.5 reasons across finance and tax at a domain-expert level and surfaces things you didn’t think to ask about, like a narrow conversion window created by a tax bracket transition or a withdrawal order that saves you money over decades. Push it further.

What would a financial planner flag about this plan that I haven’t asked about?
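Withdrawal order matters because tax rates are progressive. As a minimal sketch, compare two ways to take $100,000 a year for two years, with half the total coming from a Roth and half from a 401(k). The brackets are made-up round numbers rather than real tax law, qualified Roth withdrawals are treated as tax-free, and growth is ignored.

```python
# Assumption: toy brackets as (upper bound, rate), not actual tax tables.
BRACKETS = [(30_000, 0.00), (60_000, 0.10), (float("inf"), 0.22)]


def tax(income):
    """Apply each rate only to the slice of income inside its bracket."""
    owed, floor = 0.0, 0
    for ceiling, rate in BRACKETS:
        owed += max(0, min(income, ceiling) - floor) * rate
        floor = ceiling
    return owed


# Each list holds the 401(k) withdrawal per year; the Roth covers the rest.
one_account_at_a_time = [0, 100_000]
blended = [50_000, 50_000]

sequential_tax = sum(tax(w) for w in one_account_at_a_time)
blended_tax = sum(tax(w) for w in blended)
print(f"{sequential_tax:,.0f} vs {blended_tax:,.0f}")  # prints 11,800 vs 4,000
```

The total withdrawn is identical, but blending uses the low brackets in both years instead of leaving them empty in the first.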

5. Tricks, tips, and troubleshooting

Start with your situation

If you aren’t sure which approach to take, describe your financial situation and what you want to understand. Opus 5.5 chooses an analytical approach based on that context.

Upload everything at once

Opus 5.5 reviews your full document set before building anything, looking for places where your tax returns, investment statements, and Social Security estimates affect one another. The more complete the picture, the stronger the analysis.

Run longer analyses

If your financial documents are already on your computer, Claude Desktop can read them directly from a folder, so you don’t have to upload them individually. For complex plans with many accounts, tax considerations, and interdependent variables, Claude handles longer-running analysis without hitting context limits by spinning up sub-agents that model different scenarios in parallel, then synthesizing their results.

Start another task while this one runs

Financial modeling covers many variables and scenarios, so it can take a while. In the meantime, start another task from the sidebar. The dot or icon beside this task changes when it needs your attention.

6. Ready to try for yourself?

Try Opus 5.5 with your financial plan and see how changing one input ripples through the entire model.