Support incident postmortem

The customer-facing postmortem, drafted from the war room before anyone forgets.

10 min · Operations · Claude Cowork

Set up

Connect your tools

Claude can do more when it works directly with your systems. You control permissions and access.

Add a connector for each tool you want Claude to use.

Slack
Read the war-room channel end to end and pull every status update, decision, and timestamp.

Zendesk (custom connector)
Pull every ticket opened during the impact window, with the customer's own words.

GitHub (optional)
List the deploys and merged changes in the 24 hours before the incident started.

Set your working folder

Drag the files you'll use (your customer-postmortem template, an export of the war room, the ticket CSV) into one folder and give Claude access to it in the Claude desktop app. Claude reads the template from there and writes the draft back to it. Create a project from that folder so the template stays attached.

Support / Incidents / INC-4417
customer-postmortem-template.md    Feb 3, 2026     3 KB
tickets-2026-04-24.csv             Apr 25, 2026    62 KB
war-room-export.txt                Apr 25, 2026    340 KB

In Cowork’s chat bar: Support / Incidents / INC-4417

The prompt

Copy this into Claude

Draft the customer-facing incident review for INC-4417. Pull the war-room thread, tickets from the impact window, deploys from the prior 24 hours, and direct customer quotes. Reconstruct the timeline, quantify how many customers were impacted and for how long, and write the first cut in our template with recommended remediation owners.

Support / Incidents / INC-4417
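"Reconstruct the timeline" comes down to merging three sources into one ordered list. Here is a minimal sketch of that step, useful for spot-checking a draft. It is an illustration, not how Claude does it internally. It assumes each source has been reduced to (timestamp, text) pairs with a UTC offset; the build_timeline helper and all sample events are hypothetical.

```python
from datetime import datetime, timezone

# Assumption: each source is a list of (ISO 8601 timestamp with offset, text).
# These events are made-up placeholders, not real INC-4417 data.
sources = {
    "slack": [
        ("2026-04-24T14:05:00+00:00", "War room opened"),
        ("2026-04-24T15:30:00+00:00", "Marked resolved"),
    ],
    "zendesk": [("2026-04-24T10:02:00-04:00", "First customer ticket")],
    "github": [("2026-04-24T13:40:00+00:00", "Deploy shipped")],
}


def build_timeline(sources):
    """Hypothetical helper: merge all sources into one list sorted by UTC time."""
    events = [
        (datetime.fromisoformat(ts).astimezone(timezone.utc), name, text)
        for name, entries in sources.items()
        for ts, text in entries
    ]
    return sorted(events)


timeline = build_timeline(sources)
for when, name, text in timeline:
    print(f"{when:%H:%M} UTC [{name}] {text}")
```

Converting to UTC before sorting matters: the ticket stamped 10:02 at a -04:00 offset arrived at 14:02 UTC, after the deploy and three minutes before the war room opened.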

Why this works

Prompt

Name the audience up front. It sets the register: this is the doc your customer success managers (CSMs) forward, not the engineering retro.

Quantify the impact. "How many, for how long" forces a number you can put in the SLA-credit conversation.

Ask for direct quotes. The affected customers' own words are the part leadership pays attention to, so request them explicitly.

Set a time range. Tickets are limited to the impact window and deploys to the 24 hours before it, so the suspect list stays short and relevant.
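The time range and the "how many, for how long" number can be checked by hand. A minimal sketch, assuming the ticket CSV has customer_id and opened_at columns (your export may name them differently) and that all timestamps share one time zone. The window, tickets, and deploy names are hypothetical sample values.

```python
import csv
import io
from datetime import datetime, timedelta

# Hypothetical impact window.
start = datetime(2026, 4, 24, 14, 0)
end = datetime(2026, 4, 24, 15, 30)

# Assumption: column names and rows stand in for the real ticket export.
tickets_csv = """customer_id,opened_at
cust-a,2026-04-24T14:02:00
cust-a,2026-04-24T14:20:00
cust-b,2026-04-24T14:45:00
cust-c,2026-04-24T16:10:00
"""

# Hypothetical deploys as (name, time shipped).
deploys = [
    ("deploy-1", datetime(2026, 4, 23, 10, 0)),
    ("deploy-2", datetime(2026, 4, 24, 13, 40)),
]

# How many: distinct customers with a ticket opened inside the window.
customers = {
    row["customer_id"]
    for row in csv.DictReader(io.StringIO(tickets_csv))
    if start <= datetime.fromisoformat(row["opened_at"]) <= end
}

# For how long: length of the window in whole minutes.
minutes = int((end - start).total_seconds() // 60)

# Suspect list: deploys shipped in the 24 hours before the incident started.
suspects = [name for name, at in deploys if start - timedelta(hours=24) <= at < start]

print(f"{len(customers)} customers, {minutes} minutes")  # 2 customers, 90 minutes
print(suspects)  # ['deploy-2']
```

Counting distinct customers keeps one customer's repeat tickets from inflating the number. Treat the result as a floor, since an affected customer may never open a ticket or may open it after the window closes.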

Get a better draft

Practice

Separate internal from external. Add "write an internal appendix with the suspect deploys; keep the customer doc to impact and remediation" so one run produces both.

Add an example to match. Drop a past review you were proud of into the folder, and Claude matches its structure and the apology tone your brand uses.
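One way to picture the internal/external split is a single incident record rendered twice. This sketch assumes an allowlist of customer-safe sections; the section names, sample text, and split_review helper are hypothetical and not part of any template or Claude feature.

```python
# Assumption: the review is a mapping of section name to text (placeholder values).
review = {
    "impact": "2 customers for 90 minutes",
    "remediation": "Add a pre-deploy check",
    "suspect_deploys": "deploy-2",
}

# Assumption: only these sections are safe to send to customers.
CUSTOMER_SECTIONS = {"impact", "remediation"}


def split_review(review):
    """Hypothetical helper: return (customer doc, internal appendix)."""
    customer = {k: v for k, v in review.items() if k in CUSTOMER_SECTIONS}
    # Anything not on the allowlist goes to the internal appendix.
    internal = {k: v for k, v in review.items() if k not in CUSTOMER_SECTIONS}
    return customer, internal


customer_doc, appendix = split_review(review)
print(list(customer_doc))  # ['impact', 'remediation']
print(list(appendix))  # ['suspect_deploys']
```

An allowlist fails safe: a section nobody thought to classify stays internal by default.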

Make Claude work for you

Tell Claude your own rules for this task, such as your tone guide and your SLA-credit language, then save what you've done as a skill of your own. After a few minutes of conversation, it runs with your standards from then on.

Make what we've done in this task so far into a skill called /incident-review.

Support / Incidents

Review the skill, and save it if Claude hasn't already.

Make it repeatable

Run it when the war room closes

The customer doc should exist before the first CSM asks for it. Ask Claude to set up a scheduled task, or open Scheduled in the sidebar to set it up yourself. Each weekday, /incident-review then runs on newly closed war rooms and writes the first cut.

Set up a scheduled task for every weekday at 9am: check for any #inc- channel marked resolved in the last 24 hours, run /incident-review on it, and write the draft to Support/Incidents/<incident-id>/customer-review.md.

Support / Incidents
Scheduled task (active)
Customer incident-review draft

Each weekday at 9am, finds war rooms resolved in the last 24h, runs /incident-review on each, and writes the customer-facing draft to the incident folder.

Every weekday at 9:00am

To use a folder on your computer during a scheduled task, keep your computer on and awake with the Claude desktop app open so Claude can access it.
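The selection rule in the scheduled prompt can be sketched as a filter plus an output path. This assumes the incident ID is the channel name uppercased (inc-4417 becomes INC-4417) and that each channel has a known resolved time. The drafts_due helper and sample timestamps are hypothetical; this is not the scheduler's own code.

```python
from datetime import datetime, timedelta
from pathlib import PurePosixPath


def drafts_due(channels, now, lookback_hours=24):
    """Hypothetical helper: output paths for war rooms resolved in the lookback."""
    cutoff = now - timedelta(hours=lookback_hours)
    return [
        # Assumption: the incident ID is the channel name uppercased.
        str(PurePosixPath("Support/Incidents") / name.upper() / "customer-review.md")
        for name, resolved_at in channels.items()
        if name.startswith("inc-")
        and resolved_at is not None
        and cutoff <= resolved_at <= now
    ]


# Placeholder data: channel name to resolved time (None means still open).
channels = {
    "inc-4417": datetime(2026, 4, 24, 15, 30),  # a Friday afternoon
    "inc-0000": None,
}
monday_run = datetime(2026, 4, 27, 9, 0)

print(drafts_due(channels, monday_run))  # []
print(drafts_due(channels, monday_run, lookback_hours=72))
# ['Support/Incidents/INC-4417/customer-review.md']
```

The two calls expose a weekend gap: with weekday-only runs and a 24-hour lookback, Monday's run misses anything resolved between Friday 9am and Sunday 9am. If that matters for your team, consider asking for "resolved since the last run" instead.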

Share with your teammates

Your /incident-review skill now carries your template, your tone guide, and your SLA-credit language. Share it so every incident gets the same customer doc, whichever support lead was on shift.

What changes after an incident

The customer-facing incident review is drafted from the source record, with impact quantified and remediation owners assigned. You edit and send it rather than write it from scratch.

You did this for one incident. The same approach covers internal retros, status-page updates, and SLA-credit summaries, and each one becomes a skill your team runs the same way.