Thoughtful gift giving with Claude

Turn last-minute gift panic into thoughtful, personalized presents. Claude can suggest items, search your notes for forgotten hints, find specific products you can buy locally, and help you coordinate the actual shopping.

15 min · Personal · Claude

1. Describe the task

The best gifts show you've been paying attention. Claude helps you think through gift ideas that fit each person, not just generic suggestions by category. From there, you can have Claude search your notes and messages for hints you've forgotten, use web search to find specific products locally, and use Claude in Chrome to buy, book pickup, and coordinate with others. Start with a prompt like this one:

I always forget stocking stuffers until the last minute and end up panic-buying junk. This year I want to fill stockings with small things people will actually use or enjoy. Help me think through good stocking stuffer ideas for my family that I can find locally this week:

  • Wife (38) — really into skincare lately, drinks a lot of tea, always cold
  • Son (12) — obsessed with basketball, just started getting into music
  • Daughter (9) — loves art projects, reads constantly, very into her pet hamster
  • Dad (67) — impossible to buy for, likes golf and grilling, diabetic so no candy
  • Mom (65) — does crossword puzzles every morning, into bird watching, practical about gifts

Can you put this together in a shopping list I can reference?

2. Give Claude context

The more context you share about each person, the more specific and thoughtful Claude's suggestions become. Even small details, like a daily habit or a new hobby, help Claude move beyond generic category gifts to items that suit that one person.

Required context

None.

Optional context

Enable Web Search: Claude can find specific products, check local store availability, and surface gift ideas based on current trends and reviews. If you have the new Claude experience, there's no web search toggle to turn on; Claude searches the web on its own when it helps.

Add the Notes and iMessage extensions: In Claude for Desktop on a Mac, install the extensions Read and Write Apple Notes and Read and Send iMessages. Claude can then search your notes and messages for gift hints you've forgotten, like when your mom mentioned wanting a specific bird feeder or your son texted about a new album he loves.

3. What Claude creates

Claude generates a personalized shopping list organized by recipient, with specific product suggestions, reasoning for each choice, and a store-run strategy that minimizes trips. Here is a sample reply to the prompt in step 1:

What a great goal. The best stocking stuffers usually hit one of three notes: they show you noticed something specific about the person, they upgrade something they already use, or they remove a small friction from their daily life.

Let me put together a practical list with that lens.

Here's your list. A few things that made these choices land better:

The pattern I used: For each person, I looked for items that either upgrade something they already do daily (mom's crossword pens, wife's tea), show you noticed a specific thing about them (daughter's hamster, son's new music interest), or solve a small annoyance (hand warmers for someone always cold, book light for a kid who reads past bedtime).

For your dad specifically: "Impossible to buy for" often means someone who just buys what they need. Consumables work well here because they don't add clutter. Golf gloves wear out, nuts get eaten, spice rubs get used up. He doesn't have to find a place for them.

One store strategy: If you're short on time, Target + one sporting goods store gets you about 80% of this list. Add a quick pet store stop for the hamster treats and you're covered.

4. Follow-up prompts

Continue the conversation with Claude to refine, expand, or explore further.

Search your notes and messages for forgotten hints

You've probably captured gift ideas throughout the year without realizing it. With the Notes and iMessage extensions added, Claude can search your notes and messages to find those moments when someone mentioned wanting something specific.

Can you search through my notes and messages from the last few months? I feel like my wife mentioned a specific skincare brand she wanted to try, and I think my son texted me about some basketball shoes. Pull out anything that looks like a gift hint.

Find specific products you can actually buy

Move from general ideas to specific items with prices and availability. Claude can search for products that match your criteria and fit a stocking stuffer budget.

For the loose leaf tea sampler and the rechargeable hand warmers on my wife's list, can you search the web to find specific products under $25 that have good reviews? I'd prefer options I can pick up at stores near me this week, but show me online options too in case I need to order.

Let Claude interview you about someone you're stuck on

If you're drawing a blank on someone, let Claude ask the questions. Sometimes the right gift surfaces when you're prompted to think about the person differently.

I'm completely stuck on my brother-in-law. I don't know him that well and I never know what to get him. Can you interview me about him? Ask me questions that might help surface a good gift idea.

5. Tricks, tips, and troubleshooting

Share specific details, not just categories

"Really into skincare lately" is good. "Just started using retinol and complains about dry winter skin" is better. The more specific your context, the more targeted Claude's suggestions.

Set a budget upfront

Tell Claude your stocking stuffer budget (e.g., "$50 per person" or "$15-20 per item") and it will filter suggestions accordingly. This keeps great but unaffordable ideas off your list.

Check your messages before you start

Add the iMessage extension first and ask Claude to look for gift hints. You might already have the perfect ideas buried in conversations from months ago.

Group your list by store before you go

Once Claude generates ideas, ask it to reorganize the list by store rather than by person. That way you see everything you need from Target in one place instead of bouncing between sections of the list.

6. Ready to try for yourself?

Next time gift-giving stress hits, open Claude and describe who you're shopping for. Start with the basics, let Claude search for ideas, and then make your shopping run without the usual scramble.