Thread to decision doc

What was decided, who owns it, what's still open.

10 min · Claude Cowork

Set up

Connect your tools

Claude can do more when it works directly with your systems. You control its permissions and access.

Add a connector for each tool you want Claude to use.

Set your working folder

Keep a Decisions/ folder and give Claude access to it in the Claude desktop app. Drop exported email chains or pasted threads there when connectors aren't an option, and Claude adds each new entry to your running decision log. If your team logs decisions regularly, create a project from that folder so the log format stays attached.

Team / Decisions
decision-log.md             Apr 24, 2026    31 KB
pricing-thread-export.txt   Apr 23, 2026    48 KB
vendor-email-chain.pdf      Apr 22, 2026   210 KB

In Cowork’s chat bar: Team / Decisions

The prompt

Copy this into Claude

Tell me what was actually decided, who owns each next step with the date they committed to, and what's still open or contested. Append it to the decision log: decision, owners, open questions, links back to the source messages. No commentary, just the record.

Working folder: Team / Decisions
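
To picture the record this prompt asks for, here is a minimal sketch of one entry with its four parts: decision, owners, open questions, and sources. It is not how Claude builds the entry. The class and function names, the Markdown layout, and the sample text are all hypothetical; your own log format may differ.

```python
from dataclasses import dataclass
from datetime import date
from pathlib import Path


@dataclass
class NextStep:
    task: str
    owner: str
    due: date  # the date the owner committed to


@dataclass
class Entry:
    # Assumption: these field names are hypothetical, chosen to mirror the prompt.
    title: str
    decision: str
    steps: list[NextStep]
    open_questions: list[str]
    sources: list[str]


def render(entry: Entry) -> str:
    """Format one entry as Markdown (hypothetical layout), with no commentary."""
    lines = [f"## {entry.title}", "", f"Decision: {entry.decision}", "", "Owners:"]
    lines += [f"- {s.owner}: {s.task} (due {s.due.isoformat()})" for s in entry.steps]
    lines += ["", "Open questions:"]
    # Write "None" explicitly so an empty section is not mistaken for an omission.
    lines += [f"- {q}" for q in entry.open_questions] or ["- None"]
    lines += ["", "Sources:"]
    lines += [f"- {src}" for src in entry.sources]
    return "\n".join(lines) + "\n"


def append_entry(log_path: Path, entry: Entry) -> None:
    """Append to the running log; earlier entries are left untouched."""
    with log_path.open("a", encoding="utf-8") as log:
        log.write("\n" + render(entry))


# Placeholder content, not a real decision.
sample = Entry(
    title="Pricing thread",
    decision="Keep the current tiers for now.",
    steps=[NextStep("Update the pricing page", "Owner A", date(2026, 5, 1))],
    open_questions=["Do existing customers get the new discount?"],
    sources=["pricing-thread-export.txt"],
)
print(render(sample))
```

Appending rather than rewriting keeps decision-log.md as a running history you can read in order.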

Why this works

Prompt

Ask for what was actually decided. The phrase "actually decided" tells Claude to skip the deliberation and give you the outcome, owners, and open questions without the back-and-forth.

Prompt

Require an owner and a date. "Who owns each next step with the date they committed to" turns vague agreement into accountable line items you can follow up on.

Prompt

Call out what's still open. Asking for what's "still open or contested" keeps the entry from papering over disagreement, so the team knows exactly what still needs a decision.

Source

Link each item to its source. With the thread permalink and the email chain in the folder, every line in the entry is one click from the conversation that produced it.
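
Two of these rules can be checked mechanically: every next step needs an owner and a date, and every item needs a source. A rough sketch of that check follows, assuming each line of an entry is a dictionary with hypothetical keys (kind, text, owner, due, source) and dates are written as YYYY-MM-DD. The function names and sample items are made up for illustration.

```python
from datetime import date


def is_iso_date(value) -> bool:
    """True if value parses as an ISO date such as 2026-05-01."""
    try:
        date.fromisoformat(value)
    except (TypeError, ValueError):  # missing (None) or vague ("next week")
        return False
    return True


def review_gaps(items: list[dict]) -> list[str]:
    """List what is missing from an entry before it goes into the log."""
    gaps = []
    for item in items:
        # Assumption: "kind" is one of "decision", "step", or "open" (hypothetical).
        if item["kind"] == "step":
            if not item.get("owner"):
                gaps.append(f"no owner: {item['text']}")
            if not is_iso_date(item.get("due")):
                gaps.append(f"no date: {item['text']}")
        if not item.get("source"):
            gaps.append(f"no source: {item['text']}")
    return gaps


# Placeholder items, not a real thread.
draft = [
    {"kind": "decision", "text": "Renew the vendor", "source": "vendor-email-chain.pdf"},
    {"kind": "step", "text": "Send the contract", "owner": "Owner A",
     "due": "next week", "source": "vendor-email-chain.pdf"},
    {"kind": "open", "text": "Contract length"},
]
print(review_gaps(draft))
# → ['no date: Send the contract', 'no source: Contract length']
```

A check like this can't tell whether the entry captured the real decision or every contested point; that still takes a read against the source thread.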

Get a better draft

Practice

Add an example to match. Drop a log entry you like into the folder, and Claude matches its structure and voice.

Practice

Ask it to flag uncertainty. Add "flag anything you're not confident about" so you know where to look first when you review the draft.

Make Claude work for you

Tell Claude your own rules for this task, such as your entry format and your sign-off rules, then save what you've done as a skill of your own. After a few minutes of conversation, the skill runs to your standards from then on.

Make what we've done in this task so far into a skill called /decision-log.

Working folder: Team / Decisions

Review the skill, and save it if Claude hasn't already.

Make it repeatable

Run it whenever a thread gets long

Decisions get buried once a thread crosses fifty replies. Ask Claude to set up a scheduled task, or open Scheduled in the sidebar, so that /decision-log runs on every thread marked decided in your key channels.

Set up a scheduled task for weekdays at 5pm: check #marketing-ops and #leadership for threads with a :decided: reaction since the last run, run /decision-log on each, and append to decision-log.md in Decisions.

Working folder: Team / Decisions

Scheduled task (Active): Decision-log capture

Runs /decision-log on threads marked decided in watched channels since the last run and appends each to the running log.

Every weekday at 5pm

To use a folder on your computer during a scheduled task, keep your computer on and awake with the Claude desktop app open so Claude can access it.
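
The selection rule in the scheduled task, threads with a :decided: reaction in the watched channels since the last run, can be sketched as below. This illustrates the logic only and is not how the scheduler works internally. The Thread fields, the function name, and the sample threads are hypothetical, and it assumes the time the reaction was added is available.

```python
from dataclasses import dataclass
from datetime import datetime
from typing import Optional

WATCHED_CHANNELS = {"#marketing-ops", "#leadership"}


@dataclass
class Thread:
    # Assumption: hypothetical fields, not a real chat API's schema.
    channel: str
    link: str
    decided_at: Optional[datetime]  # when :decided: was added; None if never


def threads_to_log(threads: list[Thread], last_run: datetime, now: datetime) -> list[Thread]:
    """Return watched threads marked decided after last_run, oldest first."""
    picked = [
        t for t in threads
        if t.channel in WATCHED_CHANNELS
        and t.decided_at is not None
        # Exclude last_run itself so a thread is not logged by two runs.
        and last_run < t.decided_at <= now
    ]
    return sorted(picked, key=lambda t: t.decided_at)


friday_run = datetime(2026, 4, 24, 17, 0)
monday_run = datetime(2026, 4, 27, 17, 0)

# Placeholder threads.
threads = [
    Thread("#leadership", "thread-a", datetime(2026, 4, 27, 9, 30)),
    Thread("#marketing-ops", "thread-b", datetime(2026, 4, 25, 11, 0)),  # Saturday
    Thread("#marketing-ops", "thread-c", datetime(2026, 4, 24, 16, 0)),  # before Friday's run
    Thread("#leadership", "thread-d", None),                             # not decided
    Thread("#random", "thread-e", datetime(2026, 4, 27, 10, 0)),         # not watched
]
print([t.link for t in threads_to_log(threads, friday_run, monday_run)])
# → ['thread-b', 'thread-a']
```

Filtering on "since the last run" rather than "today" is what lets Monday's run pick up a decision marked over the weekend.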

Share with your teammates

Your /decision-log skill now carries your entry format, your sign-off rules, and your log location. Share it so anyone on the team can turn a thread into a log entry the same way, and the running log stays consistent no matter who captures it.

Going forward