Track discovery timelines and analyze patterns

Build chronologies and identify document patterns across large discovery productions.

15 min · Legal · Claude

1. Describe the task

Claude synthesizes information across many documents at once. Paired with your legal expertise, that lets you build comprehensive case chronologies and spot patterns that might take days to identify manually.

Upload your discovery documents and tell Claude what you need to understand about the case.

I'm representing a small software company in a contract dispute with a vendor. We hired them to build a custom inventory management system, but the project failed and we're in litigation. I've got about 40 discovery documents—contracts, change orders, email threads, project status reports, invoices, and technical documentation from the 12-month project timeline.

Create a chronological timeline with document citations, analyze patterns around scope changes and deliverables, and identify our strongest evidence and key witnesses for depositions. Generate a professional legal memo with clear sections, proper citations to source documents, and formatting suitable for sharing with co-counsel.

This needs to be a top of class legal document with exceptional formatting and structure. Opt for elevated, elegant typography, tight spacing, and muted color instead of using your default styling. Take your time developing an extremely high quality legal document that has coherent structure, and articulate legal expertise throughout.

2. Give Claude context

Give Claude your discovery documents so it can identify patterns across the entire record rather than just summarizing individual files.

Required context

Connect the tools where your discovery documents are stored. Once you enable the Gmail and Google Drive integrations, Claude can search all relevant materials: contracts, amendments, email threads, invoices, and other documentation.

If you have additional files, upload them in their native formats. Claude works with a variety of file types, including PDFs, Word files, Excel spreadsheets, and emails.

Discovery documents (PDF)

3. What Claude creates

Claude produces a comprehensive legal analysis document (.docx format) organized into clear sections.

I've analyzed the 40 discovery documents and created a detailed analysis document. The chronology spans from contract signing (January 15, 2023) through project termination (June 30, 2024), with 52 key events documented.

Several significant patterns emerged: The scope changed substantially three times during the project, but only the first change was documented with a formal change order. The vendor verbally agreed to the second and third scope expansions in emails (Documents 15, 17, 29) but never provided updated timelines or budgets. Meanwhile, invoices increased 40% beyond the original contract amount.

The timeline reveals a pattern: the vendor missed every major milestone by 2-4 weeks, consistently blaming your team for delayed feedback—but our email records show response times averaged 2-3 business days, well within the contract's 5-day requirement.

I've organized all findings in the attached document with full citations, making it easy to locate source materials for briefing or settlement discussions.
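
Figures like the average response time and the 40% overrun are simple to recompute yourself. Here is a minimal sketch, assuming the contract's 5-day requirement means weekdays (holidays are ignored) and that the clock starts the day after a request. The function names, dates, and dollar amounts are hypothetical placeholders, not data from the case.

```python
from datetime import date, timedelta

# Assumption: the contract's 5-day requirement is counted in weekdays.
CONTRACT_LIMIT_DAYS = 5


def business_days_between(start: date, end: date) -> int:
    """Count weekdays after `start`, up to and including `end` (holidays ignored)."""
    count = 0
    current = start
    while current < end:
        current += timedelta(days=1)
        if current.weekday() < 5:  # Monday is 0, Friday is 4
            count += 1
    return count


def overrun_percent(contract_amount: float, invoices: list[float]) -> float:
    """Return how far total invoices exceed the contract amount, as a percentage."""
    return (sum(invoices) - contract_amount) * 100 / contract_amount


# Hypothetical (feedback requested, feedback sent) date pairs.
exchanges = [
    (date(2023, 3, 6), date(2023, 3, 8)),    # Monday to Wednesday
    (date(2023, 3, 10), date(2023, 3, 15)),  # Friday to Wednesday, spans a weekend
]
response_times = [business_days_between(asked, sent) for asked, sent in exchanges]
average = sum(response_times) / len(response_times)
late = [days for days in response_times if days > CONTRACT_LIMIT_DAYS]

# Hypothetical contract amount and invoices.
overrun = overrun_percent(100_000, [50_000, 50_000, 40_000])

print(f"Average response: {average:.1f} business days, {len(late)} late")
print(f"Invoices over contract: {overrun:.0f}%")
# Average response: 2.5 business days, 0 late
# Invoices over contract: 40%
```

The sketch counts late replies separately because a low average can hide a single reply that missed the deadline.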

4. Follow-up prompts

Continue the conversation with Claude to refine, expand, or explore further.

Extract direct quotes

Pull the vendor's actual emails about delays without manually sifting through long documents.

Show me the specific emails where VendorTech blamed us for each missed milestone. I want to see their exact words about why they were late, organized by milestone, so I can compare what they said then versus what they're claiming now.

Condense and reformat findings

Create a one-page executive summary for leadership. Claude can rework the same findings into other formats, such as a short memo.

Condense this analysis into a one-page memo for our managing partner. Focus on: the three biggest problems with their case, our strongest evidence, and recommended next steps. Make it scannable—they need to grasp the situation in 90 seconds.

Dig deeper into violations

Claude can look more closely at areas where you need more detail. For instance, ask Claude to concentrate on violations related to change orders in the project or contract.

Zoom in on the two scope changes where they didn't issue change orders. Pull every email and document related to those requests. I need the complete story on each one—what we asked for, how they responded, and when they later cited these as causing delays.

5. Tricks, tips, and troubleshooting

Always verify dates and citations before using them in filings

Claude is excellent at identifying patterns and organizing information across hundreds of documents. Before including anything in briefs or client communications, however, double-check that cited document numbers match your discovery index, that dates align with your case timeline, and that quotes are accurate. For chronologies specifically, verify the order of events and confirm that no key events are missing. Think of Claude as accelerating your review process, not replacing it.
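
Some of these checks are mechanical enough to script as a first pass. Here is a minimal sketch, assuming you have each document's plain text keyed by its number in your discovery index and that citations follow the "Documents 15, 17, 29" pattern (ranges and Bates numbers are not handled). All function names and sample content are hypothetical.

```python
import re
from datetime import date

# Assumed citation style: "Document 1", "Documents 1, 2", or "Documents 1, 2, and 3".
CITATION = re.compile(r"Documents?\s+(\d+(?:\s*(?:,\s*and|,|and)\s*\d+)*)")


def unknown_citations(memo: str, index: dict[int, str]) -> list[int]:
    """Return cited document numbers that are missing from the discovery index."""
    cited = set()
    for match in CITATION.finditer(memo):
        cited.update(int(n) for n in re.findall(r"\d+", match.group(1)))
    return sorted(cited - set(index))


def quote_matches(quote: str, source: str) -> bool:
    """Check that a quote appears verbatim in the source, ignoring whitespace differences."""
    return " ".join(quote.split()) in " ".join(source.split())


def out_of_order(events: list[tuple[date, str]]) -> list[str]:
    """Return the labels of events dated earlier than the event listed before them."""
    return [cur[1] for prev, cur in zip(events, events[1:]) if cur[0] < prev[0]]


# Hypothetical index, memo text, and chronology.
index = {1: "We are still waiting\non your feedback.", 2: "Invoice attached."}
memo = "The vendor cited delayed feedback (Documents 1, 2, and 7)."
events = [
    (date(2023, 2, 1), "Kickoff"),
    (date(2023, 5, 1), "Milestone 2"),
    (date(2023, 4, 1), "Milestone 1"),
]

print(unknown_citations(memo, index))                       # [7]
print(quote_matches("waiting on your feedback", index[1]))  # True
print(out_of_order(events))                                 # ['Milestone 1']
```

A script like this only flags mismatches. It cannot tell you whether a document supports the point it is cited for or whether an event is missing, so those checks still need your review.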

Protect sensitive client information appropriately

For cases involving highly confidential information (trade secrets, sensitive personal data), consider redacting those details before upload, or use this approach only for the non-sensitive portions of discovery. Learn more in our privacy policy.
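
One way to start on redaction is pattern matching over plain text. This is a minimal sketch, assuming US-style phone and Social Security number formats and a list of confidential terms that you supply. The patterns, labels, function name, and sample text are illustrative assumptions.

```python
import re

# Assumed formats; these simple patterns will not catch every variant.
PATTERNS = {
    "[EMAIL]": re.compile(r"[\w.+-]+@[\w-]+(?:\.[\w-]+)+"),
    "[SSN]": re.compile(r"\b\d{3}-\d{2}-\d{4}\b"),
    "[PHONE]": re.compile(r"\b\d{3}[-.]\d{3}[-.]\d{4}\b"),
}


def redact(text: str, terms: list[str]) -> str:
    """Replace pattern matches and listed terms with placeholder labels."""
    for label, pattern in PATTERNS.items():
        text = pattern.sub(label, text)
    # Longest terms go first so a shorter term cannot break up a longer one.
    for term in sorted(terms, key=len, reverse=True):
        text = re.sub(re.escape(term), "[REDACTED]", text, flags=re.IGNORECASE)
    return text


# Hypothetical input.
sample = "Contact jane@example.com or 555-010-0199 about Project Falcon."
print(redact(sample, ["Project Falcon"]))
# Contact [EMAIL] or [PHONE] about [REDACTED].
```

This works on extracted text only and does not touch the original PDF or Word file, its metadata, or scanned images, so read through the redacted output before uploading it.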

Specify the level of formality you need

Notice how the prompt asks for a "professional legal memo with clear sections." Claude responds to these cues with appropriate formality, proper section headings, and a consistent citation style. Without this direction, outputs may default to more casual formatting. For court filings or client deliverables, state the expected formality explicitly or provide template documents from your firm.

6. Ready to try for yourself?

Turn your discovery review process from tedious document-by-document reading into strategic pattern analysis. Upload your discovery and get started.