Transcript theme extractor

The themes across your calls, counted and quoted.

10 min · Sales · Claude Cowork

Set up

Try a plugin

The Sales plugin ships with /call-summary and other voice-of-customer skills as a starting point. They are already structured to read a batch of transcripts and roll them up into named themes with counts and quotes. If your admin manages plugins and this one isn't available yet, skip this step; nothing below requires it.

Sales: 8 skills for account research, call prep, pipeline review, and account health
/call-summary: Cluster a folder of call transcripts into themes with counts and quotes
/pipeline-review: Score account health from usage, tickets, NPS, and the success plan

Connect your tools

Claude Cowork can do more when it works directly with your systems. You control permissions and access.

To set up a connector, go to Customize → Connectors in Cowork.

Salesforce: Read call notes logged to the opportunity so the themes tie back to accounts.
Google Drive

Set your working folder

Drag the files you'll use (the transcript exports, any prior themes brief, your theme taxonomy if you have one) into one folder on your machine, then point Cowork at it. Cowork reads every transcript in place and writes the themes brief back to the same folder. If you run this every quarter, create a Cowork project from that folder so your taxonomy, instructions, and memory stay attached.

Calls / 2026-Q1
File                        Date            Size
northwind-2026-01-14.txt    Jan 14, 2026    42 KB
acme-2026-02-03.txt         Feb 3, 2026     38 KB
globex-2026-03-11.txt       Mar 11, 2026    51 KB
themes-taxonomy.docx        Jan 6, 2026     18 KB

In Cowork’s chat bar: Calls / 2026-Q1
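
The transcripts in this folder carry the account and call date in the filename, which makes it easy to trace a quote back to a call. Here is a minimal sketch of an optional check you could run before pointing Cowork at the folder, assuming your exports follow the same account-YYYY-MM-DD.txt pattern. The helpers parse_name and unmatched_transcripts are hypothetical, and Cowork is not assumed to require this naming.

```python
import re
from datetime import date
from pathlib import Path
from typing import Optional

# Assumption: transcripts are named account-YYYY-MM-DD.txt, as in the listing.
NAME_RE = re.compile(r"(?P<account>.+)-(?P<date>\d{4}-\d{2}-\d{2})\.txt")


def parse_name(filename: str) -> Optional[tuple[str, date]]:
    """Hypothetical helper: return (account, call date), or None if the name doesn't fit."""
    match = NAME_RE.fullmatch(filename)
    if match is None:
        return None
    try:
        return match["account"], date.fromisoformat(match["date"])
    except ValueError:
        # The shape matched but the date is impossible, e.g. month 13.
        return None


def unmatched_transcripts(folder: Path) -> list[str]:
    """Hypothetical helper: list .txt files whose account and date can't be read."""
    return sorted(p.name for p in folder.glob("*.txt") if parse_name(p.name) is None)
```

Any name the check returns is worth renaming first, so its quotes can be attributed to the right account.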

The prompt

Copy this into Claude Cowork

Read every transcript in this folder and cluster what customers are saying into themes. For each theme give me the count, the best one-line quote, and which accounts said it. Write the one-page themes brief to the folder for product and marketing.

Working folder: Calls / 2026-Q1
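
To make the requested output concrete, here is a minimal sketch of the record the prompt asks for per theme: a count, one quote, and the accounts behind it. It swaps in plain keyword matching for clustering and treats the shortest matching line as the "best" quote; both are simplifying assumptions, not how Cowork does it. TAXONOMY, Theme, tally, and the sample calls are all made up for illustration.

```python
from dataclasses import dataclass, field

# Hypothetical taxonomy: theme name -> lowercase keywords that signal it.
TAXONOMY = {
    "pricing": ("price", "discount"),
    "onboarding": ("onboarding", "setup"),
}


@dataclass
class Theme:
    """Hypothetical record holding the three things the prompt asks for."""
    count: int = 0
    quote: str = ""
    accounts: set[str] = field(default_factory=set)


def tally(calls: list[tuple[str, str]]) -> dict[str, Theme]:
    """Hypothetical helper: roll (account, transcript text) pairs up into themes."""
    themes: dict[str, Theme] = {}
    for account, text in calls:
        for name, keywords in TAXONOMY.items():
            hits = [
                line.strip()
                for line in text.splitlines()
                if any(keyword in line.lower() for keyword in keywords)
            ]
            if not hits:
                continue
            theme = themes.setdefault(name, Theme())
            theme.count += 1  # Assumption: count each call once, not each mention.
            theme.accounts.add(account)
            # Assumption: the shortest matching line makes the best one-liner.
            candidates = hits + ([theme.quote] if theme.quote else [])
            theme.quote = min(candidates, key=len)
    return themes


# Made-up sample calls.
result = tally([
    ("account-a", "The price jumped at renewal.\nSetup took a month."),
    ("account-b", "We would need a discount before we expand."),
])
```

The prompt says "the count" without saying what is counted. If it matters to your readers, state whether you mean calls, accounts, or mentions, since one talkative customer can inflate a mention count.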

Why this works

Prompt

Ask for the evidence behind each finding. Requesting "the count, the best one-line quote, and which accounts said it" backs each theme with proof, so product and marketing can size it and hear it in the customer's words.

Prompt

Name the audience. "For product and marketing" tells Cowork to write a brief, not a spreadsheet, and to lead with what those teams act on rather than a raw dump of clusters.

Prompt

Set a length limit. Asking for a one-page brief forces ranking by frequency, so the long tail of one-off mentions doesn't bury the three themes that matter.

Source

Keep source and output in one folder. Every transcript sits in the working folder, so Cowork reads the full quarter in one pass and writes the brief back next to the source files for traceability.
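
The length limit and the shared folder can be sketched together: rank themes by frequency, keep only what fits on a page, and save the result beside the transcripts. This is a minimal sketch of the idea, not Cowork's implementation. The five-theme cap, the themes-brief.md filename, the input fields, and write_brief are all assumptions.

```python
from pathlib import Path

MAX_THEMES = 5  # Assumption: roughly what fits on one page.
BRIEF_NAME = "themes-brief.md"  # Hypothetical output filename.


def write_brief(folder: Path, themes: list[dict]) -> Path:
    """Hypothetical helper: each theme has name, count, quote, and accounts keys."""
    # Highest count first; ties fall back to the name so reruns are stable.
    ranked = sorted(themes, key=lambda t: (-t["count"], t["name"]))
    top, tail = ranked[:MAX_THEMES], ranked[MAX_THEMES:]

    lines = [f"Themes brief: {folder.name}", ""]
    for theme in top:
        accounts = ", ".join(sorted(theme["accounts"]))
        lines.append(f"{theme['name']} ({theme['count']}): {accounts}")
        lines.append(f"  \"{theme['quote']}\"")
    if tail:
        # Collapse the long tail into a single line instead of dropping it.
        lines += ["", "Also mentioned: " + ", ".join(t["name"] for t in tail)]

    # Write next to the source transcripts for traceability.
    path = folder / BRIEF_NAME
    path.write_text("\n".join(lines) + "\n", encoding="utf-8")
    return path
```

Keeping the tail as one line preserves the one-off mentions for anyone who wants them without letting them compete with the top themes.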

Get a better draft

Practice

Add an example to match. Drop a brief you like into the folder and Cowork matches its structure and voice.

Practice

Ask it to flag uncertainty. Add "flag anything you're not confident about" so you know where to look first when you review the draft.

Make Cowork work for you

A plugin skill is a starting point; customize it with your own practices and expertise. After a few minutes of conversation, it runs with your standards from then on.

Make what we've done in this task so far into a skill, or edit the /call-summary skill with my feedback.

Working folder: Calls

Make it repeatable

Run it as the quarter closes

Themes are most useful when they land before planning, not after. Type /schedule in the prompt, or open Scheduled in the Cowork sidebar, and the customized skill reads the quarter's folder and writes the brief as soon as the new quarter folder appears.

/schedule Every Monday at 9am, if a new quarter folder exists under Calls, run /call-summary on the previous quarter's folder and write the themes brief there. Include a section on what's new versus last quarter.

Working folder: Calls

Scheduled task (Active): Quarterly call themes

Runs /call-summary on the previous quarter's transcript folder and writes the one-page brief, with a section on what's new versus last quarter.

Every Monday at 9:00 AM
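
The condition in the scheduled prompt can be sketched as a small check plus a comparison of theme names. This is a minimal sketch of the logic, not what the scheduler runs, and it assumes quarter folders are named like 2026-Q1. The prompt doesn't say what should happen on later Mondays in the same quarter, so the sketch adds a skip when a brief already exists; that guard, the themes-brief.md filename, and both helpers are hypothetical.

```python
import re
from pathlib import Path
from typing import Optional

QUARTER_RE = re.compile(r"\d{4}-Q[1-4]")  # Assumption: folders look like 2026-Q1.
BRIEF_NAME = "themes-brief.md"  # Hypothetical output filename.


def folder_to_brief(calls_dir: Path) -> Optional[Path]:
    """Hypothetical helper: return the quarter folder that needs a brief, if any."""
    # YYYY-Qn names sort chronologically as plain strings.
    quarters = sorted(
        (p for p in calls_dir.iterdir() if p.is_dir() and QUARTER_RE.fullmatch(p.name)),
        key=lambda p: p.name,
    )
    if len(quarters) < 2:
        return None  # No newer folder yet, so there is no closed quarter to brief.
    previous = quarters[-2]
    # Assumed guard: don't rewrite the same brief every Monday.
    if (previous / BRIEF_NAME).exists():
        return None
    return previous


def new_themes(current: list[str], prior: list[str]) -> list[str]:
    """Hypothetical helper: theme names present now but absent the quarter before."""
    return sorted(set(current) - set(prior))
```

The guard has a tradeoff: a brief you wrote by hand mid-quarter would also cause a skip. The name comparison only works if theme names stay consistent between quarters, which is what the taxonomy file is for.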

Share with your teammates

Your customized /call-summary now carries your taxonomy, your segment splits, and your brief format. Share it so anyone on the customer success (CS) or sales team can run it on their own calls and product hears the same theme names from every region.

Going forward