When an alert pages the on-call engineer, the first job is to find out whether it is real and what changed. The engineer reads dashboards, logs and recent deploys before deciding anything, sometimes from a phone at night.
Add Claude Tag to the on-call channel and connect monitoring, paging and the code host. With proactive replies on, Claude picks up each paging alert that tags it, so no one on the team has to. Give it the job and the runbook once as a standing responsibility, and it posts what broke, why it broke and a proposed fix in the alert's thread. Anyone on the team can reply in that thread to correct it. Claude runs the rollback only after the on-call engineer approves it there, then opens the fix as a draft pull request.
Set up
What to ask Claude, and what it does
Send your standing instruction once, as a new message in your on-call channel. Claude saves it for the channel and, from then on, investigates each paging alert that tags it. In the message, say who to mention when something breaks, say that Claude must wait for a person's approval before a rollback, and link your runbook and owner list if they are not already in the channel.
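One way to make sure the message covers each of those points is to fill in a template. This is a minimal sketch: the wording, the build_instruction helper and the example.com links are all hypothetical placeholders, not required phrasing.

```python
from string import Template

# Hypothetical wording; adapt it to your team's own conventions.
INSTRUCTION = Template(
    "@Claude Investigate each paging alert in this channel that tags you. "
    "Reply in the alert's thread with what broke, why and a proposed fix. "
    "Mention $who when something breaks. "
    "Wait for a person's approval in the thread before you run a rollback.\n"
    "Runbook: $runbook\n"
    "Owner list: $owners"
)


def build_instruction(who: str, runbook: str, owners: str) -> str:
    """Hypothetical helper: fill in the three team-specific parts."""
    return INSTRUCTION.substitute(who=who, runbook=runbook, owners=owners)


# Placeholder links, not real documents.
message = build_instruction(
    who="whoever is on call",
    runbook="https://example.com/runbook",
    owners="https://example.com/owners",
)
print(message)
```

Naming a role ("whoever is on call") instead of a person keeps the instruction valid when the rotation changes.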
One Tuesday morning, the alert integration posted two alerts. Nobody on the team tagged Claude. It replied in the checkout alert's thread and covered both.
The alert integration includes @Claude in each alert. With Respond automatically on, Claude replied without a person tagging it. It mentioned Sana because the instruction says to mention whoever is on call.
Before approving, open the linked pull request and the latency dashboard and check that the deploy came before the latency rise.
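That check is a comparison of two timestamps. A minimal sketch, assuming you have read the deploy time and a few latency samples off the dashboard; the function names, the 500 ms threshold and the sample values are made up for illustration.

```python
from datetime import datetime, timedelta, timezone
from typing import Optional

Sample = tuple[datetime, float]  # (timestamp, latency in ms)


def first_rise(samples: list[Sample], threshold_ms: float) -> Optional[datetime]:
    """Hypothetical helper: time of the earliest sample above the threshold."""
    for timestamp, latency_ms in sorted(samples):
        if latency_ms > threshold_ms:
            return timestamp
    return None


def deploy_precedes_rise(
    deploy_at: datetime, samples: list[Sample], threshold_ms: float
) -> bool:
    """True only if latency rose and the deploy came strictly before the rise."""
    rise_at = first_rise(samples, threshold_ms)
    return rise_at is not None and deploy_at < rise_at


# Made-up samples, one every five minutes, starting before the deploy.
start = datetime(2025, 1, 14, 9, 0, tzinfo=timezone.utc)
samples = [
    (start + timedelta(minutes=5 * i), ms)
    for i, ms in enumerate([180.0, 190.0, 185.0, 720.0, 900.0])
]
deploy_at = start + timedelta(minutes=12)
print(deploy_precedes_rise(deploy_at, samples, threshold_ms=500.0))
```

The order can rule a deploy out but cannot prove it guilty. If latency was already high before the deploy, rolling it back is unlikely to help.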
Follow-ups
Approve the rollback from the thread
Anyone in the alert's thread can answer or correct Claude there (reply in the thread to steer). When the on-call engineer approves, Claude runs the runbook's rollback step through the channel's deploy connection and confirms the recovery. Later it posts the fix as a draft pull request with an incident summary page.
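The rule separates who can steer from who can approve. This sketch models only that rule and is not how Claude Tag is built; the Reply type, the names and the exact phrases "approve rollback" and "hold" are assumptions.

```python
from dataclasses import dataclass


@dataclass(frozen=True)
class Reply:
    """Hypothetical model of one message in the alert's thread."""

    author: str
    text: str


def rollback_approved(replies: list[Reply], on_call: str) -> bool:
    """Return the on-call engineer's most recent decision, oldest reply first."""
    approved = False
    for reply in replies:
        if reply.author != on_call:
            continue  # Others can steer the investigation but not approve.
        text = reply.text.strip().lower()
        # Exact-phrase matching is a simplification assumed for this sketch.
        if text == "approve rollback":
            approved = True
        elif text == "hold":
            approved = False
    return approved


thread = [
    Reply("teammate", "approve rollback"),  # Ignored: not the on-call engineer.
    Reply("on_call_engineer", "Approve rollback"),
]
print(rollback_approved(thread, on_call="on_call_engineer"))
```

The default is not to roll back, so silence from the on-call engineer never counts as approval.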
Check the alerting dashboard on a schedule
A routine can compare the alerting dashboard with its state at the last check and post the same investigation for anything new. That way, a problem that builds slowly and pages nobody is still investigated. It posts only when something changed.
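The comparison amounts to diffing two snapshots. A minimal sketch, assuming each snapshot maps a monitor name to a state; the states ("ok", "warn"), the monitor names and both functions are hypothetical, not the routine's actual code.

```python
from typing import Optional

Snapshot = dict[str, str]  # Assumed shape: monitor name -> state.


def to_investigate(previous: Snapshot, current: Snapshot) -> list[str]:
    """Monitors that are unhealthy now and are new or in a different state."""
    return sorted(
        name
        for name, state in current.items()
        if state != "ok" and previous.get(name) != state
    )


def run_check(previous: Snapshot, current: Snapshot) -> tuple[Optional[str], Snapshot]:
    """Return the post to send (None means stay quiet) and the state to save."""
    names = to_investigate(previous, current)
    post = "Investigate: " + ", ".join(names) if names else None
    return post, dict(current)


# Made-up dashboard states for two consecutive checks.
last_check = {"checkout-latency": "ok", "queue-depth": "warn"}
now = {"checkout-latency": "ok", "queue-depth": "warn", "disk-usage": "warn"}
post, saved = run_check(last_check, now)
print(post)  # Investigate: disk-usage
```

Saving the current snapshot after each run is what keeps an unchanged warning from being posted again.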
Post the on-call handoff every Monday
Claude can post the handoff for the incoming on-call engineer as a scheduled routine. It builds the handoff from the week's alert threads in this channel, so the next person starts with what happened and what is still open. Include a time zone in your message so the schedule is unambiguous.
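As a rough model, the handoff is the last seven days of threads, split into open and resolved. In this sketch the AlertThread type, the layout, the thread titles and the fixed UTC-5 offset are assumptions, not Claude's actual format.

```python
from dataclasses import dataclass
from datetime import datetime, timedelta, timezone


@dataclass(frozen=True)
class AlertThread:
    """Hypothetical summary of one alert thread."""

    title: str
    opened_at: datetime  # Time-zone-aware, so comparisons are unambiguous.
    resolved: bool


def build_handoff(threads: list[AlertThread], now: datetime) -> str:
    """List the past week's threads, open ones first, oldest first in each group."""
    start = now - timedelta(days=7)
    week = sorted(
        (t for t in threads if start <= t.opened_at <= now),
        key=lambda t: t.opened_at,
    )
    lines = [f"Handoff as of {now:%Y-%m-%d %H:%M %Z}"]
    for heading, resolved in (("Still open:", False), ("Resolved:", True)):
        lines.append(heading)
        lines.extend(f"- {t.title}" for t in week if t.resolved == resolved)
    return "\n".join(lines)


# Assumed fixed offset; it does not follow daylight saving changes.
est = timezone(timedelta(hours=-5), "EST")
monday = datetime(2025, 1, 13, 9, 0, tzinfo=est)
threads = [
    AlertThread("Checkout latency", monday - timedelta(days=6), resolved=True),
    AlertThread("Queue backlog", monday - timedelta(days=1), resolved=False),
    AlertThread("Old disk alert", monday - timedelta(days=10), resolved=True),
]
handoff = build_handoff(threads, monday)
print(handoff)
```

The time zone matters twice: it fixes when "Monday morning" is, and it sets the edges of the seven-day window.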
Ask Claude which routines are set up in this channel
Claude lists a channel's routines when asked, and anyone in the channel can change or disable one by naming it (manage standing work).
Tips
Tailor Claude's proactive replies in high-volume channels
With proactive replies on, Claude looks at every new post in the channel. That suits a channel where each new message is an alert someone would investigate anyway. It still works in noisier channels, such as a busy feed of warnings or deploy notices. In that case, tell Claude in a message which types of posts to look into and which to ignore.
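It can help to write the rule down precisely before you phrase it for Claude. This sketch shows the kind of rule such a message describes; the post types and the should_investigate function are hypothetical, and you would still give Claude the rule as an ordinary message.

```python
# Hypothetical post types the team has decided are routine noise.
IGNORE = {"warning", "deploy-notice"}


def should_investigate(post_type: str) -> bool:
    """Skip only listed types, so anything unlisted is still looked into."""
    return post_type.strip().lower() not in IGNORE


feed = ["deploy-notice", "page", "warning", "new-alert-type"]
picked = [post for post in feed if should_investigate(post)]
print(picked)  # ['page', 'new-alert-type']
```

Listing what to ignore, rather than only what to investigate, means a new kind of alert is noisy at worst instead of missed.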
Decide what Claude is allowed to change
What Claude can do through a channel's tool connection depends on the access and permissions your admin grants it there. In the on-call channel, those permissions decide whether Claude runs the rollback step itself or writes it out for a person to run.
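Approval and permission are separate checks. A minimal sketch of how they combine; the permission name "deploy:rollback" and the rollback_action function are invented for illustration and are not real Claude Tag settings.

```python
# Hypothetical permission name, not an actual setting.
ROLLBACK_PERMISSION = "deploy:rollback"


def rollback_action(approved: bool, granted: set[str]) -> str:
    """Pick the next step from the approval and the admin-granted permissions."""
    if not approved:
        return "wait for approval"
    if ROLLBACK_PERMISSION in granted:
        return "run the rollback step"
    return "write out the step for a person to run"


# Approved, but the connection only has (hypothetical) read access.
print(rollback_action(approved=True, granted={"deploy:read"}))
```

In this model, approval in the thread never widens what the admin granted.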
Related resources
- Learn more in the Introduction to Claude Tag course.
- Get started with Claude Tag: add @Claude to a channel and see what it can read there.
- Watch monitors and alerts: the Claude Tag docs on watching monitors and alerts.
- Claude on call: How Claude Tag serves as Anthropic's first responder for CI/CD failures: how Anthropic's engineering team runs this in its CI on-call channel.