Turn emails into an event tracker

Build an event tracker by extracting dates, locations, and logistics from email threads.

15 min | Claude

1. Describe the task

Claude connects to external tools like your email to access information at its source. It then processes many unstructured messages at once, extracts specific details even when they arrive in varied formats, and turns them into outputs you can use immediately, like spreadsheets.

Tell Claude which speaker information to pull from your inbox and what to build with it.

I'm organizing our annual conference in March and sent speaker invitations about three weeks ago to around 45 people. Used "Speaker Invitation: Summit 2025" in the subject but people replied with all different subject lines - some just said "sounds great," others replied to old email threads we had going.

Search my Gmail for speaker confirmations and extract their name and company, what session topic they confirmed, time preference if mentioned, A/V needs, travel arrangements if they brought it up, whether they've sent their bio and headshot

We're locking in the agenda next week. Build me a tracker with formulas, color-coded cells, and clear sections. Make the spreadsheet look like a boutique design studio created a data visualization piece, not like someone filled out an Excel template. The typography and color should look editorial and refined with modern professionalism. Include professional spreadsheet elements like frozen headers, sortable columns, and working formulas.
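You don't need to write code for any of this, but it can help to picture the fields in that prompt as one row per speaker. Here is a minimal sketch, assuming hypothetical names (SpeakerRecord, to_csv, and the field names) and made-up sample data. It is not how Claude stores the results internally.

```python
import csv
import io
from dataclasses import asdict, dataclass, fields
from typing import Optional


@dataclass
class SpeakerRecord:
    """One tracker row. Hypothetical field names mirroring the prompt's list."""
    name: str
    company: str
    session_topic: str
    time_preference: Optional[str] = None  # None = not mentioned in the email
    av_needs: Optional[str] = None
    travel: Optional[str] = None
    bio_received: bool = False
    headshot_received: bool = False


def to_csv(records):
    """Serialize records to CSV text; None values become blank cells."""
    buffer = io.StringIO()
    columns = [f.name for f in fields(SpeakerRecord)]
    writer = csv.DictWriter(buffer, fieldnames=columns, lineterminator="\n")
    writer.writeheader()
    for record in records:
        writer.writerow(asdict(record))
    return buffer.getvalue()


# Made-up sample rows, for illustration only.
speakers = [
    SpeakerRecord("Speaker A", "Company X", "Topic 1", "Morning", bio_received=True),
    SpeakerRecord("Speaker B", "Company Y", "Topic 2"),
]
print(to_csv(speakers))
```

Leaving optional fields blank, rather than guessing a value, keeps "not mentioned" visibly different from a confirmed answer.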

2. Give Claude context

Give Claude access to your email so it can search for and collect the relevant information.

Required context

In the connectors directory, enable the Gmail integration and make sure it is toggled on in the chat bar. This allows Claude to search through your recent emails, extract details related to your upcoming event, and organize the logistics you're tracking.

3. What Claude creates

Claude searches your inbox for the confirmation emails, reads through each response to find the specific details you requested, and structures all of the answers into a spreadsheet.

I found 38 speaker confirmations in your inbox. Here's your coordination tracker:

Overview:

  • 38 speakers confirmed for 32 sessions (6 panels with multiple presenters)
  • Morning slots: 14 sessions | Afternoon slots: 18 sessions
  • 8 sessions have complex A/V (live demos or video) - need rehearsal time
  • 24 sessions are standard slide presentations
  • 11 speakers still need to send bios and headshots

Speaker Directory tab: Everyone's listed with name, company, session title, time preference, and A/V requirements. Bio status is color-coded - green if submitted, yellow if pending. Travel arrangements noted where people mentioned them.

Production Overview: Session counts by time slot with automatic formulas. Technical requirements broken down by complexity (high/medium/standard) so you can assign rooms strategically. The 8 high-complexity sessions should go in your main room with full production support.

Technical Production sheet: Formatted for your A/V vendor - lists sessions needing rehearsal, equipment requirements, and complexity scores. Clean enough to send directly to your tech team.

Materials Tracking: Shows the 11 speakers who haven't submitted bios yet, with their contact info. Sorted by when they're presenting so you can prioritize Day 1 speakers for immediate follow-up.
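The overview counts speakers and sessions separately because panels put several speakers in one session: 38 speakers across 32 sessions adds up if each of the 6 panels has two presenters. A minimal sketch of that logic, assuming hypothetical column names and made-up rows, and assuming session titles are unique:

```python
from collections import Counter

# Hypothetical columns and made-up rows; Speakers B and C share a panel.
rows = [
    {"speaker": "Speaker A", "session": "Keynote", "slot": "Morning",
     "av": "High", "day": 1, "bio": True},
    {"speaker": "Speaker B", "session": "Panel", "slot": "Afternoon",
     "av": "Standard", "day": 2, "bio": False},
    {"speaker": "Speaker C", "session": "Panel", "slot": "Afternoon",
     "av": "Standard", "day": 2, "bio": True},
    {"speaker": "Speaker D", "session": "Demo", "slot": "Morning",
     "av": "High", "day": 1, "bio": False},
]


def summarize(rows):
    """Count speakers per row, but slots and A/V levels once per session."""
    # Assumption: titles are unique, and co-presenters share slot and A/V level.
    sessions = {r["session"]: r for r in rows}
    presenters = Counter(r["session"] for r in rows)
    return {
        "speakers": len(rows),
        "sessions": len(sessions),
        "panels": sum(1 for n in presenters.values() if n > 1),
        "by_slot": Counter(s["slot"] for s in sessions.values()),
        "by_av": Counter(s["av"] for s in sessions.values()),
    }


def missing_bios(rows):
    """List speakers without a bio, earliest presentation day first."""
    pending = [r for r in rows if not r["bio"]]
    return [r["speaker"] for r in sorted(pending, key=lambda r: r["day"])]


print(summarize(rows))
print(missing_bios(rows))  # ['Speaker D', 'Speaker B']
```

As a quick check on any tracker, the slot counts and the A/V counts should each add up to the session total, as 14 + 18 and 8 + 24 both do for 32.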

4. Follow-up prompts

Continue the conversation with Claude to refine, expand, or explore further.

Add events to your calendar

With Google Calendar connected, Claude can turn rows in your event tracker into events and add them directly to your calendar.

Create calendar events for each confirmed speaker session on [conference dates]. Extract the speaker name, session title, and duration from the tracker and add a basic schedule to my calendar so I can start visualizing logistics.
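To show what "name, title, and duration" needs to become on a calendar, here is a minimal sketch that writes an iCalendar (.ics) file instead of using the Google Calendar connector. It assumes a single room with back-to-back sessions, a placeholder start date, and hypothetical helper names and sample data. It also skips the line folding that the format requires for long lines.

```python
import uuid
from datetime import datetime, timedelta, timezone


def escape(text):
    """Escape backslashes, semicolons, commas, and newlines in iCalendar text."""
    for ch in ("\\", ";", ","):  # backslash first so it is not escaped twice
        text = text.replace(ch, "\\" + ch)
    return text.replace("\n", "\\n")


def build_ics(sessions, start):
    """Lay out (speaker, title, minutes) tuples back to back from start."""
    fmt = "%Y%m%dT%H%M%S"
    stamp = datetime.now(timezone.utc).strftime(fmt) + "Z"
    lines = ["BEGIN:VCALENDAR", "VERSION:2.0", "PRODID:-//Example//Tracker//EN"]
    for speaker, title, minutes in sessions:
        end = start + timedelta(minutes=minutes)
        lines += [
            "BEGIN:VEVENT",
            f"UID:{uuid.uuid4()}",
            f"DTSTAMP:{stamp}",
            # No time zone suffix: these are "floating" local times.
            f"DTSTART:{start.strftime(fmt)}",
            f"DTEND:{end.strftime(fmt)}",
            f"SUMMARY:{escape(f'{title} ({speaker})')}",
            "END:VEVENT",
        ]
        start = end  # assumption: one room, no breaks between sessions
    lines.append("END:VCALENDAR")
    return "\r\n".join(lines) + "\r\n"


# Placeholder date and made-up sessions; substitute your conference dates.
schedule = [("Speaker A", "Topic 1", 45), ("Speaker B", "Topic 2, Part 1", 30)]
ics = build_ics(schedule, datetime(2025, 3, 1, 9, 0))
print(ics)
```

Durations alone don't fix a schedule, so mention start times, breaks, and rooms in your prompt if you already know them.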

Draft follow-up messages

Claude can help with the repetitive work of drafting similar emails for multiple recipients, while you review, personalize, and send each one.

For the 11 speakers missing bios, write friendly follow-up emails that reference their specific session topic and deadline. For the 8 sessions with complex A/V needs, draft separate emails about scheduling rehearsal time with our tech team.
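That request splits the tracker into two groups, and one speaker can land in both. A minimal sketch of the routing, assuming hypothetical column names, placeholder addresses and wording, and one draft per speaker. It only builds drafts and sends nothing.

```python
from email.message import EmailMessage


def make_draft(to, subject, body):
    """Build an unsent message for review."""
    msg = EmailMessage()
    msg["To"] = to
    msg["Subject"] = subject
    msg.set_content(body)
    return msg


def follow_ups(rows, deadline):
    """Draft a bio reminder and/or a rehearsal request for each speaker row."""
    drafts = []
    for r in rows:  # hypothetical keys: name, email, session, bio, av
        if not r["bio"]:
            drafts.append(make_draft(
                r["email"],
                f"Bio for {r['session']}",
                f"Hi {r['name']}, could you send your bio for "
                f"{r['session']} by {deadline}?",
            ))
        if r["av"] == "High":  # separate check, so both drafts can apply
            drafts.append(make_draft(
                r["email"],
                f"Rehearsal for {r['session']}",
                f"Hi {r['name']}, when could you rehearse "
                f"{r['session']} with our tech team?",
            ))
    return drafts


# Made-up rows, for illustration only.
rows = [
    {"name": "Speaker A", "email": "a@example.com", "session": "Demo",
     "bio": False, "av": "High"},
    {"name": "Speaker B", "email": "b@example.com", "session": "Keynote",
     "bio": True, "av": "Standard"},
]
drafts = follow_ups(rows, deadline="[deadline]")
for d in drafts:
    print(d["To"], "|", d["Subject"])
```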

Ensure spreadsheets are dynamic

If Claude created a spreadsheet with hardcoded totals, ask it to rebuild those sections with dynamic formulas that update automatically.

The speaker count and session totals should use formulas like =COUNTIF() and =SUMIF(), not static numbers. When I add new speakers or update session types, I need everything to recalculate automatically.
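Formulas only keep up with new rows if their ranges include those rows. Here is a minimal sketch that builds formula text using whole-column ranges. It assumes a hypothetical layout: speaker names in column A of Speaker Directory under one header row, plus a Sessions sheet with one row per session, the time slot in column B, and the duration in minutes in column D.

```python
def column(sheet, col):
    """Return a whole-column reference such as 'Sessions'!B:B."""
    escaped = sheet.replace("'", "''")  # apostrophes are doubled in sheet names
    return f"'{escaped}'!{col}:{col}"


def text(value):
    """Return a formula string literal, doubling any embedded quotes."""
    return '"' + value.replace('"', '""') + '"'


def countif(sheet, col, value):
    """Count rows whose col matches value."""
    return f"=COUNTIF({column(sheet, col)},{text(value)})"


def sumif(sheet, col, value, sum_col):
    """Add up sum_col for rows whose col matches value."""
    return f"=SUMIF({column(sheet, col)},{text(value)},{column(sheet, sum_col)})"


# Hypothetical sheet layout; adjust the letters to match your file.
formulas = {
    # Subtract 1 for the assumed single header row.
    "Speakers": f"=COUNTA({column('Speaker Directory', 'A')})-1",
    "Morning sessions": countif("Sessions", "B", "Morning"),
    "Morning minutes": sumif("Sessions", "B", "Morning", "D"),
}
for label, formula in formulas.items():
    print(f"{label}: {formula}")
```

Session totals come from a one-row-per-session sheet here because counting rows in the speaker list would count a panel once for each presenter.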

5. Tricks, tips, and troubleshooting

Specify how to search your inbox

Claude understands context and can find related emails even without exact keyword matches, but it needs clear direction about what you're looking for. Instead of "find important emails," try "emails from speakers about their session needs" or "customer emails mentioning billing issues in the last week." The more context you provide about what matters, the better Claude can filter what's relevant.
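When replies arrive under unrelated subject lines, sender and date are steadier clues than keywords. As a way to spot-check the results yourself, this minimal sketch builds a Gmail search string from your invitee list using the from:, after:, and { } (match any) operators. The helper name, addresses, and date are hypothetical, and this is not necessarily the query Claude runs.

```python
from datetime import date


def invitee_query(emails, sent_on):
    """Match mail from any listed invitee, limited by the invitation date."""
    if not emails:
        raise ValueError("at least one invitee address is required")
    # Braces tell Gmail to match any one of the enclosed terms.
    senders = " ".join(f"from:{address}" for address in emails)
    return f"{{{senders}}} after:{sent_on:%Y/%m/%d}"


# Placeholder addresses and date, for illustration only.
query = invitee_query(["a@example.com", "b@example.com"], date(2025, 1, 10))
print(query)  # {from:a@example.com from:b@example.com} after:2025/01/10
```

Paste the result into the Gmail search bar and compare the senders against the tracker to catch confirmations that were missed.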

Download and open the actual file, not just the preview

The preview in chat shows the basic structure, but the spreadsheet file itself has the formulas, color-coding, and formatting. Open the file to see the complete output and continue editing it.
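If the download is an .xlsx file (an assumption here), you can also check for live formulas without clicking through cells. An .xlsx file is a zip archive of XML parts, and each formula cell carries an f element. A minimal sketch, with a hypothetical helper name and a stripped-down stand-in archive rather than a full workbook:

```python
import io
import xml.etree.ElementTree as ET
import zipfile

NS = "http://schemas.openxmlformats.org/spreadsheetml/2006/main"


def count_formulas(source):
    """Map each worksheet part to its number of formula cells."""
    counts = {}
    with zipfile.ZipFile(source) as archive:  # accepts a path or file object
        for name in archive.namelist():
            if name.startswith("xl/worksheets/") and name.endswith(".xml"):
                root = ET.fromstring(archive.read(name))
                counts[name] = sum(1 for _ in root.iter(f"{{{NS}}}f"))
    return counts


# Stand-in archive (not a complete workbook): one static and one formula cell.
sheet = (
    f'<worksheet xmlns="{NS}"><sheetData><row r="1">'
    '<c r="A1"><v>38</v></c>'
    '<c r="B1"><f>A1*2</f><v>76</v></c>'
    "</row></sheetData></worksheet>"
)
demo = io.BytesIO()
with zipfile.ZipFile(demo, "w") as archive:
    archive.writestr("xl/worksheets/sheet1.xml", sheet)

print(count_formulas(demo))  # {'xl/worksheets/sheet1.xml': 1}
```

Pass the path of your downloaded file in place of the stand-in. A summary sheet that reports zero formulas likely holds hardcoded totals.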

6. Ready to try for yourself?

Connect Claude to your tools to find information in your inbox and turn it into a working spreadsheet tracker in minutes.