Turn inspiration into design plans

Turn your saved design inspiration into a personalized, cost-effective renovation plan with a balanced investment strategy.

15 min | Personal | Claude

1. Describe the task

Claude can analyze your saved inspiration images and pin down the specific aesthetic they share, so you can find matching pieces and communicate your vision to contractors. It can then search across price ranges to show you where to save and where it's worth investing.

Ask Claude to identify the style in your saved images, explain what defines it, and find materials you can actually buy. Request a spreadsheet organized by material category so you can compare cost and quality and see which choices are worth investing in.

I'm planning a kitchen reno and I've saved images of kitchens I love, but I'm overwhelmed by the choices. Figure out what style I'm going for and help me make smart purchase decisions about where to spend and where to invest.

Analyze my images and identify the style. Break down what defines it and how it differs from similar styles. Research materials across countertops, cabinets, flooring, backsplash, and hardware. Find 3-5 options per category at budget, mid-range, and premium levels with brands, pricing, quality ratings, and investment priorities.

Create a workbook with:

  • Style guide—color palette with hex codes, signature materials, style distinctions, shopping strategy
  • Material database—all options with pricing, quality scores, investment priorities color-coded
  • Three packages with material selections and auto-calculating formulas
  • ROI sheet with financial projections, splurge-vs-save guidance color-coded, implementation timeline

Use elegant formatting with premium typography (Garamond headers, Inter body) and incorporate the aesthetic's color palette into the workbook with sophisticated visual hierarchy, and gallery-level design quality.
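
To see what "auto-calculating formulas" means in practice, here is a minimal sketch of a package sheet whose totals are formulas rather than typed-in numbers. The column layout, the package_sheet helper, and every quantity and price are hypothetical placeholders, not how Claude builds the workbook.

```python
import csv
import io

# Hypothetical selections: (category, quantity, unit price in USD).
# All numbers are placeholders for illustration only.
SELECTIONS = [
    ("Countertops", 40, 75.0),
    ("Backsplash", 30, 12.0),
    ("Hardware", 25, 8.0),
]


def package_sheet(rows):
    """Return CSV text whose totals are spreadsheet formulas (hypothetical helper)."""
    buffer = io.StringIO()
    writer = csv.writer(buffer, lineterminator="\n")
    writer.writerow(["Category", "Quantity", "Unit price", "Line total"])
    # Row 1 holds the header, so data starts on spreadsheet row 2.
    for row, (category, quantity, price) in enumerate(rows, start=2):
        writer.writerow([category, quantity, price, f"=B{row}*C{row}"])
    # The grand total sums every line total in column D.
    writer.writerow(["Total", "", "", f"=SUM(D2:D{len(rows) + 1})"])
    return buffer.getvalue()


print(package_sheet(SELECTIONS))
```

Because each total refers to other cells, swapping in a new quote for one material updates both its line total and the package total.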

2. Give Claude context

Claude can analyze reference images to identify your design inspiration and find pieces that match your style and are worth the investment.

Required context

Upload your saved design inspiration images, such as Pinterest boards, screenshots of interiors you love, or photos of specific elements that catch your eye.

  • mood board screenshot (JPEG)
  • product reference image (JPEG)

Optional context

Claude can search the web to find retailers that match your design style at different price points.

3. What Claude creates

Claude provides a spreadsheet that consolidates all the research based on your preferences, including style definitions, material options by category, price comparisons, and direct links, so you can make informed decisions and edit as needed.

Done! Here's Your Kitchen Renovation Strategy

What I Created:

I identified your style (Modern Organic: clean minimalism with warm natural materials) and built you a 4-sheet workbook:

Sheet 1: Style Guide

  • Color palette with hex codes for all signature colors
  • Material hierarchy (60% foundational, 25% secondary, 15% accents)
  • Style distinctions vs. Scandinavian, Japanese, Modern Farmhouse, and Industrial
  • Retailer strategy by budget tier
  • Common mistakes to avoid

Sheet 2: Material Database (22 curated options)

  • Every category researched with real products

Sheet 3: Three Complete Packages

  • Budget ($8,540): 80% of the look; smart trades, best if selling in 3-5 years
  • Mid-Range ($24,313): 95% of the look; best ROI at 74% recovery
  • Premium ($37,748): full authentic version, for 10+ year ownership

Sheet 4: Investment Strategy & ROI

  • Financial projections with formulas
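
The package figures are easy to sanity-check. This sketch assumes that "74% recovery" means the share of the cost recouped at resale and that the "full authentic version" counts as 100% of the look; both readings and the helper names are assumptions, not formulas from the workbook.

```python
# (cost in USD, percent of the look). Premium = 100 is an assumption.
PACKAGES = {
    "Budget": (8_540, 80),
    "Mid-Range": (24_313, 95),
    "Premium": (37_748, 100),
}


def net_cost(cost, recovery_rate):
    """Cost left after resale, assuming recovery_rate is the share recouped."""
    return cost * (1 - recovery_rate)


def cost_per_extra_point(lower, upper):
    """Dollars paid per extra percentage point of the look when upgrading."""
    low_cost, low_look = PACKAGES[lower]
    high_cost, high_look = PACKAGES[upper]
    return (high_cost - low_cost) / (high_look - low_look)


print(f"{net_cost(24_313, 0.74):.2f}")                        # 6321.38
print(f"{cost_per_extra_point('Budget', 'Mid-Range'):.2f}")   # 1051.53
print(f"{cost_per_extra_point('Mid-Range', 'Premium'):.2f}")  # 2687.00
```

Under these assumptions, each point of the look beyond Mid-Range costs more than twice as much as each point gained by moving up from Budget.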

4. Follow up prompts

Continue the conversation with Claude to refine, expand, or explore further.

Conduct further research

Use Research to learn more about different products and materials before committing.

Research the quartz countertop brands in my mid-range package. What do contractors say about installation issues? Are there common staining or etching complaints after a few years? Have any of these brands had quality problems or recalls? I want to know the reality before I order.

Adjust the format

Turn your research into a clear plan to share with contractors. Claude can synthesize information from multiple formats (spreadsheets, images, style guides) into a single structured document.

Create a contractor brief document with the style breakdown, selected materials with specs and sources, budget allocation by category, must-haves versus flexible items, and key questions about their experience with these specific materials. Make it something I can send to get accurate bids.

Implement your ideas

Use your spreadsheet to map out the actual installation sequence and understand each step.

Walk me through the actual installation sequence for this renovation. What happens first, what can't start until something else is done, and where do contractors typically wait on each other? If my cabinet delivery is delayed by three weeks, what does that do to the timeline?
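
The cabinet-delay question is a dependency problem: a task starts only when everything it waits on has finished. A minimal sketch, assuming a hypothetical task order and made-up durations in calendar days; your contractor's sequence may differ.

```python
# Hypothetical schedule: task -> (duration in days, prerequisites).
# The order and durations are placeholders, not contractor guidance.
TASKS = {
    "demolition": (3, []),
    "cabinet delivery": (10, []),
    "rough-in": (5, ["demolition"]),
    "flooring": (4, ["rough-in"]),
    "cabinet install": (4, ["flooring", "cabinet delivery"]),
    "countertops": (14, ["cabinet install"]),
    "backsplash": (3, ["countertops"]),
    "hardware": (1, ["cabinet install"]),
}


def project_length(tasks, delays=None):
    """Earliest day the last task can finish, given optional per-task delays."""
    delays = delays or {}
    finish = {}

    def finish_day(name):
        if name not in finish:
            duration, prerequisites = tasks[name]
            # Start once the latest prerequisite is done (day 0 if none).
            start = max((finish_day(p) for p in prerequisites), default=0)
            finish[name] = start + duration + delays.get(name, 0)
        return finish[name]

    return max(finish_day(name) for name in tasks)


print(project_length(TASKS))                            # 33
print(project_length(TASKS, {"cabinet delivery": 21}))  # 52
```

In this made-up schedule a 21-day delivery delay moves the finish by 19 days, because the cabinets originally arrived two days before the flooring was done.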

5. Tricks, tips, and troubleshooting

Open the actual Excel file, not just the preview

The chat preview shows basic table structure, but the actual spreadsheet contains working formulas, formatting, color-coded cells, and typography that may not appear in chat. Download and open the file to see the full sheet with all formatting intact before requesting changes.
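
To confirm that the downloaded file holds live formulas rather than typed-in totals, you can also inspect it directly: an .xlsx file is a ZIP archive of XML, and cell formulas are stored in f elements. A minimal sketch, assuming the usual xl/worksheets/ layout; the count_formulas helper and the one-cell demo archive are hypothetical.

```python
import io
import re
import xml.etree.ElementTree as ET
import zipfile

NS = "http://schemas.openxmlformats.org/spreadsheetml/2006/main"


def count_formulas(xlsx):
    """Map each worksheet part to its formula count (hypothetical helper)."""
    counts = {}
    with zipfile.ZipFile(xlsx) as archive:
        for name in archive.namelist():
            # Assumes sheets live directly under xl/worksheets/.
            if re.fullmatch(r"xl/worksheets/[^/]+\.xml", name):
                root = ET.fromstring(archive.read(name))
                counts[name] = sum(1 for _ in root.iter(f"{{{NS}}}f"))
    return counts


# Build a tiny in-memory stand-in containing one formula cell.
demo = io.BytesIO()
with zipfile.ZipFile(demo, "w") as archive:
    archive.writestr(
        "xl/worksheets/sheet1.xml",
        f'<worksheet xmlns="{NS}"><sheetData><row r="1">'
        '<c r="A1"><f>SUM(B1:C1)</f></c></row></sheetData></worksheet>',
    )

print(count_formulas(demo))  # {'xl/worksheets/sheet1.xml': 1}
```

Pass the path of your downloaded workbook instead of the demo archive. A count of zero on the packages sheet suggests its totals will not update when you change a price.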

Specify design quality expectations

When you ask Claude to "Create a spreadsheet," it might default to basic formatting. For a more polished result, specify elements like custom typography, a particular color palette, color-coded priorities, clean section headers, and a tight visual hierarchy. Claude can produce this level of quality, but you need to say explicitly that design matters alongside functionality.

Track progress in a Project

Keep all your decisions, quotes, and progress organized as the renovation unfolds. Add the style guide, material choices, and budget decisions to the project's files so you can ask questions weeks later without re-explaining everything.

6. Ready to try for yourself?

Upload your inspiration images, and Claude will consolidate its research into a spreadsheet where you can identify options, compare choices, and make edits.