Turn research into presentations

Learn how to turn research into presentations that stick. Claude helps translate your findings into slide outlines and speaker notes that show what's compelling, how to structure the story, and which visuals would help, giving you a framework to build your presentation on.

15 min | Education | Claude.ai

1. Describe the task

Combine your research expertise with Claude's ability to extract themes and restructure content. You'll learn to identify compelling findings, build narrative arcs, and create clarifying visuals while Claude handles the formatting details.

Tell Claude about your presentation context, then ask it to extract key findings and create structured presentation materials from your research paper and any supporting data.

I'm uploading our group paper on sleep quality and academic performance. We have 12 minutes to present to a mixed audience of professors and students, with 4 presenters sharing the time. Analyze this research to:

  • Extract the 3-4 most compelling findings that will resonate with our audience
  • Create a logical narrative flow that builds from problem to insights to implications
  • Design visual slides that simplify complex data without losing accuracy

Then create:

A Canva slide deck outline with clean visuals, data charts, and transitions—we'll open this in Canva to refine and add our own style

Speaker notes document with minimalist design, box structures, muted color palette, and clean sans-serif hierarchy. Add elements like a split workspace/reference column layout and use a functional modernist aesthetic so this document is easy to use while preparing.

2. Give Claude context

Provide your research materials and connect tools so Claude can create visual presentation elements and structured outlines.

Required context

Upload your research paper, any research data files, and your assignment rubric. Click the (+) button in the chat bar to browse your files, or drag and drop them into the chat box.

Set up the Canva connector so Claude can generate complete slide decks that you can open and edit directly.

Enable the Google Drive integration so Claude can pull relevant files without manual uploads.

Files to upload:

  • Your completed group paper (PDF)
  • Any data files, if separate from the paper

3. What Claude creates

Claude transforms your research into presentation materials structured for clarity and impact: ready-to-edit slides outlined around sections of your research, and speaker notes that distribute content logically across presenters.

After analyzing your research, I've identified several compelling themes and connections:

1. Canva Presentation - Structured around discovered themes (ready for your refinement):

  • Slides organized by the patterns that emerged from your data
  • Visualizations that highlight unexpected correlations (sleep quality's 0.4 GPA impact connects to the 2.5x depression increase)
  • A narrative arc that builds from individual behaviors to systemic implications
  • Open in Canva to adjust design, emphasize key points, and add your own visual style

Choose your preferred design:

Design Option 1 | Design Option 2 | Design Option 3

2. DOCX Speaking Script - Maps how insights build on each other:

  • Each section reveals findings that set up and reinforce the next discovery, creating a cohesive analytical journey
  • Transitions that show how separate data points form a larger pattern when connected
  • Natural progression where each presenter's insights become foundation for the next speaker's revelations
  • Open in Word to personalize language, add your own examples, and practice your delivery style

4. Follow-up prompts

Continue the conversation with Claude to refine, expand, or explore further.

Test your understanding

Practice articulating your findings out loud to catch unclear explanations before the actual presentation. Use voice mode on your mobile device to transcribe your spoken run-through and receive feedback.

I'm going to present my main findings as I would during the actual presentation. Tell me if my explanation is clear, if I'm missing important nuances, or if I should emphasize different aspects.

Refine specific slides

Iterate on the first output by requesting alternative approaches for sections that aren't communicating effectively.

Slide 7 feels cluttered and the data visualization isn't clear. Here's what I want to communicate: [your idea]. Can you suggest three different visual approaches? I'll pick the one that fits best.

Prepare for Q&A

Ask Claude to help you anticipate likely questions so you can develop your thinking and practice your responses beforehand.

Based on this presentation, what questions might professors ask? What are potential counter-arguments or opposing viewpoints I should prepare to address? I'll give you my responses and you can help me strengthen my answers.

5. Tricks, tips, and troubleshooting

Start with what you can't explain

When preparing for a presentation, tell Claude which parts of your own research you find hard to explain. Claude can help you articulate complex concepts with clear language and relevant analogies.

Prevent formatting issues

Claude can make formatting errors, so include an explicit request in your prompt to check for mistakes. Ask Claude to verify that no text or elements overlap and to use font sizes that keep slides from becoming overcrowded.

Use Claude for the heavy lifting

Let Claude quickly outline the important sections, saving you the time you would otherwise spend copying and pasting content. After the first pass, use Claude to iterate on larger structural changes while you tweak colors and smaller details yourself.

Work iteratively

If the output isn't quite right, tell Claude specifically what to change. Claude can regenerate sections, adjust color schemes, or restructure content based on your feedback.

6. Ready to try for yourself?

Work with Claude to find the best structure for your research so you can present it with genuine understanding and clarity.