Turn text threads into researched notes

Search messages for information, research answers, and create organized notes directly in your Notes app.

15 min · Personal · Claude
[Image: example result of turning a text thread into a researched note]

1. Describe the task

Using the Model Context Protocol (MCP), Claude can connect to your everyday tools and apps. When you enable connectors, Claude pulls context directly from Messages or Notes and saves organized information back to your apps, so you don't have to copy, paste, or switch between tools.

Point Claude to a message thread. It'll find the relevant conversation, research solutions, and save the results to your notes as structured, organized information you can access anywhere.

I just got a text from Sarah asking me to bring dessert to Saturday's potluck—there will be about 15 people.

Can you read my Messages to see the full context, then help me figure out what to make? I need something that's impressive but not too complicated, travels well, and can be made Friday night since Saturday morning I'll be busy.

Research dessert options that fit those criteria, then save the recipe and shopping list to my Notes app—group the shopping list by store section so I'm not running back and forth, and include any technique tips that'll help me nail it.

To ensure correct formatting in my notes, use HTML tags to create natural line breaks. Use abbreviations and concise language so the note isn't overly long.

2. Give Claude context

Claude can connect to Messages to understand the full thread context, search the web for current dessert recipes that match what you're looking for, and save the organized recipe and shopping list directly to your Notes app.

Required context

To connect Messages and Notes, download Claude for Desktop.

Then, in the desktop app, open Settings, search for “Extensions” and click it in the results. Click “Browse extensions,” then install Read and Send iMessages and Read and Write Apple Notes. These are extensions of Claude for Desktop on a Mac, not iPhone integrations: Claude reads the threads and writes the notes on your computer, and as long as Messages and Notes sync over iCloud, your phone stays in step with no phone-side setup.

Read and Send iMessages
A desktop extension of the Claude app on a Mac. Install it from Extensions in the app's Settings.
Read and Write Apple Notes
A desktop extension of the Claude app on a Mac. Install it from Extensions in the app's Settings.

Optional context

Make sure Web Search is turned on in the chat bar so Claude can look up recipes and reviews online after reading your messages. If you have the new Claude experience, there's no web search toggle; Claude searches the web when it helps.

3. What Claude creates

Claude scans the message thread for key details, then uses Web Search to find relevant options online. Finally, it saves an organized note to your Notes app, available on any device that syncs Notes over iCloud.

Got it! I read through your messages with Sarah and picked up the important stuff—there are a couple vegetarians coming, one person needs gluten-free, and it's a casual backyard thing on Saturday afternoon.

So I looked up desserts that travel well and can be prepped ahead, since you mentioned you're busy Saturday morning. Salted Caramel Swirl Brownies would be perfect here. They're the kind of thing that looks impressive but isn't actually complicated, they taste even better the next day (so Friday night baking works great), and you can easily make a small separate batch for your gluten-free guest.

✓ I've saved a note to your Apple Notes:

"Brownies - Sarah's Party"

All your ingredients are organized by where you'll find them in the store—baking aisle, then dairy, then condiments. No running back and forth. I noted quantities and threw in some optional touches if you want to make them extra nice. Should be about 50 minutes of hands-on work plus 30 minutes in the oven. And honestly, letting them sit overnight makes them even fudgier, so Friday night timing is actually ideal. You can check your Notes app whenever you're ready to shop or bake.

Below the shopping list is the step-by-step recipe with timing notes so you know what to expect. I included tips on getting that swirl pattern right and how to test when they're done. Also added a mini-recipe for the gluten-free version using almond flour.

4. Follow-up prompts

Continue the conversation with Claude to refine, expand, or explore further.

Send replies

Ask Claude to reply to the host with what you're bringing. Claude can read your messages and send replies.

Please send Sarah a message back saying I'll bring brownies for 15 people. Let her know I can make a small gluten-free batch too.

Adapt to new information

Have Claude update the saved note when details change.

Sarah just texted that it's 25 people now. Update my Notes with 1.5x quantities for both the recipe and shopping list.
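
It helps to sanity-check the math. Going from 15 to 25 guests is a factor of 25/15, or about 1.67, while a round 1.5x covers roughly 22 people at the same portion size. Here is a minimal sketch of that scaling, assuming portions stay the same per guest. The `scale` function, the "whole" unit, and the ingredient amounts are made up for illustration; they are not the recipe Claude saves or how Claude computes it.

```python
from fractions import Fraction
from math import ceil


def scale(quantities, old_guests, new_guests):
    """Hypothetical helper: scale (amount, unit) pairs by the change in headcount."""
    factor = Fraction(new_guests, old_guests)  # exact ratio, e.g. 25/15 = 5/3
    scaled = {}
    for item, (amount, unit) in quantities.items():
        new_amount = amount * factor
        if unit == "whole":
            # Items like eggs can't be split, so round up to the next whole one.
            new_amount = Fraction(ceil(new_amount))
        scaled[item] = (new_amount, unit)
    return scaled


# Assumed placeholder amounts for 15 people, not from a real recipe.
recipe = {
    "sugar": (Fraction(3, 2), "cup"),
    "eggs": (Fraction(4), "whole"),
}

for item, (amount, unit) in scale(recipe, 15, 25).items():
    print(item, amount, unit)
# sugar 5/2 cup
# eggs 7 whole
```

Giving Claude the old and new headcount lets it work out the ratio instead of relying on a rounded multiplier.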

Try it out on other platforms

Claude can connect to a variety of your communication tools. Apply this workflow wherever you work.

My team's been chatting about a workshop in Slack. Read those messages, research venue options nearby, and save a planning timeline to my Notes.

5. Tricks, tips, and troubleshooting

Connect to your iOS or Android apps

Claude can connect to your device's system apps so you can take action directly from your conversations. As you chat, it can draft messages, emails, or calendar events and find locations using your mobile apps. The mobile app drafts new messages from your phone; reading an existing thread and writing the note, as in this walkthrough, runs through the Claude desktop app's extensions on a Mac.

Formatting for Notes

The Notes app may need a different structure than a normal file output. When creating content for Apple Notes, ask Claude to use HTML breaks for spacing between lines and sections, abbreviate to keep notes brief, and prioritize quick-reference information so the note is easy to read on a phone.
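
To picture the kind of structure you're asking for, here is a rough sketch that builds a shopping list grouped by store section, with HTML breaks between lines and a double break between sections. The `note_body` function and the items are hypothetical, and it assumes the note is written as HTML that honors `<br>` and `<b>` tags; it is not the format the extension uses internally.

```python
from html import escape


def note_body(title, sections):
    """Hypothetical helper: return an HTML string grouped by store section."""
    # An empty string in the list turns into a blank line once joined with <br>.
    lines = [f"<b>{escape(title, quote=False)}</b>", ""]
    for section, items in sections.items():
        # Assumption: bold text is enough to mark a section heading.
        lines.append(f"<b>{escape(section, quote=False)}</b>")
        # Escape &, < and > so item text isn't read as markup.
        lines.extend(escape(item, quote=False) for item in items)
        lines.append("")
    return "<br>".join(lines[:-1])  # drop the trailing blank line


# Placeholder items, abbreviated to keep the note short.
shopping = {
    "Baking": ["AP flour", "almond flour (GF)"],
    "Dairy": ["butter"],
    "Condiments": ["caramel sauce"],
}

print(note_body("Brownies - Sarah's Party", shopping))
```

Explicit `<br>` tags matter because HTML collapses plain newlines into spaces, which would run every item together on one line.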

Privacy control stays with you

Each connection you enable expands what Claude can access and where it can do work, but you stay in control. Claude reads only the conversations you allow, and it saves only to apps you've connected and given it permission to use.

6. Ready to try for yourself?

Next time you're juggling requests and scattered information, point Claude to your messages and let it find and organize the small details, saving you time and hassle.