Understand and extend an inherited spreadsheet

Understand the existing formulas and structure, then add new data while preserving the original logic.

15 min · Finance · Claude

1. Describe the task

Inherited spreadsheets carry hidden complexity: formulas that reference other formulas, assumptions buried across tabs, and calculations that cascade in undocumented ways. Before extending a model, you need to understand how it works.

Claude reads your spreadsheet's formulas and any existing documentation, then explains what it finds. It can also annotate the spreadsheet itself, adding cell comments that explain complex formulas, document assumptions, and flag unclear logic. You get both an explanation and a marked-up file you can reference later.

Once you understand the structure, Claude extends the model following the original patterns and comments any new formulas it adds.

Example prompt:

I inherited this SaaS revenue model when Marcus left. Finance needs Q1-Q3 2026 projections by Thursday. There's a Legend tab with some basics, and a few cell comments on formulas. Can you read through those, then help me understand the rest? Specifically:

  • How the four tabs connect to each other
  • What the seasonality adjustment and CAC Payback formulas are actually doing
  • Anything important that isn't documented

Add some visual elements so I can see the trends at a glance—data bars on the margins, or a column showing growth from baseline. And add comments explaining any complex formulas. Then extend the model through Q3 2026, following Marcus's patterns.

2. Give Claude context

Upload the spreadsheet so Claude can read formulas and trace cell references directly.
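To see what tracing references involves, here is a minimal sketch that maps which tabs read from which. It assumes the cells have already been loaded into a dictionary. The tab names and the Customer Metrics F4 formula come from the example model; the function name, the other cells, and their formulas are hypothetical. It is one simple way to do this, not a description of how Claude works internally.

```python
import re
from collections import defaultdict

# Matches the sheet prefix of a reference: 'Quoted Name'! or Unquoted!
# The lookbehind keeps error values such as #REF! from counting as tabs.
SHEET_REF = re.compile(r"'((?:[^']|'')+)'!|(?<![#\w.])([A-Za-z_][\w.]*)!")


def tab_dependencies(cells):
    """Hypothetical helper: map each tab to the other tabs its formulas read."""
    deps = defaultdict(set)
    for (sheet, _address), value in cells.items():
        if not (isinstance(value, str) and value.startswith("=")):
            continue  # skip hardcoded inputs
        for quoted, bare in SHEET_REF.findall(value):
            # A doubled apostrophe inside a quoted name is an escaped one.
            source = quoted.replace("''", "'") if quoted else bare
            if source != sheet:
                deps[sheet].add(source)
    return dict(deps)


# Assumption: every cell except Customer Metrics F4 is made up for illustration.
cells = {
    ("Assumptions", "B5"): 0.02,
    ("Customer Metrics", "F4"): "=E4*1.1*B$24/B$27",
    ("Customer Metrics", "F6"): "=F5*Assumptions!B5",
    ("P&L", "F3"): "='Customer Metrics'!F8*Assumptions!B9",
}

for tab, sources in tab_dependencies(cells).items():
    print(tab, "<-", sorted(sources))
# Customer Metrics <- ['Assumptions']
# P&L <- ['Assumptions', 'Customer Metrics']
```

A pattern match like this misses named ranges and can be fooled by text literals that contain an exclamation mark, so treat the result as a first map rather than a full audit.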

Required context

Make sure file creation is enabled in settings so Claude can produce an extended version with working formulas.

Click the (+) button in the chat bar to browse your files, or drag and drop the spreadsheet and any additional data files you want analyzed into the chat box.

Revenue Model (XLSX)

Optional context

Turn on Extended Thinking so Claude can work through more sophisticated layouts and logic during multi-step tasks.

3. What Claude creates

Claude explains the tab structure and hidden logic, adds sparklines to surface trends and comments to explain formulas, then extends the model. The new spreadsheet matches the original conventions so the file stays coherent.

Example response:

I've read Marcus's Legend tab and cell comments. Here's the full picture.

The color coding (from Legend):

  • Blue = hardcoded inputs you can edit
  • Black = formulas calculating within the same sheet
  • Green = formulas pulling from other tabs (change the source, these update)
  • Yellow highlight = key assumptions to review each quarter
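The first three rules depend only on a cell's contents, so they can be checked mechanically. The sketch below assumes each numeric or formula cell is available as a (value, font color) pair; the function names and all sample cells except F4 are hypothetical. Yellow highlighting is a judgment call, so it is left out.

```python
def expected_font_color(value):
    """Hypothetical helper: return the Legend color a cell's contents call for."""
    if not (isinstance(value, str) and value.startswith("=")):
        return "blue"  # hardcoded input
    # Assumption: an exclamation mark means a reference to another tab.
    return "green" if "!" in value else "black"


def color_mismatches(cells):
    """Hypothetical helper: list addresses whose color breaks the Legend."""
    return [
        address
        for address, (value, color) in cells.items()
        if expected_font_color(value) != color
    ]


# Assumption: sample cells and colors are made up, apart from the F4 formula.
cells = {
    "B5": (0.02, "blue"),
    "F4": ("=E4*1.1*B$24/B$27", "black"),
    "F6": ("=F5*Assumptions!B5", "green"),
    "F7": (1250, "black"),  # a number typed over what should be a formula
}

print(color_mismatches(cells))  # ['F7']
```

A mismatch like F7 is worth a second look, since a hardcoded value in a black cell stops updating when its inputs change.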

What the cell comments explain:

Seasonality adjustment (Customer Metrics F4): Marcus's comment reads, "The division normalizes out last quarter's seasonality before applying this quarter's." The formula =E4*1.1*B$24/B$27 computes prior quarter × growth (1.1, or 10%) × (current season ÷ prior season). The prior quarter's value already includes its own seasonal factor, so dividing it out prevents double-counting when moving from Q4's 1.15 factor to Q1's 0.88.
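A quick numeric sketch shows what the division buys. The 1.1, 1.15, and 0.88 factors come from the model; the unadjusted starting level of 100 and the function name are assumptions for illustration.

```python
GROWTH = 1.1       # growth multiplier in the F4 formula
Q4_SEASON = 1.15   # prior season
Q1_SEASON = 0.88   # current season


def next_quarter(prior, growth, current_season, prior_season):
    """Hypothetical helper mirroring =E4*1.1*B$24/B$27."""
    return prior * growth * current_season / prior_season


# Assumption: the level before seasonality is 100, so Q4 shows 115.
q4_value = 100 * Q4_SEASON

adjusted = next_quarter(q4_value, GROWTH, Q1_SEASON, Q4_SEASON)
# Without the division, Q4's seasonal lift carries into Q1.
unadjusted = q4_value * GROWTH * Q1_SEASON

print(f"{adjusted:.2f}")    # 96.80
print(f"{unadjusted:.2f}")  # 111.32
```

The adjusted figure equals 100 × 1.1 × 0.88. Skipping the division overstates Q1 by 15%, which is exactly Q4's seasonal factor.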

CAC Payback (P&L B26): The comment flags an important caveat: "Uses total S&M, not just direct acquisition costs." If S&M includes brand marketing, the payback period comes out longer than it would under a pure CAC calculation.
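The formula in B26 isn't reproduced here, so this sketch assumes a common definition: acquisition cost per new customer divided by monthly gross profit per customer. That definition, the function name, and every number are assumptions, used only to show which way the caveat pushes the result.

```python
def cac_payback_months(spend, new_customers, monthly_arpu, gross_margin):
    """Hypothetical helper; assumes a gross-margin-based payback definition."""
    cac = spend / new_customers
    monthly_gross_profit = monthly_arpu * gross_margin
    return cac / monthly_gross_profit


# Assumption: all figures below are made up for illustration.
total_sm = 1_200_000
brand_marketing = 300_000
new_customers = 100
monthly_arpu = 1_000
gross_margin = 0.80

with_total = cac_payback_months(total_sm, new_customers, monthly_arpu, gross_margin)
direct_only = cac_payback_months(
    total_sm - brand_marketing, new_customers, monthly_arpu, gross_margin
)

print(f"{with_total:.2f} months")   # 15.00 months
print(f"{direct_only:.2f} months")  # 11.25 months
```

Under this definition payback scales linearly with spend, so the gap between the two figures matches the share of S&M that isn't direct acquisition.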

What Marcus didn't document:

  • Average customer revenue: The formula (Beginning + Ending)/2 * ARPU averages customer count because customers acquired mid-quarter generate partial revenue. Not explained anywhere.
  • Headcount lag: Actual headcount in 2025 references the prior quarter's required number, modeling hiring delay. The comment mentions the lag but not why it matters for forecasting.
  • Tax edge case: MAX(Operating Income, 0) prevents negative taxes on losses. Easy to miss.
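These three patterns can be sketched as small functions. The averaging, the one-quarter lag, and the MAX floor come from the model; the function names, the 25% tax rate, and the sample numbers are assumptions.

```python
def average_customer_revenue(beginning, ending, arpu):
    """Hypothetical helper mirroring (Beginning + Ending)/2 * ARPU."""
    return (beginning + ending) / 2 * arpu


def lagged_headcount(required, opening):
    """Hypothetical helper: each quarter uses the prior quarter's requirement."""
    return [opening] + required[:-1]


def tax_expense(operating_income, rate=0.25):
    """Hypothetical helper; the 25% rate is an assumption."""
    return max(operating_income, 0) * rate  # losses are floored at zero tax


# Assumption: all sample values are made up for illustration.
print(average_customer_revenue(1000, 1100, 500))       # 525000.0
print(lagged_headcount([52, 56, 61, 65], opening=50))  # [50, 52, 56, 61]
print(tax_expense(200_000))                            # 50000.0
print(tax_expense(-50_000))                            # 0.0
```

The lag matters for forecasting because, while required headcount is rising, modeled headcount trails it by a quarter, and any costs driven by headcount trail with it.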

What I preserved:

  • All 348 original formulas and cross-sheet references
  • Legend tab and existing cell comments
  • Color coding conventions throughout

What I added:

  • Q1 2026 through Q3 2026 in columns J through L across all tabs
  • Sparklines in a "Trend" column showing patterns at a glance:
      • Line sparklines for customer counts, where Q4 spikes and Q1 dips are clearly visible
      • Column sparklines for revenue, where the varying bar heights show seasonality
      • Line sparklines with high/low markers on margins, which spot your best and worst quarters
  • "vs Q1'24" column showing growth from baseline (total customers +100%, revenue +96%)
  • Cell comments explaining undocumented patterns (revenue averaging, Q1 slowdowns, CAC methodology)
  • Comments on complex formulas I extended
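As a sketch of what extending a pattern into columns J through L can look like, this builds the seasonality formula for each new quarter. It assumes the Q1 through Q4 factors sit in B24 through B27 (inferred from F4, where B$24 is Q1 and B$27 is Q4) and that the 1.1 multiplier carries forward. The function name is hypothetical.

```python
# Assumption: Q1..Q4 seasonal factors occupy rows 24..27 of column B.
SEASON_ROW = {1: 24, 2: 25, 3: 26, 4: 27}


def seasonal_formula(prior_column, quarter, row=4, growth=1.1):
    """Hypothetical helper: build prior * growth * current / prior season."""
    prior_quarter = 4 if quarter == 1 else quarter - 1  # Q1 wraps back to Q4
    current_row = SEASON_ROW[quarter]
    prior_row = SEASON_ROW[prior_quarter]
    return f"={prior_column}{row}*{growth}*B${current_row}/B${prior_row}"


# Sanity check against the original F4 formula.
print(seasonal_formula("E", 1))  # =E4*1.1*B$24/B$27

# (new column, column to its left, quarter) for Q1 through Q3 2026.
new_columns = [("J", "I", 1), ("K", "J", 2), ("L", "K", 3)]
extended = {f"{col}4": seasonal_formula(prior, q) for col, prior, q in new_columns}

for address, formula in extended.items():
    print(address, formula)
# J4 =I4*1.1*B$24/B$27
# K4 =J4*1.1*B$25/B$24
# L4 =K4*1.1*B$26/B$25
```

Note that B$24 locks the row but not the column, so filling the formula one cell to the right would turn it into C$24. Under the assumed layout, a plain fill would point at the wrong cells.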

The sparklines show seasonality patterns—Q4 spikes, Q1 dips—without you scanning numbers. Hover over cells with red corners to see the comments. Test the model: change Enterprise churn in Assumptions and watch it cascade through all tabs.
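Here is a simplified sketch of the cascade that test should reveal. It uses the model's customer averaging, and assumes churn applies to beginning customers each quarter. That rule, the function names, and all numbers are assumptions; the workbook's actual churn logic may differ.

```python
def project_revenue(beginning, new_per_quarter, churn_rate, arpu):
    """Hypothetical helper: roll customers forward, return revenue per quarter."""
    revenue = []
    for new in new_per_quarter:
        # Assumption: churn applies to the customers held at quarter start.
        ending = beginning + new - beginning * churn_rate
        revenue.append((beginning + ending) / 2 * arpu)
        beginning = ending  # this quarter's ending feeds the next quarter
    return revenue


def vs_baseline(series):
    """Hypothetical helper: growth of each value relative to the first one."""
    return [value / series[0] - 1 for value in series]


# Assumption: all inputs are made up for illustration.
low_churn = project_revenue(1000, [100, 100, 100], churn_rate=0.02, arpu=500)
high_churn = project_revenue(1000, [100, 100, 100], churn_rate=0.05, arpu=500)
gaps = [low - high for low, high in zip(low_churn, high_churn)]

for quarter, (gap, growth) in enumerate(zip(gaps, vs_baseline(high_churn)), 1):
    print(f"Quarter {quarter}: gap {gap:,.0f}, growth from baseline {growth:.1%}")
```

With these inputs the revenue gap widens each quarter, because every ending count becomes the next beginning count. If a downstream cell doesn't move after the change, check it for a hardcoded value.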

4. Follow-up prompts

Continue the conversation with Claude to refine, expand, or explore further.

Create a changelog for what you modified

When you extend or modify a model, documenting what changed makes future handoffs cleaner and protects you if questions arise.

Can you create a summary of every change made to this file? List what was added, what formulas were extended, and what assumptions I should call out as new.
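To cross-check the summary yourself, a cell-by-cell comparison of the two versions is one option. This minimal sketch assumes both files have been loaded into dictionaries keyed by (tab, cell); the function name and the sample cells other than F4 are hypothetical.

```python
def diff_cells(before, after):
    """Hypothetical helper: group cell differences between two versions."""
    shared = before.keys() & after.keys()
    return {
        "added": sorted(after.keys() - before.keys()),
        "removed": sorted(before.keys() - after.keys()),
        "changed": sorted(key for key in shared if before[key] != after[key]),
    }


# Assumption: sample contents are made up, apart from the F4 formula.
before = {
    ("Customer Metrics", "F4"): "=E4*1.1*B$24/B$27",
    ("Assumptions", "B5"): 0.02,
}
after = {
    ("Customer Metrics", "F4"): "=E4*1.1*B$24/B$27",
    ("Customer Metrics", "J4"): "=I4*1.1*B$24/B$27",
    ("Assumptions", "B5"): 0.03,
}

for kind, keys in diff_cells(before, after).items():
    print(kind, keys)
# added [('Customer Metrics', 'J4')]
# removed []
# changed [('Assumptions', 'B5')]
```

For a pure extension, "removed" and "changed" should both be empty, so anything listed there deserves a line in the changelog.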

Update with actuals and analyze variance

The quarter closed. Now you need to replace projections with actual results and understand where the forecast diverged from reality.

Example prompt:

Q4 2025 closed at $8.2M revenue versus the $8.5M forecast. Update the model with actuals and break down the variance: how much came from customer count versus ARPU versus churn? I need to explain the miss to leadership.
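One way to split a miss like this is sequential substitution: swap each driver from forecast to actual, one at a time, and record how revenue moves. In this sketch only the $8.5M and $8.2M totals and the customer averaging come from the example. The customer counts, the ARPU values, the reading of "customer count" as new customers, and the function names are assumptions chosen to tie out to those totals.

```python
def revenue(beginning, new, churned, arpu):
    """Hypothetical helper: average customers times ARPU."""
    ending = beginning + new - churned
    return (beginning + ending) / 2 * arpu


def variance_bridge(forecast, actual, order):
    """Hypothetical helper: swap drivers to actuals in order, log each effect."""
    current = dict(forecast)
    effects = {}
    for driver in order:
        previous = revenue(**current)
        current[driver] = actual[driver]
        effects[driver] = revenue(**current) - previous
    return effects


# Assumption: driver values are made up so the totals match $8.5M and $8.2M.
forecast = {"beginning": 980, "new": 100, "churned": 60, "arpu": 8_500}
actual = {"beginning": 980, "new": 92, "churned": 72, "arpu": 8_200_000 / 990}

effects = variance_bridge(forecast, actual, order=["new", "churned", "arpu"])
for driver, amount in effects.items():
    print(f"{driver}: {amount:,.0f}")
print(f"total: {sum(effects.values()):,.0f}")
# new: -34,000
# churned: -51,000
# arpu: -215,000
# total: -300,000
```

As long as every driver that differs is in the list, the effects sum to the total variance. The split itself depends on the substitution order, so state the order when you present the breakdown.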

5. Tricks, tips, and troubleshooting

Choose Opus for complex financial models

Sonnet handles simple spreadsheets well, but inherited models with cross-sheet dependencies, where changing one assumption cascades through four tabs, benefit from Opus 5.5's deeper reasoning. The extra time per response pays off in fewer formula errors, better pattern recognition, and polished output files with working formulas, formatting, and annotations intact.

Ask Claude to annotate the file

Cell comments travel with the spreadsheet, unlike external docs that get separated and lost. Ask Claude to add comments explaining complex formulas directly in the file, so the explanation lives where you need it.

Add features to visualize patterns

Ask Claude to add sparklines or embed charts next to key metrics so trends stand out. You'll see at once which quarters spike, where margins dip, and how segments compare. When you present the model, stakeholders grasp the story without scanning rows.

6. Ready to try for yourself?

Build on existing financial models with a clear understanding of their logic. Upload an inherited spreadsheet and ask Claude to show you how it works so you can extend it with confidence.