Update your financial model after earnings

Cowork pulls the release and transcript from S&P and checks them against your financial model. You take the flags into Claude for Excel to edit the cells, then open the deck in Claude for PowerPoint to build the page.

15 min · Finance · Claude Cowork

1. Describe the task

The print drops after hours and the stock is moving. You've got the model in a folder somewhere, the release open in one tab, the transcript in another, and a PM meeting in the morning.

In Cowork, Claude pulls the earnings release and call transcript through the S&P Global connector, reads your model from the attached folder, and tells you where your forecast was off and which assumptions the transcript doesn't back up. You take that brief into Claude for Excel to make the cell changes, then open the deck in Claude for PowerPoint. The Excel-to-PowerPoint handoff carries the conversation, so Claude already knows which cells you changed when you build the page.

Claude handles the data pull and the cross-referencing; you decide which cells change. Start in Cowork with a prompt like this:

ACME just jumped 8% after hours — what's driving this? I need to update my model and build a page for tomorrow's PM meeting.

Steps:

  • Pull the earnings release and call transcript from S&P
  • Read my model in the folder and flag where my forecast was off
  • Tell me which assumptions the transcript doesn't support
  • Give me a brief I can take into Excel — cell refs, what to change, why

Show me the flags before I touch anything.

2. Give Claude context

The cross-referencing happens in Cowork, which pulls earnings data through the S&P Global connector and reads your model from the attached folder. Cell edits happen in Claude for Excel with the workbook open, and the conversation carries into Claude for PowerPoint so the deck build picks up where you left off.

Required context

Attach the portfolio folder that holds your model. Enable the S&P Global connector. Have the Claude for Excel and Claude for PowerPoint add-ins installed, since that's where the cell edits and slide builds happen.

Portfolio folder

  • ACME valuation model
  • Prior PM deck

In Cowork’s chat bar: Portfolio folder

3. What Claude creates

A brief you can act on: what moved the stock, where your forecast was off, and the exact cells to look at when you open the workbook.

What moved the stock — Q4 FY26

  • Revenue: $2.72B — beat $2.58B guide, $130M above your $2.61B forecast
  • Adj. EPS: $2.05 — beat $1.90 Street
  • Gross margin: 45.7% vs. your 42.4% implied — this is the driver

1 assumption to review

Assumptions!C7 — FY28E gross margin at 43.0%

Management didn't guide FY28 on the call. Baird asked about out-year margin durability; the CFO said "2026 is an investment year, benefits build into 2027" and offered nothing past that. The 60bp expansion in FY28E is your call, not theirs.
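One way to sanity-check the claim that gross margin is the driver is to split the gross profit beat into a revenue piece and a margin piece. This is a minimal sketch using the levels from the brief, assuming the 42.4% implied margin applies to your $2.61B revenue forecast. The function name and the choice of split are illustrative, not how Claude computes the brief.

```python
def gross_profit_bridge(rev_fcst, gm_fcst, rev_act, gm_act):
    """Hypothetical helper: split the gross profit variance into two effects."""
    # Extra revenue, valued at the margin you had forecast.
    revenue_effect = (rev_act - rev_fcst) * gm_fcst
    # Extra margin, earned on the revenue actually reported.
    margin_effect = (gm_act - gm_fcst) * rev_act
    return revenue_effect, margin_effect


# Revenue in $M. Assumption: the 42.4% margin pairs with the $2,610M forecast.
revenue_effect, margin_effect = gross_profit_bridge(2610, 0.424, 2720, 0.457)

print(f"Revenue effect: ${revenue_effect:.1f}M")  # Revenue effect: $46.6M
print(f"Margin effect: ${margin_effect:.1f}M")  # Margin effect: $89.8M
print(f"Total: ${revenue_effect + margin_effect:.1f}M")  # Total: $136.4M
```

Under this split, margin accounts for roughly two thirds of the gross profit beat. Valuing the margin effect on forecast revenue instead would move a few million between the two lines without changing which one is larger.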

In your Excel workbook

With the Claude for Excel add-in installed, paste this into the sidebar with the workbook open:

Q4 print: rev $2.72B (beat), GM 45.7% vs my 42.4%.

Flag on Assumptions!C7 — FY28E GM at 43.0%, mgmt didn't guide past FY27. Walk me through C7, then build best/base/worst scenarios on the margin range.

Once you've signed off on the cells, open the deck in Claude for PowerPoint. The conversation carries from Excel, so the page build already knows what changed.

4. Follow up prompts

Continue the conversation with Claude to refine, expand, or explore further.

Compare to your forecast

In Cowork, ask where the actuals landed against your forecast.

oh ok how does the actual number compare to what I had in my model?
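If you want to verify the answer yourself, the comparison is a variance per line: percent for dollar figures, basis points for margins. Here is a small sketch of that check. The class, the function, and the 2% and 50bp materiality thresholds are all assumptions to replace with your own.

```python
from dataclasses import dataclass

# Hypothetical materiality thresholds; set these to your own tolerance.
PCT_THRESHOLD = 2.0
BP_THRESHOLD = 50


@dataclass(frozen=True)
class LineItem:
    """Hypothetical record for one forecast line."""
    name: str
    forecast: float
    actual: float
    is_margin: bool = False


def variance(item):
    """Return (formatted variance, whether it crosses the threshold)."""
    if item.is_margin:
        # Margins compare as a difference: 1bp = 0.0001.
        bp = round((item.actual - item.forecast) * 10_000)
        return f"{bp:+d}bp", abs(bp) >= BP_THRESHOLD
    # Dollar lines compare as a percent of the forecast.
    pct = (item.actual / item.forecast - 1) * 100
    return f"{pct:+.1f}%", abs(pct) >= PCT_THRESHOLD


items = [
    LineItem("Revenue ($M)", 2610, 2720),
    LineItem("Gross margin", 0.424, 0.457, is_margin=True),
]
results = {item.name: variance(item) for item in items}

print(results["Revenue ($M)"])  # ('+4.2%', True)
print(results["Gross margin"])  # ('+330bp', True)
```

EPS is left out on purpose: the $1.90 in the brief is the Street number, not your forecast, so it belongs in a separate comparison.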

Check an assumption against the call

See whether management said anything on the call that should move a specific cell.

is my FY28 gross margin too aggressive? what did they actually say about out-year margins on the call
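A rough mechanical version of this check is to ask whether management's remarks ever reach the year your cell covers. The sketch runs a plain regex scan over the CFO quote from the brief. It assumes the calendar years spoken on the call line up with ACME's fiscal years, and the helper names are hypothetical.

```python
import re

# Matches FY28, FY28E, FY2028, and 2028; captures the last two digits.
YEAR = re.compile(r"\b(?:FY(?:20)?|20)(\d{2})E?\b")


def years_mentioned(text):
    """Hypothetical helper: return the set of four-digit years found in text."""
    return {2000 + int(yy) for yy in YEAR.findall(text)}


def year_is_covered(assumption_label, remarks):
    """True if every year in the label also appears in the remarks."""
    # Assumption: calendar years in the remarks map one-to-one to fiscal years.
    return years_mentioned(assumption_label) <= years_mentioned(remarks)


cfo_quote = "2026 is an investment year, benefits build into 2027"

print(sorted(years_mentioned(cfo_quote)))  # [2026, 2027]
print(year_is_covered("FY28E gross margin", cfo_quote))  # False
```

A scan like this only shows whether a year came up. A mention is not guidance, so a True result still means reading the passage.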

Build scenarios in the workbook

Ask for this in Claude for Excel once you've signed off on the assumptions.

ok keep the 43% — build me best/base/worst around the margin range in a new Scenarios tab
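One possible shape for that tab is a basis-point offset per case, applied to the 43.0% in Assumptions!C7. In this sketch the range is an assumption (best holds the Q4 print of 45.7%, worst falls back to 42.4%), and the $10,000M revenue is a round placeholder, not an ACME figure. What Claude builds in your workbook may be laid out differently.

```python
BASE_CELL = "Assumptions!$C$7"
BASE_GM = 0.430

# Assumed offsets in bp: best reaches 45.7%, worst drops to 42.4%.
OFFSETS_BP = {"Best": 270, "Base": 0, "Worst": -60}

# Hypothetical placeholder for FY28E revenue, in $M.
REVENUE = 10_000


def scenario_rows(base_gm, offsets_bp, revenue):
    """Hypothetical helper: (case, formula, margin, gross profit) per case."""
    rows = []
    for case, bp in offsets_bp.items():
        offset = bp / 10_000
        # The formula points at the base cell instead of hardcoding a margin.
        formula = f"={BASE_CELL}{offset:+.4f}"
        margin = base_gm + offset
        rows.append((case, formula, round(margin, 4), round(margin * revenue)))
    return rows


rows = scenario_rows(BASE_GM, OFFSETS_BP, REVENUE)
for case, formula, margin, gross_profit in rows:
    print(f"{case}: {formula} -> {margin:.1%}, ${gross_profit:,}M")
```

Writing each case as an offset from C7 means all three move together if you later change the base assumption.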

5. Tricks, tips, and troubleshooting

Ask Cowork for the Excel-ready brief

End your Cowork session by asking for a one-paragraph brief with the cell refs, then paste it into the Claude for Excel sidebar. It's tighter than scrolling back through the chat.
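The brief has a repeatable shape: the headline numbers, one sentence per flagged cell, then the ask. A minimal sketch of that template, filled with the ACME example, is here. The Flag fields and the function are hypothetical, not a format the add-in requires.

```python
from dataclasses import dataclass


@dataclass(frozen=True)
class Flag:
    """Hypothetical record for one cell to review."""
    cell: str
    label: str
    value: str
    reason: str


def excel_brief(headline, flags, ask):
    """Join the headline, the flags, and the ask into a single paragraph."""
    sentences = [headline]
    # One sentence per flag, leading with the cell reference.
    sentences += [
        f"Flag on {f.cell}: {f.label} at {f.value}, {f.reason}." for f in flags
    ]
    sentences.append(ask)
    return " ".join(sentences)


brief = excel_brief(
    "Q4 print: rev $2.72B (beat), GM 45.7% vs my 42.4%.",
    [Flag("Assumptions!C7", "FY28E GM", "43.0%", "mgmt didn't guide past FY27")],
    "Walk me through C7.",
)
print(brief)
```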

Click the cell reference

When Claude flags Assumptions!C7 in the Excel sidebar, click it and Excel jumps to that cell. Check the number before you agree to change anything.
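The habit amounts to a compare-before-write rule: an edit goes through only if the cell still holds the value the flag quoted and you've approved the change. This sketch uses a nested dict as a stand-in for the workbook. The function and the 42.5% replacement value are hypothetical and don't describe how the add-in applies edits.

```python
import math

# Stand-in for the workbook (assumption): sheet name -> cell address -> value.
workbook = {"Assumptions": {"C7": 0.430}}


def apply_change(book, ref, expected, new_value, approved):
    """Hypothetical helper: write new_value only after both checks pass."""
    sheet, cell = ref.split("!")
    current = book[sheet][cell]
    # A mismatch means the flag is stale or points at the wrong cell.
    if not math.isclose(current, expected, abs_tol=1e-9):
        raise ValueError(f"{ref} holds {current}, flag quoted {expected}")
    if not approved:
        return False
    book[sheet][cell] = new_value
    return True


# The value matches the flag, but without sign-off nothing is written.
changed = apply_change(workbook, "Assumptions!C7", 0.430, 0.425, approved=False)
print(changed, workbook["Assumptions"]["C7"])  # False 0.43
```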

Excel to PowerPoint carries the conversation

When you open the deck in Claude for PowerPoint, Claude already knows what you changed in Excel. There's no need to re-explain the print or the thesis; just say "build me the page."

Save it as a skill

The post-earnings update is the same loop every quarter. Once the Cowork conversation works, save it as a skill so you can start on the next print in one click.

6. Ready to try for yourself?

Try it on your next earnings print. Attach your model folder in Cowork, ask what moved the stock, and review the flags before anything changes.