Synthesize user interviews into findings

Themed findings and quotes from raw transcripts.

10 min · Design · Claude Cowork

Set up

Try a plugin

The Design plugin ships with /research-synthesis and other research and spec skills as a starting point, already structured to cluster observations and pull supporting quotes. If your admin manages plugins and it's not available yet, skip this step. The prompt below works without it.

Design: Skills for research synthesis, handoff specs, design critique, and accessibility review
/research-synthesis: Cluster interview transcripts into themed findings with supporting quotes
/design-handoff: Turn a design into a developer handoff spec

Connect your tools

Claude can do more when it works directly with your systems. You control its permissions and access.

Add a connector for each tool you want Claude to use.

Airtable: Read the research tracker so findings, participants, and tags stay linked to the source sessions.
Google Drive: Read transcript docs from the study folder and write the findings doc back.
Miro (optional): Drop the themes onto a board as sticky clusters for the workshop debrief.

Set your working folder

Drag the files you'll use (the raw transcripts, your discussion guide, the participant roster) into one folder on your machine, then give Claude access to it in the Claude desktop app. Claude reads from it and writes the themed findings doc back to it. If you run studies regularly, create a project from that folder so your guide, taxonomy, and memory stay attached.

Research / Onboarding-Study-Q2
P01-transcript.txt · Apr 21, 2026 · 38 KB
P02-transcript.txt · Apr 21, 2026 · 41 KB
discussion-guide.pdf · Apr 14, 2026 · 88 KB
In Cowork’s chat bar: Research / Onboarding-Study-Q2
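
Claude can only synthesize the sessions it finds in the folder, so it's worth checking the folder against your roster first. Here is a minimal sketch, assuming every transcript is named like P01-transcript.txt. The helper name and the three-person roster are hypothetical.

```python
import re

# Assumption: transcripts are named <participant ID>-transcript.txt.
TRANSCRIPT_NAME = re.compile(r"(P\d+)-transcript\.txt")


def missing_sessions(filenames: list[str], roster: list[str]) -> list[str]:
    """Hypothetical helper: roster IDs that have no transcript in the folder."""
    present = set()
    for name in filenames:
        match = TRANSCRIPT_NAME.fullmatch(name)
        if match:  # guides and other non-transcript files are ignored
            present.add(match.group(1))
    return [pid for pid in roster if pid not in present]


folder = ["P01-transcript.txt", "P02-transcript.txt", "discussion-guide.pdf"]
roster = ["P01", "P02", "P03"]  # hypothetical roster
print(missing_sessions(folder, roster))  # ['P03']
```

To check a real folder, pass os.listdir(path) as the first argument.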

The prompt

Copy this into Claude

Synthesize the interview transcripts into a research findings doc. Cluster the observations into 5-7 themes, name each plainly, support each with 2-3 verbatim quotes attributed to participant ID, and end with the open questions the team still needs to answer.

Why this works

Prompt: Give a number range. Five to seven forces real clustering, not a laundry list.

Prompt: Ask for attributed evidence. Evidence stays in the participant's words, attributed by ID.

Prompt: End on open questions. The doc tells the team what to study next.

Source: Let the folder supply the context. Every transcript is read; nothing depends on memory.
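
Because the prompt states counts and asks for verbatim quotes, much of the draft can be checked mechanically. This is a rough sketch of such a check, assuming you have already pulled the themes out of the doc into a simple structure. The Theme class, the function names, and the sample text are all hypothetical.

```python
from dataclasses import dataclass


@dataclass
class Theme:
    """Hypothetical shape for one theme in the findings doc."""
    name: str
    quotes: list[tuple[str, str]]  # (participant ID, quoted text)


def normalize(text: str) -> str:
    # Collapse whitespace so line breaks in a transcript don't hide a match.
    return " ".join(text.split())


def check_findings(
    themes: list[Theme], open_questions: list[str], transcripts: dict[str, str]
) -> list[str]:
    """Return one message per place the draft misses the prompt's rules."""
    problems = []
    if not 5 <= len(themes) <= 7:
        problems.append(f"expected 5-7 themes, got {len(themes)}")
    for theme in themes:
        if not 2 <= len(theme.quotes) <= 3:
            problems.append(f"{theme.name}: expected 2-3 quotes")
        for pid, quote in theme.quotes:
            if pid not in transcripts:
                problems.append(f"{theme.name}: unknown participant {pid}")
            elif normalize(quote) not in normalize(transcripts[pid]):
                problems.append(f"{theme.name}: quote not verbatim in {pid}")
    if not open_questions:
        problems.append("no open questions")
    return problems


# Made-up sample text, for illustration only.
transcripts = {"P01": "I skipped the tour.\nThen I got lost in settings."}
draft = [
    Theme("Tour gets skipped", [
        ("P01", "I skipped the tour. Then I got lost"),  # verbatim
        ("P01", "I ignored the tour"),  # paraphrased, so it gets flagged
    ])
]
for problem in check_findings(draft, [], transcripts):
    print(problem)
```

The check only covers form. Whether the clusters are the right ones is still a call for the researcher.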

Get a better draft

Practice: Add an example to match. Drop a findings doc you like into the folder, and Claude matches its structure and voice.

Practice: Ask it to flag uncertainty. Add "flag anything you're not confident about" to the prompt so you know where to look first when you review the draft.

Make Claude work for you

Tell Claude your own rules for this task, such as your taxonomy and your quote format, then save what you've done as a skill of your own. It takes a few minutes of conversation, and from then on the skill runs with your standards.

Make what we've done in this task so far into a skill called /interview-findings.

Review the skill, and save it if Claude hasn't already.
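
One way to review the skill is to ask whether each rule is specific enough that you could test it. The sketch here spells out two such rules in code. It is not what the saved skill looks like; the taxonomy tags, the quote format, and the function names are assumptions to swap for your own.

```python
# Assumption: a hypothetical taxonomy. Replace with your team's tags.
TAXONOMY = {"navigation", "setup-effort", "trust"}


def format_quote(pid: str, quote: str) -> str:
    """Assumed quote format: quoted text, then the participant ID in parentheses."""
    return f'"{quote.strip()}" ({pid})'


def off_taxonomy(tags: list[str]) -> list[str]:
    """Tags used in a draft that the taxonomy doesn't define, sorted."""
    return sorted(set(tags) - TAXONOMY)


print(format_quote("P02", " Setup took all morning. "))  # "Setup took all morning." (P02)
print(off_taxonomy(["trust", "pricing", "navigation"]))  # ['pricing']
```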

Make it repeatable

Share it as an artifact

A findings doc goes stale once the next round of interviews comes in. Ask Claude to publish the themes as an artifact so the product team has a single link, then re-run the skill or schedule it to refresh the content.

Publish those themes as an artifact for the product team. Keep a "what shifted since last round" note at the top.

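
A "what shifted since last round" note boils down to comparing two sets of themes. Here is one possible reading as a minimal sketch, assuming each theme maps to the participants who support it and that a theme "moved" when that count changed. Claude may compare rounds differently; the function name and sample themes are hypothetical.

```python
def what_shifted(
    previous: dict[str, set[str]], current: dict[str, set[str]]
) -> list[str]:
    """Hypothetical helper: list new, dropped, and moved themes."""
    notes = []
    for name in sorted(current.keys() - previous.keys()):
        notes.append(f"New: {name}")
    for name in sorted(previous.keys() - current.keys()):
        notes.append(f"Dropped: {name}")
    for name in sorted(previous.keys() & current.keys()):
        before, after = len(previous[name]), len(current[name])
        # Assumption: "moved" means the supporting participant count changed.
        if before != after:
            notes.append(f"Moved: {name} ({before} -> {after} participants)")
    return notes


# Made-up themes, for illustration only.
last_round = {"Tour gets skipped": {"P01"}, "Unclear pricing": {"P02"}}
this_round = {"Tour gets skipped": {"P01", "P03"}, "Slow setup": {"P03"}}
print("\n".join(what_shifted(last_round, this_round)))
```

Themes are matched by exact name, so a renamed theme shows up as one drop plus one new entry. Stable theme names keep the note readable.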

Run it after every interview day

Once the day's sessions wrap, the synthesis should start without you. Ask Claude to set up a scheduled task, or open Scheduled in the sidebar, and set /interview-findings to run each evening, picking up any new transcripts in the study folder.

Set up a scheduled task for weekdays at 6pm: check Research/Onboarding-Study-Q2 for new transcripts and re-run /interview-findings, updating the findings doc and noting which themes moved.

Scheduled task · Active
Rolling research synthesis

Each weekday at 6pm, checks the study folder for new transcripts, re-runs /interview-findings, and updates the findings doc with a note on which themes moved.

Every weekday at 6 pm · checks Research/Onboarding-Study-Q2 for new transcripts

To use a folder on your computer during a scheduled task, keep your computer on and awake with the Claude desktop app open so Claude can access it.
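
The scheduled task makes two decisions: whether it's time to run, and which transcripts are new. This sketch illustrates that logic only and is not how Claude's scheduler is built. It assumes you remember the date of the last run and the files already synthesized; both function names are hypothetical.

```python
from datetime import date, datetime, time
from typing import Optional

RUN_AT = time(18, 0)  # 6pm local time


def is_due(now: datetime, last_run: Optional[date]) -> bool:
    """True on a weekday at or after 6pm, if there was no run yet today."""
    is_weekday = now.weekday() < 5  # Monday is 0, Friday is 4
    return is_weekday and now.time() >= RUN_AT and last_run != now.date()


def new_transcripts(filenames: list[str], seen: set[str]) -> list[str]:
    """Transcript files not yet synthesized (assumes the -transcript.txt suffix)."""
    return sorted(
        name for name in filenames
        if name.endswith("-transcript.txt") and name not in seen
    )


files = ["P01-transcript.txt", "P02-transcript.txt", "discussion-guide.pdf"]
seen = {"P01-transcript.txt"}  # hypothetical record of earlier runs
if is_due(datetime(2026, 4, 21, 18, 5), last_run=None):  # a Tuesday evening
    print(new_transcripts(files, seen))  # ['P02-transcript.txt']
```

Tracking files already seen, rather than files dated today, means a transcript missed on one evening still counts as new on the next run.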

Share with your teammates

Your /interview-findings skill now carries your taxonomy and your quote format. Share it so every researcher on the team clusters the same way, and PMs see a consistent findings doc no matter who ran the study.

What changes for the research team