Validate reserves and draft filing narrative with Claude for Excel

Claude reads your reserve workbook from the valuation folder and pulls prior filings and bulletins through your organization's own NAIC connector (a custom MCP server your team hosts). You take the formula flags and reserve walk into Claude for Excel to clean the workbook, then bring the narrative into Claude for Word for the filing memo.

15 min · Finance · Claude Cowork

1. Describe the task

The valuation cutoff was last Friday. You’ve got the reserve workbook with five tabs of triangles, the prior-year filing memo open in another window, the appointed actuary asking about IBNR movement, and the state filing due in two weeks.

Claude reads your reserve workbook from the valuation folder and pulls your prior filings and the latest state bulletins through your organization's own NAIC connector (a custom MCP server your team hosts). It then tells you where the development factors look off and which formulas reference the wrong roll-forward column. You take the flags into Claude for Excel to fix the workbook, then open the filing memo in Claude for Word. The Excel-to-Word handoff carries the conversation, so the narrative draft already knows which reserve segments moved and why.

Claude validates the formulas and flags the anomalies; you sign off on the reserves.

Q1 reserve review for Personal Auto BI — appointed actuary review next week, filing due in two. Walk me through the workbook before I lock the numbers.

Steps:

  • Read the reserve workbook in the valuation folder and validate the formulas
  • Pull the FY24 filing and any new bulletins from NAIC
  • Flag development factors and tail assumptions that look off vs. prior
  • Give me a brief I can take into Excel: sheet refs, what's broken, what's just a movement to explain

Show me the flags before I touch anything.

2. Give Claude context

The formula validation and prior-period comparison come first, in a conversation with Claude. Claude reads the reserve workbook and pulls historical filings through your organization's own NAIC connector. Workbook fixes happen in Claude for Excel with the file open, and that Excel conversation carries into Claude for Word so the filing narrative picks up where you left off.

Required context

Drag in the reserve workbook and the prior-year filing memo, or give Claude access to the valuation folder in the Claude desktop app. This walkthrough assumes your organization runs its own NAIC data source as a remote MCP server. An Owner adds it once under Organization settings > Connectors (Add > Custom > Web, then the server URL); you then connect to it from your connectors and turn it on from the + menu in your conversation. Have the Claude for Excel and Claude for Word add-ins installed, since the workbook fixes happen in Excel and the filing narrative in Word.

Valuation folder

  • Q1 reserve workbook (Personal Auto BI)
  • Prior-year filing memo

In Cowork’s chat bar: Valuation folder

3. What Claude creates

A brief you can act on: where the workbook is broken, where the reserves moved, and the exact cells to look at when you open the file.

Personal Auto BI: Q1 reserve review

Reserve walk vs. Q4 prior

  • Ultimate losses: $487.2M, up $6.4M from $480.8M
  • Case reserves: $142.1M, down $3.2M
  • IBNR: $89.6M, up $9.6M
  • Paid-to-date: $255.5M, up $11.2M (in line with expected)
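A walk like this should tie out twice: once on the balances and once on the movements. Here is a minimal sketch of that check using the figures in the walk, assuming ultimate losses equal paid plus case plus IBNR with no other components. The variable names are illustrative.

```python
from decimal import Decimal

# Q1 balances and Q4-to-Q1 movements from the walk, in $M.
balance = {"paid": Decimal("255.5"), "case": Decimal("142.1"), "ibnr": Decimal("89.6")}
movement = {"paid": Decimal("11.2"), "case": Decimal("-3.2"), "ibnr": Decimal("9.6")}
stated_ultimate = Decimal("487.2")
stated_ultimate_move = Decimal("6.4")

# Assumption: ultimate = paid + case + IBNR, with nothing else in the walk.
level_gap = stated_ultimate - sum(balance.values())

# Under the same identity, the component movements must sum to the ultimate movement.
implied_move = sum(movement.values())
move_gap = implied_move - stated_ultimate_move

# Change in carried reserves only (case + IBNR), for comparison.
reserve_move = movement["case"] + movement["ibnr"]

print("balance gap:", level_gap)               # 0.0
print("implied ultimate move:", implied_move)  # 17.6
print("movement gap:", move_gap)               # 11.2
print("case + IBNR move:", reserve_move)       # 6.4
```

On these figures the balances tie but the movements do not: they sum to $17.6M, not $6.4M. The $11.2M gap equals the paid movement, and $6.4M matches the change in case plus IBNR, so confirm which quantity the $6.4M describes before it goes into the narrative.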

3 formula issues to fix

Triangles!K47: Hard-coded 0.987 development factor
The 24-36 month link ratio for AY 2022 is hard-coded. Every other cell in column K pulls from the LDF table on Methodology!B14. This was probably a one-time override that didn't get reverted. The driver-derived value is 1.024; using 0.987 understates IBNR by ~$2.1M for that accident year.
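One way to spot and size an override like this is sketched here. The neighboring cells (K45, K46, K48) and the helper name are hypothetical; only K47, the two factors, and the ~$2.1M come from the brief. The sizing step assumes a chain-ladder projection, where IBNR moves in proportion to the gap between the two factors.

```python
# Hypothetical column contents; only K47 and the Methodology!B14 link are from the brief.
column_k = {
    "K45": "=Methodology!B14",
    "K46": "=Methodology!B14",
    "K47": 0.987,
    "K48": "=Methodology!B14",
}


def hard_coded(cells):
    """Hypothetical helper: return the cells holding a literal instead of a formula."""
    return [
        ref
        for ref, value in cells.items()
        if not (isinstance(value, str) and value.startswith("="))
    ]


flagged = hard_coded(column_k)

# Assumption (chain ladder): IBNR impact = base * (correct - used), where
# base = losses at 24 months * cumulative factor from 36 months to ultimate.
used, correct, stated_impact = 0.987, 1.024, 2.1
implied_base = stated_impact / (correct - used)

print(flagged)                                # ['K47']
print(f"implied base: ${implied_base:.1f}M")  # implied base: $56.8M
```

If the AY 2022 losses at 24 months times the 36-to-ultimate factor land near that implied base, the ~$2.1M estimate is consistent with the triangle.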

Roll-forward!E22: References the wrong column
Q1 paid-to-date for AY 2023 is pulling from the AY 2022 column, which puts it off by $890K. The pattern in the rest of the row is correct; only this cell drifted.
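A drifted reference is easier to see once each formula is rewritten as offsets from its own cell, because a correctly filled row then reads the same in every column. A minimal sketch, assuming plain relative references; the Paid sheet, the row 22 formulas, and the helper names are hypothetical.

```python
import re
from collections import Counter

# Assumption: relative A1 references only (no $ anchors, no function names like LOG10).
CELL = re.compile(r"([A-Z]{1,3})(\d+)")


def col_index(letters):
    """Convert column letters to a 1-based index (A -> 1, AA -> 27)."""
    index = 0
    for ch in letters:
        index = index * 26 + ord(ch) - ord("A") + 1
    return index


def relative_form(cell, formula):
    """Rewrite each reference in the formula as a row/column offset from the cell."""
    col, row = CELL.fullmatch(cell).groups()

    def to_offset(match):
        d_row = int(match.group(2)) - int(row)
        d_col = col_index(match.group(1)) - col_index(col)
        return f"R[{d_row}]C[{d_col}]"

    return CELL.sub(to_offset, formula)


def drifted(cells):
    """Return the cells whose offset pattern differs from the most common one."""
    forms = {ref: relative_form(ref, f) for ref, f in cells.items()}
    expected = Counter(forms.values()).most_common(1)[0][0]
    return [ref for ref, form in forms.items() if form != expected]


# Hypothetical row: E22 points one column to the left of where it should.
row_22 = {
    "C22": "=Paid!C10",
    "D22": "=Paid!D10",
    "E22": "=Paid!D10",
    "F22": "=Paid!F10",
}

print(drifted(row_22))  # ['E22']
```

The majority pattern is only a heuristic: if most of a row drifted together, the correct cell is the one that gets flagged, so read the formula before changing it.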

BF Method!D38: Tail factor not flowing through
The 120-month tail factor on the input tab was updated to 1.015, but the BF (Bornhuetter-Ferguson) calculation still uses the prior 1.012. Three references didn't get relinked when the tail tab was rebuilt last quarter.
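To see why a stale tail matters, here is a sketch of the textbook Bornhuetter-Ferguson IBNR formula, expected ultimate times (1 - 1/CDF), which may differ from how the workbook is built. The two tail factors come from the brief; the expected ultimate and the factor to 120 months are hypothetical.

```python
def bf_ibnr(expected_ultimate, cdf_to_120, tail):
    """Textbook BF IBNR: expected ultimate times the percent still unreported."""
    cdf_to_ultimate = cdf_to_120 * tail
    return expected_ultimate * (1 - 1 / cdf_to_ultimate)


# Hypothetical inputs for one accident year, in $M.
expected_ultimate = 100.0
cdf_to_120 = 1.30

stale = bf_ibnr(expected_ultimate, cdf_to_120, tail=1.012)    # prior tail
current = bf_ibnr(expected_ultimate, cdf_to_120, tail=1.015)  # updated tail

print(f"stale {stale:.2f}, current {current:.2f}, gap {current - stale:.2f}")
# stale 23.99, current 24.21, gap 0.22
```

The gap is small for one year, but every accident year whose cumulative factor includes the tail carries its own share of it.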

1 movement to explain in the narrative

IBNR up $9.6M (+12%) on Personal Auto BI
Drivers: claim count emergence on AY 2024 ran 8% above expected in Q1, and the LDF refresh added ~50bp to the 12-24 month link ratio. Both are real movements, not formula issues; they just need narrative in the filing.
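The narrative is easier to write when each driver has its own dollar effect. A minimal sketch of a step-by-step attribution for one accident year, assuming a chain-ladder projection, constant severity (so 8% more claims means 8% more reported dollars), and 50bp read as +0.005 on the link ratio. The reported amount and starting factors are hypothetical and will not reproduce the $9.6M.

```python
def chain_ladder_ibnr(reported, ldf_12_24, cdf_24_ult):
    """IBNR = projected ultimate minus reported losses."""
    return reported * ldf_12_24 * cdf_24_ult - reported


# Check the headline percentage from the brief: 9.6 on a prior balance of 89.6 - 9.6.
pct_change = 9.6 / (89.6 - 9.6)

# Hypothetical starting point for AY 2024, in $M.
expected_reported, old_ldf, cdf_24_ult = 40.0, 1.500, 1.20
actual_reported = expected_reported * 1.08  # assumption: constant severity
new_ldf = old_ldf + 0.005                   # assumption: 50bp is additive

start = chain_ladder_ibnr(expected_reported, old_ldf, cdf_24_ult)
after_emergence = chain_ladder_ibnr(actual_reported, old_ldf, cdf_24_ult)
after_ldf = chain_ladder_ibnr(actual_reported, new_ldf, cdf_24_ult)

# Change one input at a time so the effects sum to the total movement.
emergence_effect = after_emergence - start
ldf_effect = after_ldf - after_emergence

print(f"headline: {pct_change:.0%}")         # headline: 12%
print(f"emergence: {emergence_effect:.2f}")  # emergence: 2.56
print(f"LDF refresh: {ldf_effect:.2f}")      # LDF refresh: 0.26
```

The split depends on the order of the steps, since the second step absorbs the interaction between the two drivers. Use the same order every quarter.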

In your Excel workbook

With the Claude for Excel add-in installed, paste this into the sidebar with the workbook open:

Q1 reserve review: IBNR up $9.6M, ultimate up $6.4M.

Three formula fixes: Triangles!K47 (hard-coded LDF), Roll-forward!E22 (wrong column ref), BF Method!D38 (tail not flowing). Walk me through each, show me the corrected number, then re-run the reserve walk so I can see the clean ultimate.

Once you've signed off on the workbook, open the filing memo in Claude for Word. The conversation carries over from Excel, so Claude already knows the IBNR movement and the LDF refresh. Ask it to draft the reserve adequacy section and the methodology change disclosure.

4. Follow-up prompts

Continue the conversation with Claude to refine, expand, or explore further.

Pressure-test the development factors

Back in the conversation where you ran the review, ask whether the LDFs look consistent with industry data.

are my 12-24 and 24-36 link ratios in line with the industry benchmarks NAIC published last quarter for Personal Auto BI?
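The comparison behind that prompt could look roughly like this sketch, assuming volume-weighted link ratios and a flat 2% tolerance. The triangle, the benchmark values, and the tolerance are all hypothetical placeholders, not NAIC figures.

```python
# Hypothetical cumulative losses at 12, 24, and 36 months by accident year.
triangle = {
    2020: [100, 150, 165],
    2021: [110, 168, 183],
    2022: [120, 178, 197],
    2023: [130, 198],
    2024: [140],
}
# Hypothetical benchmarks and tolerance; replace with the values you retrieve.
benchmark = {"12-24": 1.50, "24-36": 1.05}
TOLERANCE = 0.02


def link_ratio(tri, age):
    """Volume-weighted ratio from column age to age + 1, over years that have both."""
    rows = [row for row in tri.values() if len(row) > age + 1]
    return sum(row[age + 1] for row in rows) / sum(row[age] for row in rows)


own = {"12-24": link_ratio(triangle, 0), "24-36": link_ratio(triangle, 1)}
outliers = [k for k in own if abs(own[k] / benchmark[k] - 1) > TOLERANCE]

print({k: round(v, 3) for k, v in own.items()})  # {'12-24': 1.509, '24-36': 1.099}
print(outliers)                                  # ['24-36']
```

A flag means a difference to explain, not necessarily an error. Check that both sides use the same basis (paid vs. reported) before reading anything into it.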

Run a sensitivity on the tail

Ask in Claude for Excel, once the workbook is clean.

rebuild the tail sensitivity: show ultimate at tail factors of 1.010, 1.015, 1.020, 1.025, hold everything else constant
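As a rough cross-check on the rebuilt table, here is a sketch assuming a pure chain-ladder view in which every accident year takes the full tail, so the ultimate scales linearly with it. The $487.2M ultimate is pre-fix, so it is paired with the prior 1.012 tail that the BF calculation still uses; swap in the clean ultimate and the 1.015 tail once the fixes are in.

```python
# 487.2 ($M, pre-fix) is paired with the prior 1.012 tail the BF calculation still uses.
base_ultimate, base_tail = 487.2, 1.012

# Strip the tail out once, then reapply each scenario with all else held constant.
ultimate_at_120 = base_ultimate / base_tail
sensitivity = {t: ultimate_at_120 * t for t in (1.010, 1.015, 1.020, 1.025)}

for tail, ultimate in sensitivity.items():
    print(f"{tail:.3f}  {ultimate:.1f}")
# 1.010  486.2
# 1.015  488.6
# 1.020  491.1
# 1.025  493.5
```

Expect the workbook's answer to differ where segments use the BF method, since the tail enters there through 1/CDF and the response is not linear.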

Draft the methodology change disclosure

Ask in Claude for Word, once the reserves are locked.

draft the methodology change section for the filing: we updated the tail factor and added one accident year to the LDF selection window. keep it ASOP 36 compliant
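It may help to hand Claude the size of each change alongside the prompt. A minimal sketch, assuming the selection is a simple average of the latest n link ratios and that the window widened from three years to four. The link ratios and window sizes are hypothetical; the tail factors come from the brief.

```python
from statistics import mean

# Hypothetical 12-24 link ratios, oldest accident year first.
link_ratios = [1.52, 1.49, 1.50, 1.51]


def select_ldf(ratios, window):
    """Assumed selection rule: simple average of the latest `window` ratios."""
    return mean(ratios[-window:])


old_ldf = select_ldf(link_ratios, 3)
new_ldf = select_ldf(link_ratios, 4)
old_tail, new_tail = 1.012, 1.015

# Both factors multiply into the 12-to-ultimate CDF, so their effects compound.
window_effect = new_ldf / old_ldf - 1
tail_effect = new_tail / old_tail - 1
combined = (1 + window_effect) * (1 + tail_effect) - 1

print(f"window {window_effect:+.2%}, tail {tail_effect:+.2%}, combined {combined:+.2%}")
# window +0.33%, tail +0.30%, combined +0.63%
```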

5. Tricks, tips, and troubleshooting

Ask Claude for the Excel-ready brief

Before you move to Excel, ask Claude for a one-paragraph brief with the sheet references and the formula flags. Claude for Excel starts its own conversation, so paste the brief there to give it what it needs.

Click the sheet reference

When Claude flags Triangles!K47 in the Excel sidebar, click it and Excel jumps to that cell. Check the formula and the surrounding pattern before you agree to change anything.

Excel to Word carries the conversation

When you open the filing memo in Claude for Word, Claude already knows which formulas you fixed and which movements need narrative. There's no need to re-explain the reserve walk; just say "draft the reserve adequacy section and the methodology disclosure."

Save it as a skill

Quarterly reserve review is the same loop every cycle. Once the review works for one segment, ask Claude to save it as a skill so next quarter's review follows the same steps across all your lines.

6. Ready to try for yourself?

Try it on your next reserve cycle. Give Claude the reserve workbook and last year's filing memo, ask where the workbook needs fixing, and review the flags before anything moves.