Variance to exec slides

Three board-ready slides built from the variance workbook.

10 min · Finance · Claude Cowork

Set up

Try a plugin

The Finance plugin ships with /financial-statements and seven other close-week skills as a starting point. It already knows how to read a variance table and frame it for an exec audience. If your admin manages plugins and this one isn't available yet, skip this step. The prompt below works without it.

Finance: Streamline finance and accounting workflows, from journal entries and reconciliation to financial statements and variance analysis. Speed up audit prep, month-end close, and keeping your books clean.

/financial-statements: Generate financial statements (income statement, balance sheet, cash flow) with period-over-period comparison and variance analysis.

/variance-analysis: Decompose financial variances into drivers with narrative explanations and waterfall analysis.

Connect your tools

Claude Cowork can do more when it works directly with your systems, and you control permissions and access.

Go to Customize → Connectors in Cowork to set up these connections.

Microsoft 365: Read the variance workbook and write a real .pptx with editable charts and your master layout.

Google Drive: Pull last quarter's deck and the brand template from the shared FP&A folder.

NetSuite (optional): Pull the actuals straight from the GL when there's no workbook yet.

Set your working folder

Drag the files you'll use (the variance workbook, last quarter's deck, the list of known one-timers) into one folder and point Cowork at it. Cowork reads from it and writes the .pptx back to it. Create a Cowork project from your board-prep folder so the materiality threshold, the slide template, and the CFO's preferred phrasing stay attached.

FY26-Close / Board-prep / March
variance-mar-2026.xlsx (Apr 4, 2026, 96 KB)
Q4-board-finance.pptx (Jan 14, 2026, 2.1 MB)
known-one-timers.md (Apr 3, 2026, 2 KB)

In Cowork’s chat bar: FY26-Close / Board-prep / March

The prompt

Copy this into Claude Cowork

Build the three exec slides from the March variance workbook: a headline page with result vs plan, a drivers page with top movers above our materiality threshold and the known one-timers called out, and an outlook page with what carries into Q2. Match last quarter's deck layout and write the .pptx to the close folder.

Working folder: FY26-Close / Board-prep / March
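To spot-check the "result vs plan" figure on the headline page, it helps to have the arithmetic written down. This is a minimal sketch, not how Cowork computes it. The function name, the sample amounts, and the sign convention (income above plan is favorable, cost above plan is unfavorable) are all assumptions, so swap in your own.

```python
def headline(actual, plan, kind="income"):
    """Hypothetical helper: return (variance, percent of plan, label)."""
    variance = actual - plan
    # Divide by abs(plan) so the percentage keeps the sign of the variance;
    # a zero plan has no meaningful percentage.
    pct = variance * 100 / abs(plan) if plan else None
    # Assumed convention: higher income is good, higher cost is bad.
    favorable = variance >= 0 if kind == "income" else variance <= 0
    return variance, pct, "favorable" if favorable else "unfavorable"


# Made-up amounts, in thousands.
print(headline(1040, 1000))               # (40, 4.0, 'favorable')
print(headline(1040, 1000, kind="cost"))  # (40, 4.0, 'unfavorable')
```

The same +4% reads as good news or bad news depending on the line, so it is worth stating your convention in the project instructions.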

Why this works

Prompt

Name each part of the output. Headline / drivers / outlook is the structure the CFO expects; spelling it out in the prompt means no fourth slide of filler.

Prompt

Anticipate the audience's first question. Leadership always asks first which items are non-recurring; separating them on the drivers page answers it up front.

Prompt

Point to last quarter's deck as the example. Cowork gets the actual layout to match, not a description of it.

Source

Store recurring values in project instructions. Materiality lives in the project instructions, so "above our threshold" means your number, every month.
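The threshold and the one-timer list together decide what lands on the drivers page. Here is a rough sketch of that selection, useful for checking a draft by hand. It is not Cowork's internal logic: the threshold, line items, amounts, and function name are hypothetical, and it assumes materiality is a single absolute amount.

```python
# Hypothetical values; yours live in the project instructions and
# known-one-timers.md.
MATERIALITY = 50_000
ONE_TIMERS = {"Legal settlement"}


def split_drivers(variances, threshold, one_timers):
    """Hypothetical helper: return (recurring, one_time) material movers."""
    # Keep movers in either direction whose size exceeds the threshold.
    material = [(n, v) for n, v in variances.items() if abs(v) > threshold]
    # Largest movers first, regardless of sign.
    material.sort(key=lambda row: abs(row[1]), reverse=True)
    recurring = [row for row in material if row[0] not in one_timers]
    one_time = [row for row in material if row[0] in one_timers]
    return recurring, one_time


# Made-up variances, signed by impact on the result (negative is unfavorable).
variances = {
    "Subscription revenue": 120_000,
    "Cloud hosting": -75_000,
    "Legal settlement": -90_000,
    "Travel": -8_000,
}
recurring, one_time = split_drivers(variances, MATERIALITY, ONE_TIMERS)
print(recurring)  # [('Subscription revenue', 120000), ('Cloud hosting', -75000)]
print(one_time)   # [('Legal settlement', -90000)]
```

This version drops one-timers that fall below the threshold. If your CFO wants every known one-timer called out regardless of size, say so in the prompt.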

Get a better draft

Practice

Specify the chart type. "Use a waterfall on the drivers page" gets you the chart that survived the last board review.

Practice

Ask for the speaker notes. Add "put the supporting detail in the notes pane, not on the slide" so the page stays clean and the backup is one click away.
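A waterfall only works if its bars bridge from plan to actual, which is the first thing to check on the drivers page. This sketch computes the bars for one common construction, a stacked column with an invisible base. The function name, the "Other" bucket, and the amounts are assumptions, and it assumes the running total never goes below zero.

```python
def waterfall(plan, actual, drivers):
    """Hypothetical helper: return (label, invisible base, visible height)."""
    steps = list(drivers)
    # Assumption: anything the named drivers don't explain goes into "Other",
    # so the bridge always ties out to actual.
    other = actual - plan - sum(delta for _, delta in steps)
    if other:
        steps.append(("Other", other))

    bars = [("Plan", 0, plan)]
    running = plan
    for label, delta in steps:
        # Each floating bar starts at the lower of its two endpoints.
        bars.append((label, min(running, running + delta), abs(delta)))
        running += delta
    bars.append(("Actual", 0, running))
    return bars


# Made-up amounts, in thousands.
bars = waterfall(1000, 947, [("Revenue", 120), ("One-timer", -90), ("Hosting", -75)])
for bar in bars:
    print(bar)
```

In this example the three drivers net to -45 against a total variance of -53, so "Other" picks up the remaining -8. The breakdown of that bucket is a good candidate for the notes pane.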

Make Cowork work for you

A plugin skill is a starting point. Customize it with your own practices and expertise, or save what you've done as a skill of your own. A few minutes of conversation and it runs with your standards from then on.

Make what we've done in this task so far into a skill, or edit the /financial-statements skill with my feedback.

Working folder: FY26-Close / Board-prep

Make it repeatable

Run it on a schedule

Board prep is due the same week every quarter. Type /schedule in the prompt, or open Scheduled in the Cowork sidebar, and the customized skill builds the three pages from the newest variance workbook.

/schedule Every Monday at 9am, if a new variance workbook is in FY26-Close/Board-prep, build the three exec slides from it and write the .pptx to that folder.

Working folder: FY26-Close / Board-prep

Scheduled task (active): Exec variance slides

Builds the headline / drivers / outlook .pptx from the newest variance workbook and writes it to the board-prep folder.

Every Monday at 9:00am
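The schedule depends on what counts as a "new" workbook. One way to pin that down is sketched here; it illustrates the condition and is not how Cowork evaluates it. The variance-*.xlsx pattern, naming the deck after its workbook, and the function name are assumptions.

```python
import tempfile
from pathlib import Path


def workbook_to_build(folder):
    """Hypothetical helper: newest workbook that still needs a deck, or None."""
    folder = Path(folder)
    # Assumed naming pattern; rglob also searches month subfolders.
    workbooks = list(folder.rglob("variance-*.xlsx"))
    if not workbooks:
        return None
    newest = max(workbooks, key=lambda path: path.stat().st_mtime)
    # Assumption: the deck reuses the workbook's name, in the top folder.
    deck = folder / f"{newest.stem}.pptx"
    # Skip if the deck is at least as recent as the workbook.
    if deck.exists() and deck.stat().st_mtime >= newest.stat().st_mtime:
        return None
    return newest


# Demo in a throwaway folder with empty placeholder files.
with tempfile.TemporaryDirectory() as tmp:
    month = Path(tmp, "March")
    month.mkdir()
    (month / "variance-mar-2026.xlsx").touch()
    first = workbook_to_build(tmp)   # no deck yet, so the workbook is returned
    Path(tmp, "variance-mar-2026.pptx").touch()
    second = workbook_to_build(tmp)  # deck is up to date, so None

print(first.name, second)  # variance-mar-2026.xlsx None
```

Under this rule, re-saving a workbook after a late adjustment also counts as new. If you want only brand-new files to trigger a build, say so in the /schedule prompt.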

Share with your teammates

Your customized skill now carries your three-slide structure, your materiality line, and your CFO's preferred framing. Share it so every business unit's pages arrive looking like one deck, not five.

What changes for board prep