Prep the vendor negotiation

Talking points, leverage, and a redline summary from the contract.

10 min · Operations · Claude Cowork

Set up

Try a plugin

The Operations plugin ships with /vendor-review already structured to diff two contract versions into a redline table and turn usage and comparables into leverage. If your admin manages plugins and it's not available yet, skip this step. The prompt below works without it.

Operations: Optimize business operations, including vendor management, process documentation, change management, capacity planning, and compliance tracking. Keep your organization running efficiently.
/vendor-review: Evaluate a vendor with a cost analysis, risk assessment, and recommendation.
/risk-assessment: Identify, assess, and mitigate operational risks.

Connect your tools

When Claude Cowork is connected to your systems, it can pull contracts, spend, and stakeholder asks directly. You control permissions and access.

Go to Customize → Connectors in Cowork to set up each connector.

Google Drive
Pull the signed agreement, the renewal PDF, and the comparable quotes from the procurement folder.

Brex
Pull current spend with the vendor so the negotiation opens with the real number, not list price.

Slack (optional)
Pull stakeholder asks and pain points from the vendor channel so the brief covers what the business actually wants.

Set your working folder

Put the current agreement, the renewal proposal, your usage export, and the comparable quotes in one folder. Cowork diffs the two contracts there and writes the redline table and the brief back next to them. Create a Cowork project from your procurement folder so your fallback positions and standard contract terms stay attached for every renewal.

Procurement / Northwind-renewal-2026
Northwind-MSA-2024-signed.pdf · May 12, 2024 · 412 KB
Northwind-renewal-proposal-2026.pdf · Apr 18, 2026 · 388 KB
usage-and-comparables.xlsx · Apr 24, 2026 · 38 KB

In Cowork’s chat bar: Procurement / Northwind-renewal-2026

The prompt

Copy this into Claude Cowork

Compare the current agreement to the renewal proposal and summarize every material change as a redline table (clause, current, proposed, our position). Then write the negotiation brief: our leverage, their likely pushback, three asks ranked by value, and the walk-away line. Keep it to one page I can take into the call.
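
To see the shape of the redline table this prompt asks for, here is a minimal sketch of a clause-by-clause comparison. It assumes both contracts are already split into clause names and text. The redline function and the sample clauses are hypothetical placeholders, not real Northwind terms and not how Cowork does the comparison.

```python
def redline(current, proposed):
    """Return one row per clause that was added, removed, or reworded."""
    rows = []
    # Signed-agreement order first, then clauses that only the proposal has.
    clauses = list(current) + [c for c in proposed if c not in current]
    for clause in clauses:
        old = current.get(clause, "(not present)")
        new = proposed.get(clause, "(removed)")
        # Compare word by word so spacing and line breaks are not changes.
        if old.split() != new.split():
            rows.append({
                "clause": clause,
                "current": old,
                "proposed": new,
                "our position": "",  # left blank for you or Legal to fill in
            })
    return rows


# Hypothetical placeholder clauses, for illustration only.
current = {
    "Term": "24 months",
    "Payment": "Net 45",
    "Price cap": "5% per year",
}
proposed = {
    "Term": "36 months",
    "Payment": "Net  45",
    "Auto-renewal": "12 months",
}

for row in redline(current, proposed):
    print(" | ".join(row.values()))
```

A comparison like this catches every wording change, including dropped and newly added clauses. Deciding which changes are material, and what your position is on each, is still a judgment call.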

Why this works

Prompt

Name the columns you want. With clause, current, proposed, and our position fixed up front, every change lands in the same shape and Legal can scan the table in two minutes.

Prompt

Ask for a ranked shortlist. Three asks, ranked by value, so you walk in knowing what to trade and what to hold.

Prompt

Ask for the decision point. The brief isn't done until it says when you'd leave the table.

Source

Ground it in your own spend data. The argument is built from your numbers, not the vendor's slide.
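
The ranked asks, the walk-away line, and the spend figure all come down to arithmetic you can check yourself. Here is one rough way to do it, assuming seat-based pricing and treating the walk-away line as the best comparable quote plus switching cost spread over the term. That rule, the function names, and every number are hypothetical, so swap in your own.

```python
from dataclasses import dataclass


@dataclass
class Ask:
    name: str
    annual_value: float  # estimated yearly value if the vendor agrees


def top_asks(asks, n=3):
    """Return the n most valuable asks, highest value first."""
    return sorted(asks, key=lambda a: a.annual_value, reverse=True)[:n]


def cost_per_active_seat(annual_spend, active_seats):
    """Assumes seat-based pricing: actual spend per seat actually in use."""
    return annual_spend / active_seats


def walk_away_price(best_quote, switching_cost, term_years):
    """Assumed rule: above this yearly price, switching vendors is cheaper."""
    return best_quote + switching_cost / term_years


# Hypothetical placeholder figures, for illustration only.
asks = [
    Ask("Keep Net 45 payment terms", 2_000),
    Ask("Drop unused seats", 24_000),
    Ask("Cap annual price increases", 9_000),
    Ask("Include premium support", 6_000),
]

print([a.name for a in top_asks(asks)])
print(cost_per_active_seat(120_000, 80))    # 1500.0
print(walk_away_price(100_000, 30_000, 3))  # 110000.0
```

If the brief's ranking or walk-away line differs from a check like this, ask Cowork which inputs it used before you take it into the call.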

Get a better draft

Practice

Add an example to match. Drop a past brief you like into the folder and Cowork matches its structure and voice.

Practice

Ask it to flag uncertainty. Add "flag anything you're not confident about" so you know where to look first when you review the draft.

Make Cowork work for you

A plugin skill is a starting point. Customize it with your own practices and expertise, or save what you've done as a skill of your own. A few minutes of conversation and it runs with your standards from then on.

Make what we've done in this task so far into a skill, or edit the /vendor-review skill with my feedback.

Make it repeatable

Run it before every renewal

The brief should exist before the vendor's account executive books the call. Type /schedule in the prompt, or open Scheduled in the Cowork sidebar, and have the customized skill check upcoming renewals every week and write a brief once a vendor is within 60 days of renewal.

/schedule Every Monday at 9am, check the contracts spreadsheet for any vendor renewing in the next 60 days, run /vendor-review against that vendor's folder, and write the brief to Procurement/<vendor>-renewal-<year>/.

Scheduled task (active): Renewal negotiation briefs

Weekly, finds vendors renewing in the next 60 days, runs /vendor-review on each, and writes the redline and brief to the vendor folder.

Every Monday at 9:00am
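
The weekly check can be sketched as a date filter that also builds each folder path. This assumes every spreadsheet row has a vendor name and a renewal date, and that the year in the folder name is the renewal year. The field names, the already_briefed option, and the sample rows are hypothetical, and this is not how Cowork runs scheduled tasks.

```python
from datetime import date, timedelta


def folders_due(contracts, today, window_days=60, already_briefed=()):
    """Return the folder for each vendor renewing within the window."""
    cutoff = today + timedelta(days=window_days)
    due = []
    for row in contracts:
        # Inclusive window: past renewals and far-off ones are skipped.
        if not (today <= row["renews"] <= cutoff):
            continue
        # Assumes <year> is the year of the renewal date.
        folder = f"Procurement/{row['vendor']}-renewal-{row['renews'].year}/"
        # Hypothetical guard so a brief you have edited is not rewritten.
        if folder not in already_briefed:
            due.append(folder)
    return due


# Hypothetical spreadsheet rows, for illustration only.
contracts = [
    {"vendor": "Northwind", "renews": date(2026, 6, 15)},
    {"vendor": "ExampleCo", "renews": date(2026, 9, 1)},
]

print(folders_due(contracts, today=date(2026, 4, 27)))
# ['Procurement/Northwind-renewal-2026/']
```

A weekly run with a 60-day window matches the same vendor on eight or nine Mondays in a row. If you don't want the brief rewritten each time, tell the task to skip folders that already have one.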

Share with your teammates

Your customized /vendor-review now carries your standard fallback positions, your redline format, and what your Legal team will and won't accept. Share it so every category owner walks into renewals with the same prep.

What changes for the renewal call