Vendor risk review

Go/no-go on the vendor with required mitigations.

10 min · Operations · Claude Cowork

Set up

Try a plugin

The Operations plugin ships with /risk-assessment and other operations skills as a starting point. /risk-assessment scores each risk by likelihood and impact and lists mitigations with owners. If your admin manages plugins and this plugin isn't available yet, skip this step. The prompt below works without it.
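
To make likelihood-and-impact scoring concrete, here is a minimal sketch. It uses the High / Medium / Low ratings and the risk matrix from the /risk-assessment skill, which map each likelihood and impact pair to a risk level of Critical, High, Medium, or Low. The Risk class and the sample risks are hypothetical.

```python
from dataclasses import dataclass

# The skill's risk matrix: (likelihood, impact) -> risk level.
MATRIX = {
    ("High", "Low"): "Medium",
    ("High", "Medium"): "High",
    ("High", "High"): "Critical",
    ("Medium", "Low"): "Low",
    ("Medium", "Medium"): "Medium",
    ("Medium", "High"): "High",
    ("Low", "Low"): "Low",
    ("Low", "Medium"): "Low",
    ("Low", "High"): "Medium",
}
LEVELS = ["Low", "Medium", "High", "Critical"]


@dataclass(frozen=True)
class Risk:
    """Hypothetical record: one risk, its mitigation, and who owns the fix."""
    name: str
    likelihood: str  # High / Medium / Low
    impact: str      # High / Medium / Low
    mitigation: str
    owner: str

    @property
    def level(self) -> str:
        # Look up the risk level in the likelihood and impact matrix.
        return MATRIX[(self.likelihood, self.impact)]


# Illustrative sample data, not findings about a real vendor.
risks = [
    Risk("No MFA for admins", "High", "High", "Require MFA before go-live", "Security"),
    Risk("Vague exit terms", "Low", "Medium", "Add a data-return clause", "Legal"),
    Risk("Single-region backups", "Low", "High", "Confirm a recovery plan", "IT"),
]

# Highest level first, so reviewers see the worst risks at the top.
ranked = sorted(risks, key=lambda r: LEVELS.index(r.level), reverse=True)
for r in ranked:
    print(f"{r.level:>8}  {r.name}: {r.mitigation} ({r.owner})")
```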

Operations: Optimize business operations, including vendor management, process documentation, change management, capacity planning, and compliance tracking. Keep your organization running efficiently.
/risk-assessment: Identify, assess, and mitigate operational risks.
/vendor-review: Evaluate a vendor with cost analysis, risk assessment, and a recommendation.

Connect your tools

Claude can do more when it works directly with your systems. You control its permissions and access.

Add a connector for each tool you want Claude to use.

Google Drive
Microsoft 365
Ironclad (optional): If your executed contracts live in Ironclad, connect it so Claude can match the vendor's master services agreement (MSA) and data processing agreement (DPA) to the signed record.

Set your working folder

Drag the files you'll use (the vendor's SOC 2, their questionnaire responses, the DPA and MSA, your risk framework) into one folder on your machine, then give Claude access to it in the Claude desktop app. Claude reads from it and writes the scored memo and mitigation list back to it. If you run vendor reviews regularly, create a project from that folder so your framework, instructions, and memory stay attached.

Vendors / Northwind / risk-review

File                           Date           Size
northwind-soc2-type2.pdf       Apr 20, 2026   2.4 MB
security-questionnaire.xlsx    Apr 18, 2026   96 KB
northwind-dpa-and-msa.docx     Apr 18, 2026   312 KB
vendor-risk-framework.pdf      Jan 9, 2026    184 KB

In Cowork’s chat bar: Vendors / Northwind / risk-review
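
A review is only as complete as the packet it reads, so a quick check that all four files are in place can save a rerun. This is an optional sketch using the file names listed above; the missing_inputs helper is hypothetical, and the relative path assumes you run it from the directory that contains Vendors.

```python
from pathlib import Path

# File names taken from the example folder listing.
EXPECTED = {
    "northwind-soc2-type2.pdf",
    "security-questionnaire.xlsx",
    "northwind-dpa-and-msa.docx",
    "vendor-risk-framework.pdf",
}


def missing_inputs(folder: Path) -> list[str]:
    """Hypothetical helper: expected files not present in folder, sorted."""
    return sorted(name for name in EXPECTED if not (folder / name).is_file())


if __name__ == "__main__":
    # Assumption: the script runs from the parent of the Vendors folder.
    missing = missing_inputs(Path("Vendors/Northwind/risk-review"))
    print("Ready to review" if not missing else f"Missing: {', '.join(missing)}")
```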

The prompt

Copy this into Claude

Score this vendor's SOC 2, security questionnaire, DPA, and MSA against our risk framework. Write the review memo with a clear go or no-go and the required mitigations with owners. Cite the source document and section for every finding.

Folder: Vendors / Northwind / risk-review

Why this works

Source

List the sources to read together. "SOC 2, security questionnaire, DPA, and MSA" tells Claude to cross-read the security evidence against the contract terms, so a control gap and the related missing contract clause show up as one finding instead of two separate reviews.
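
One way to picture cross-reading is grouping observations by topic rather than by document. This sketch assumes each observation has already been tagged with a topic; the merge_findings helper and sample observations are hypothetical and do not describe how Claude works internally.

```python
from collections import defaultdict


def merge_findings(
    observations: list[tuple[str, str, str]],
) -> dict[str, list[str]]:
    """Hypothetical helper: group (topic, source, note) rows by topic."""
    findings: defaultdict[str, list[str]] = defaultdict(list)
    for topic, source, note in observations:
        findings[topic].append(f"{source}: {note}")
    return dict(findings)


# Illustrative observations, not findings about a real vendor.
observations = [
    ("incident response", "SOC 2", "exception noted in response testing"),
    ("subprocessors", "Questionnaire", "list is incomplete"),
    ("incident response", "DPA", "no breach notification deadline"),
]

findings = merge_findings(observations)
for topic, evidence in findings.items():
    print(topic, evidence)
```

Three observations become two findings, because the SOC 2 gap and the DPA gap share a topic.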

Source

Use your own risk criteria. "Against our risk framework" points the scoring at the document in the folder, so the tier and the go/no-go reflect your thresholds for data sensitivity and access.
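
As a rough illustration of thresholds driving a tier, this sketch rates a vendor on data sensitivity and access and lets the riskier of the two set the result. The category names, levels, and tier labels are all assumptions; your framework document defines the real ones.

```python
# Assumed framework levels: a higher number means higher risk.
SENSITIVITY = {"public": 1, "internal": 2, "regulated": 3}
ACCESS = {"none": 1, "read": 2, "write": 3}
TIERS = {1: "low", 2: "medium", 3: "high"}


def vendor_tier(data: str, access: str) -> str:
    """Hypothetical rule: the riskier dimension sets the tier."""
    return TIERS[max(SENSITIVITY[data], ACCESS[access])]


print(vendor_tier("regulated", "read"))  # high
print(vendor_tier("public", "read"))     # medium
```

Taking the maximum rather than an average keeps low access from masking highly sensitive data.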

Prompt

Ask for a go or no-go recommendation. "Clear go or no-go" plus "required mitigations with owners" makes the memo something procurement can act on, not a list of observations someone still has to interpret.
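
A minimal sketch of what makes a recommendation actionable, assuming one simple rule: any deal-breaker means no-go, and every finding must name an owner for its mitigation. The Finding fields, the recommend helper, and the rule itself are hypothetical stand-ins for your own framework.

```python
from dataclasses import dataclass


@dataclass(frozen=True)
class Finding:
    """Hypothetical finding with the fields a decision needs."""
    title: str
    deal_breaker: bool
    mitigation: str
    owner: str


def recommend(findings: list[Finding]) -> str:
    # Refuse to decide while any mitigation has nobody responsible for it.
    unowned = [f.title for f in findings if not f.owner.strip()]
    if unowned:
        raise ValueError(f"Mitigations without owners: {unowned}")
    # Assumed rule: a single deal-breaker blocks the vendor.
    if any(f.deal_breaker for f in findings):
        return "no-go"
    return "go, with mitigations" if findings else "go"


# Illustrative data, not a finding about a real vendor.
sample = [Finding("Vague exit terms", False, "Add a data-return clause", "Legal")]
print(recommend(sample))  # go, with mitigations
```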

Prompt

Citations make it auditable. "Cite the source document and section" means every finding traces back to a page in the SOC 2 or a clause in the DPA, so security and legal can verify without re-reading the packet.
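
If the memo uses a consistent citation style, a short script can spot findings that lack one. This sketch assumes one finding per line and a bracketed "[document, section]" format, which you would need to ask for explicitly; the uncited helper and sample lines are hypothetical.

```python
import re

# Assumed citation format, for example "[DPA, section 7]".
CITATION = re.compile(r"\[(?:SOC 2|Questionnaire|DPA|MSA), [^\]]+\]")


def uncited(findings: list[str]) -> list[str]:
    """Hypothetical helper: findings with no citation in the assumed format."""
    return [line for line in findings if not CITATION.search(line)]


# Illustrative memo lines, not findings about a real vendor.
memo = [
    "No breach notification deadline [DPA, section 7]",
    "Subprocessor list is incomplete",
]
print(uncited(memo))  # ['Subprocessor list is incomplete']
```

This only confirms that a citation is present. A reviewer still needs to open the cited section to confirm it supports the finding.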

Get a better draft

Practice

Add an example to match. Drop a review memo you like into the folder and Claude matches its structure and voice.

Practice

Ask it to flag uncertainty. Add "flag anything you're not confident about" so you know where to look first when you review the draft.

Make Claude work for you

Tell Claude your own rules for this task, such as your deal-breaker controls and your memo format, then save what you've done as a skill of your own. It takes a few minutes of conversation, and the skill applies your standards from then on.

Make what we've done in this task so far into a skill called /vendor-risk.

Folder: Vendors / Northwind / risk-review

Review the skill, and save it if Claude hasn't already.

Make it repeatable

Run it on every new vendor

Give Claude access to your whole Vendors folder so it can see each vendor you add. Then ask Claude to set up a scheduled task, or create one from Scheduled in the sidebar, so /vendor-risk runs every weekday morning on any new risk-review folder under Vendors.

Set up a scheduled task for weekdays at 9am: check Vendors for any new risk-review folder, run /vendor-risk against the docs inside, and write the scored memo and mitigation list to that folder.

Folder: Vendors

Scheduled task (active): Vendor risk first pass
Runs /vendor-risk on every new risk-review folder under Vendors and writes the scored memo and mitigation list back to it.
Schedule: every weekday at 9am

To use a folder on your computer during a scheduled task, keep your computer on and awake with the Claude desktop app open so Claude can access it.
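
The scheduled task has to decide which folders count as new. One plausible rule, sketched here, is that a risk-review folder is new until a memo has been written to it. The memo file name, the pending_reviews helper, and the rule are assumptions rather than how Claude tracks this; if you want this behavior, state it in the task prompt.

```python
from pathlib import Path

MEMO_NAME = "risk-memo.docx"  # hypothetical output file name


def pending_reviews(vendors: Path) -> list[Path]:
    """Hypothetical helper: risk-review folders that have no memo yet."""
    # Assumed layout: Vendors/<vendor name>/risk-review
    return sorted(
        folder
        for folder in vendors.glob("*/risk-review")
        if folder.is_dir() and not (folder / MEMO_NAME).exists()
    )


if __name__ == "__main__":
    root = Path("Vendors")
    if root.is_dir():
        for folder in pending_reviews(root):
            print(f"Needs review: {folder}")
```

Using the memo as the marker means a missed run catches up the next morning, and a finished review is not scored twice.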

Share with your teammates

Your /vendor-risk skill now carries your risk tiers, your deal-breaker controls, and your memo format. Share it so procurement, security, and legal score every vendor the same way and the approval chain reads a consistent memo no matter who ran the review.

Going forward