Verify statistics from raw data

Learn to evaluate published statistics by checking them against raw data.

15 min · Research · Claude.ai

1. Describe the task

Claude can parse a manuscript and run statistical analyses on its raw data in the same session. Comparing the two deepens your understanding of how to assess research methods and builds critical reading skills you'll use throughout your career.

Ask Claude to examine a paper by extracting every statistical claim and rerunning each analysis on the provided data files. This hands-on verification teaches you what to watch for and helps you understand whether the study's conclusions are supported by its data.

I'm reading this paper that's central to my literature review, and I want to understand it more deeply before citing it extensively. I've got the published manuscript and their supplementary data files.

Can you help me verify their statistical claims? Go through the paper systematically and pull out every p-value, mean, standard error, sample size, and test result they report. Then run each analysis yourself using their actual data.

For each statistical claim, show me three things: what the paper states, what you calculated from their data, and whether these match. Flag any problems you notice - things like using wrong tests for the data type, sample sizes that don't add up, or p-values that seem mathematically questionable.

Then build me a detailed Excel workbook where I can see your complete verification. Create separate sheets for each analysis showing your calculations step by step, plus a summary sheet highlighting any issues I should understand before relying on this work.

Make the spreadsheet well-designed and easy to navigate - professional formatting, frozen headers, filtered columns, and clear notes explaining what you found.
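
The first step this prompt asks for, pulling statistical claims out of the text, can be sketched with regular expressions. This is a minimal illustration, not how Claude reads a manuscript. The three patterns, the function name extract_claims, and the sample sentence are all assumptions made for the example.

```python
import re

# Assumed patterns: they cover only three common notations.
PATTERNS = {
    "p_value": re.compile(r"\bp\s*([<=>])\s*(\d*\.\d+)", re.IGNORECASE),
    "sample_size": re.compile(r"\bn\s*=\s*(\d+)", re.IGNORECASE),
    "mean_error": re.compile(r"(\d+(?:\.\d+)?)\s*±\s*(\d+(?:\.\d+)?)"),
}


def extract_claims(text):
    """Hypothetical helper: return (kind, groups) pairs in reading order."""
    found = []
    for kind, pattern in PATTERNS.items():
        for match in pattern.finditer(text):
            found.append((match.start(), kind, match.groups()))
    # Sorting by character offset restores the order used in the text.
    return [(kind, groups) for _, kind, groups in sorted(found)]


# Hypothetical sentence written for this example.
sample = "Controls (n=12) traveled 2456 ± 234 cm; corticosterone changed (p=0.003)."
claims = extract_claims(sample)
for claim in claims:
    print(claim)
# ('sample_size', ('12',))
# ('mean_error', ('2456', '234'))
# ('p_value', ('=', '0.003'))
```

Patterns like these miss claims written in words or embedded in figures, so they work best as a cross-check on the extracted list.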

2. Give Claude context

Provide the published manuscript and its underlying raw data so Claude can verify every statistical claim and help you judge how well the analysis supports the conclusions.

Required context

Click the (+) button in the chat bar to browse your files, or drag and drop the manuscript and data files into the chat box.

Manuscript (PDF)
Data files (XLSX)

3. What Claude creates

Claude creates a comprehensive audit workbook documenting every statistical check, showing you exactly what to watch for and building your ability to critically evaluate research methods.

Statistical Reproducibility Check Complete

I've verified the statistical claims in "Effects of Chronic Sleep Deprivation on Spatial Memory and Anxiety-like Behavior in C57BL/6 Mice" against the experimental data. Here's what I found:

Verification Summary:

  • 31 statistical claims checked
  • ✓ 22 verified correctly
  • ⚠ 3 minor discrepancies
  • ✗ 6 require attention
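
One simple way to sort claims into these three categories is to measure the relative gap between each reported and recomputed value. The sketch below assumes cutoffs of 1% and 5%; those thresholds, the function name classify, and the first two example claims are hypothetical rather than taken from the audit.

```python
import math
from collections import Counter


def classify(reported, recomputed, match_tol=0.01, minor_tol=0.05):
    """Hypothetical helper: label a claim by its relative gap.

    The default tolerances (1% and 5%) are assumptions.
    """
    if math.isclose(reported, recomputed, rel_tol=match_tol):
        return "verified"
    if math.isclose(reported, recomputed, rel_tol=minor_tol):
        return "minor discrepancy"
    return "requires attention"


# (claim, reported, recomputed); the first two rows are made-up values.
checks = [
    ("example mean", 20.1, 20.0),
    ("example standard error", 3.1, 3.0),
    ("control group n", 12, 11),
]
labels = {name: classify(rep, rec) for name, rep, rec in checks}
summary = Counter(labels.values())
print(labels["control group n"])  # requires attention
```

A single relative tolerance suits means and standard errors. Counts should match exactly, and p-values are better judged against the precision at which they were reported.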

Critical Issues to Understand:

1. Sample Size Discrepancy (throughout manuscript)

  • Manuscript states: n=12 per group
  • Data shows: n=11 for control group
  • Implication: This affects the statistical power and validity of all control group comparisons. The paper should have explained any subject exclusions.
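
A check like this amounts to counting distinct subjects per group and comparing the counts with the stated n. The sketch below assumes the data has columns named mouse_id and group and that the sleep-deprived group has 12 animals; the column names, IDs, and function name are hypothetical.

```python
from collections import defaultdict


def sample_size_mismatches(rows, reported):
    """Hypothetical helper: map group -> (reported n, observed n) where they differ."""
    ids = defaultdict(set)
    for row in rows:
        # A set counts each animal once, even if it has repeated measurements.
        ids[row["group"]].add(row["mouse_id"])  # assumed column names
    return {
        group: (n, len(ids[group]))
        for group, n in reported.items()
        if n != len(ids[group])
    }


# Placeholder rows: 11 controls, and an assumed 12 sleep-deprived mice.
rows = [{"mouse_id": f"C{i}", "group": "control"} for i in range(11)]
rows += [{"mouse_id": f"S{i}", "group": "sleep_deprived"} for i in range(12)]

mismatches = sample_size_mismatches(rows, {"control": 12, "sleep_deprived": 12})
print(mismatches)  # {'control': (12, 11)}
```

Because the standard error is the standard deviation divided by the square root of n, computing it with n=12 instead of n=11 would understate it by about 4%.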

2. Unit Conversion Error (Open Field - Total Distance)

  • Manuscript reports: 2456 ± 234 cm (control), 1834 ± 187 cm (SD)
  • Data shows: 24.43 ± 1.8 meters (control), 18.38 ± 1.1 meters (SD)
  • Issue: Values off by factor of 100 - data stored in meters but reported as centimeters
  • Why this matters: This type of error suggests inadequate data checking, which raises questions about other results
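
Putting both sets of values in the same unit before comparing them shows where the gap actually lies. This minimal sketch uses the numbers listed for this issue; the group labels and the function name percent_gap are assumptions.

```python
CM_PER_M = 100

# (mean, error term) per group; the group labels are assumed names.
reported_cm = {"control": (2456, 234), "sleep_deprived": (1834, 187)}
data_m = {"control": (24.43, 1.8), "sleep_deprived": (18.38, 1.1)}


def percent_gap(reported, recomputed):
    """Hypothetical helper: signed gap as a percentage of the recomputed value."""
    return round(100 * (reported - recomputed) / recomputed, 1)


gaps = {}
for group, (mean_cm, err_cm) in reported_cm.items():
    mean_m, err_m = data_m[group]
    # Convert the raw data to centimeters before comparing.
    gaps[group] = (
        percent_gap(mean_cm, mean_m * CM_PER_M),
        percent_gap(err_cm, err_m * CM_PER_M),
    )

print(gaps)  # {'control': (0.5, 30.0), 'sleep_deprived': (-0.2, 70.0)}
```

The means differ by less than 1%, while the reported error terms exceed the recomputed ones by 30% and 70%.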

3. Inappropriate Statistical Test (Corticosterone)

  • Issue: Used unpaired t-test for before/after measurements from same mice
  • Should use: Paired t-test accounting for baseline values
  • Manuscript p-value: 0.003
  • Correct paired test: p<0.001
  • Implication: The effect is actually stronger than reported, but the methodological choice shows limited statistical understanding
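
To see why the choice of test matters, compare both t statistics on the same measurements. This sketch uses five made-up baseline/final pairs, not the study's corticosterone data, and assumes the unpaired test is the pooled-variance (Student's) version; the function names are hypothetical.

```python
import math
from statistics import mean, stdev, variance


def paired_t(before, after):
    """Return (t, df) for a paired t-test on within-subject differences."""
    diffs = [b - a for a, b in zip(before, after)]
    n = len(diffs)
    return mean(diffs) / (stdev(diffs) / math.sqrt(n)), n - 1


def unpaired_t(x, y):
    """Return (t, df) for a pooled-variance two-sample t-test (assumed variant)."""
    nx, ny = len(x), len(y)
    df = nx + ny - 2
    pooled = ((nx - 1) * variance(x) + (ny - 1) * variance(y)) / df
    return (mean(y) - mean(x)) / math.sqrt(pooled * (1 / nx + 1 / ny)), df


# Hypothetical values: the mice differ widely, but each rises by 25 to 35 units.
baseline = [100, 140, 80, 160, 120]
final = [130, 165, 115, 185, 155]

t_paired, df_paired = paired_t(baseline, final)
t_unpaired, df_unpaired = unpaired_t(baseline, final)
print(f"paired t({df_paired}) = {t_paired:.2f}")        # paired t(4) = 13.42
print(f"unpaired t({df_unpaired}) = {t_unpaired:.2f}")  # unpaired t(8) = 1.59
```

Both tests see the same mean change of 30. The paired test removes the variation between mice from the denominator, so its statistic is much larger when baseline and final values are strongly correlated.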

4. P-value Precision Errors

  • Target quadrant time: Reports p=0.004, actual p=0.0001
  • Day 5 latency: Reports p=0.02, actual p=0.026
  • Why this matters: Exact p-values matter for meta-analyses and understanding effect strength
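
A quick way to separate rounding from a real mismatch is to round the recomputed p-value to the number of decimals the paper reported. The sketch below assumes ordinary half-up rounding; the function name rounding_check is hypothetical.

```python
from decimal import Decimal, ROUND_HALF_UP


def rounding_check(reported, recomputed):
    """Hypothetical helper: return (rounded value, whether it matches the report).

    Inputs are strings so that the reported number of decimals is preserved.
    """
    stated = Decimal(reported)
    # quantize() rounds to the same number of decimal places as `stated`.
    # Half-up rounding is an assumption about the authors' convention.
    rounded = Decimal(recomputed).quantize(stated, rounding=ROUND_HALF_UP)
    return str(rounded), rounded == stated


print(rounding_check("0.004", "0.0001"))  # ('0.000', False)
print(rounding_check("0.02", "0.026"))    # ('0.03', False)
```

Neither reported value survives the check, although both the reported and recomputed values stay below the conventional 0.05 threshold.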

5. Methods Description Inconsistency

  • Methods state "unpaired t-tests for between-group comparisons"
  • Problem: Corticosterone data are paired samples (baseline and final from same mice)
  • This suggests either unclear writing or misunderstanding of their own analysis

4. Follow-up prompts

Continue the conversation with Claude to refine, expand, or explore further.

Go beyond numbers and check the figures

Verify that visual representations match the underlying data. Claude compares graphs, charts, and tables to raw data values to catch misrepresentations or errors.

Check that all bar heights, error bars, and data points in Figure 2 match the actual data values. Show me any discrepancies.
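
The comparison behind this prompt can be sketched as follows, assuming the bar height and error bar length have already been read off the figure. The 5% tolerance for reading error, the sample values, and the function name check_bar are assumptions for illustration.

```python
import math
from statistics import mean, stdev


def check_bar(values, bar_height, error_bar, rel_tol=0.05):
    """Hypothetical helper: return (height matches mean, matching error types).

    rel_tol is an assumed allowance for imprecision in reading a figure.
    """
    sd = stdev(values)
    candidates = {
        "standard deviation": sd,
        "standard error": sd / math.sqrt(len(values)),
    }
    height_ok = math.isclose(bar_height, mean(values), rel_tol=rel_tol)
    matches = [
        name
        for name, value in candidates.items()
        if math.isclose(error_bar, value, rel_tol=rel_tol)
    ]
    return height_ok, matches


values = [10, 12, 14, 16]  # made-up raw data with a mean of 13
print(check_bar(values, 13.0, 1.3))  # (True, ['standard error'])
print(check_bar(values, 15.0, 2.6))  # (False, ['standard deviation'])
```

Testing the error bar against both candidates also reveals whether the figure legend names the right one.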

Learn what to watch for next time

Claude can explain which red flags are worth investigating when you don't have access to a paper's raw data, such as methodological inconsistencies, suspiciously round numbers, or statistical choices that don't match the study design.

Based on what we found here, teach me what warning signs I should look for when reading other papers in my field. What patterns suggest I should be skeptical, even when I can't verify the raw data?
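
One check that needs no raw data is the GRIM test, chosen here as an example: when measurements are whole numbers (counts or integer ratings), the mean must equal some integer total divided by n. This minimal sketch assumes integer data and half-up rounding; the means shown and the function name are hypothetical.

```python
from decimal import Decimal, ROUND_HALF_UP


def grim_consistent(reported_mean, n):
    """Hypothetical helper: can n integer values produce this rounded mean?

    reported_mean is a string so its number of decimals is preserved.
    Assumes integer data and half-up rounding.
    """
    stated = Decimal(reported_mean)
    # The integer total closest to mean * n is the best candidate.
    total = (stated * n).to_integral_value(rounding=ROUND_HALF_UP)
    return (total / n).quantize(stated, rounding=ROUND_HALF_UP) == stated


# Made-up means for illustration.
print(grim_consistent("3.58", 12))  # True  (43 / 12)
print(grim_consistent("3.55", 12))  # False (no integer total works)
print(grim_consistent("3.55", 11))  # True  (39 / 11)
```

A failed check does not prove an error, but a mean that fits n=11 and not n=12 is a good reason to ask about unreported exclusions. The test has little power once n reaches 100 for means given to two decimals.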

Draft reviewer comments

Frame statistical or methodological issues constructively so authors understand what needs fixing without getting defensive. Claude can help balance specificity with encouragement.

Turn these statistical problems into helpful reviewer comments that are clear about what needs correcting but encouraging about how to fix it.

5. Tricks, tips, and troubleshooting

Start where you already have domain expertise

Verifying papers in your own field is the fastest way to learn how to work with Claude, because you already know which results are plausible. When Claude flags an issue, your domain knowledge helps you judge whether it's a real error or a misunderstanding of field-specific practice. Conversely, when Claude says everything checks out, you can assess whether it tested the right assumptions.

Open the actual Excel file

The preview in chat shows structure, but the real workbook contains working formulas, conditional formatting that highlights issues, dropdown filters for exploring results, and detailed calculation notes. Download and open the file to see how verification works and to learn techniques you can apply when checking other papers.

6. Ready to try for yourself?

Upload any paper with its supplementary data files, describe why you're examining it ("I'm considering citing this extensively" or "these results seem surprising and I want to understand them better"), and let Claude help you build the critical analysis skills that strengthen your research.