Visualize program data

Transform spreadsheets of program statistics into presentation-ready charts, infographics, and dashboards that tell your impact story visually and help demonstrate program satisfaction to stakeholders.

15 min | Claude

1. Describe the task

Bring your data to life. Claude can analyze patterns in your program data and create professional files, so you can turn raw statistics into visual stories that move stakeholders to action. Instead of presenting numbers in static spreadsheets, you can generate dashboards, trend analyses, and impact visualizations that communicate program satisfaction and organizational performance at a glance. For example, you might send Claude a prompt like this:

The uploaded CSV contains quarterly metrics for six programs: Youth Nutrition Workshop, Adult Wellness Seminar, Senior Health Education, Community CPR Training, Mental Health First Aid, and Diabetes Prevention Program.

The data includes participants enrolled and completed, completion rates, satisfaction scores (1-5 scale), Net Promoter Scores, pre/post-test averages, knowledge gains, repeat participants, referrals, volunteer hours, and cost per participant.

I need to create a comprehensive visualization suite for our board meeting next week. Create:

  1. An Excel dashboard with multiple analysis sheets showing program satisfaction trends, learning outcomes, and quarterly comparisons. Use sophisticated formatting with professional color schemes, frozen headers, and clear data hierarchies. Include summary metrics and trend indicators.
  2. A PowerPoint presentation (8-10 slides) that tells our impact story visually. Show satisfaction rankings, participation trends, knowledge gains by program, and key insights. Use premium design with charts that are immediately readable.

The board cares most about program satisfaction, completion rates, and demonstrable learning outcomes. They want to see which programs perform best and where we're improving quarter over quarter. Make the visualizations clear enough for quick comprehension but detailed enough to support strategic decisions.

Design these with consulting-firm quality and use colors that feel professional but warm (we're a health nonprofit, not a corporate consultancy).
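
The prompt asks two concrete questions: which programs perform best, and where they are improving quarter over quarter. Here is a minimal sketch of the arithmetic behind those questions, not the code Claude will write. The program names, scores, and function names are hypothetical placeholders, and it assumes quarter labels such as "Q1" from a single year, so they sort chronologically as text.

```python
from collections import defaultdict
from statistics import mean

# Hypothetical placeholder data: (program, quarter, satisfaction on a 1-5 scale).
rows = [
    ("Program A", "Q1", 4.2), ("Program A", "Q2", 4.5), ("Program A", "Q3", 4.5),
    ("Program B", "Q1", 4.8), ("Program B", "Q2", 4.6), ("Program B", "Q3", 4.7),
]


def rank_programs(rows):
    """Hypothetical helper: rank programs by mean quarterly score, highest first."""
    scores = defaultdict(list)
    for program, _quarter, score in rows:
        scores[program].append(score)
    averages = [(program, round(mean(values), 2)) for program, values in scores.items()]
    return sorted(averages, key=lambda item: item[1], reverse=True)


def quarterly_trend(rows, program):
    """Hypothetical helper: change from the previous quarter, with a direction label."""
    # Assumption: labels like "Q1" within one year sort in calendar order.
    series = sorted((quarter, score) for name, quarter, score in rows if name == program)
    trend = []
    for (_, previous), (quarter, current) in zip(series, series[1:]):
        change = round(current - previous, 2)
        direction = "up" if change > 0 else "down" if change < 0 else "flat"
        trend.append((quarter, change, direction))
    return trend


print(rank_programs(rows))                 # [('Program B', 4.7), ('Program A', 4.4)]
print(quarterly_trend(rows, "Program A"))  # [('Q2', 0.3, 'up'), ('Q3', 0.0, 'flat')]
```

Ranking and trend can point in different directions: in this sample, Program B ranks first while Program A shows the larger gain, which is one reason to ask for both views.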

2. Give Claude context

Connect your data sources and enable key features. Provide your program data so Claude can identify patterns, calculate key metrics, and create visualizations that highlight your most important outcomes. Claude can also flag missing values, inconsistent formats, and outliers, then suggest fixes before building any charts.
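
To make those three kinds of data problems concrete, here is a minimal sketch of how they could be detected. It is an illustration, not the checks Claude runs. The column names, sample rows, the "Q1" to "Q4" label format, and the function name are assumptions, and the outlier test is the common 1.5 × IQR (interquartile range) rule, chosen here for simplicity.

```python
import csv
import io
import re
from statistics import quantiles

# Hypothetical placeholder data with one problem of each kind.
RAW = """program,quarter,enrolled
Program A,Q1,100
Program A,Q2,
Program B,q1,110
Program B,Q2,95
Program C,Q1,105
Program C,Q2,1050
"""


def find_issues(text):
    """Hypothetical helper: return sorted (file line, column, issue) tuples."""
    issues, counts = [], []
    # Line 1 is the header, so data rows start at line 2.
    for line, row in enumerate(csv.DictReader(io.StringIO(text)), start=2):
        values = {c: (row.get(c) or "").strip() for c in ("program", "quarter", "enrolled")}
        issues.extend((line, c, "missing") for c, v in values.items() if not v)

        # Assumption: quarters should be written exactly as Q1, Q2, Q3, or Q4.
        if values["quarter"] and not re.fullmatch(r"Q[1-4]", values["quarter"]):
            issues.append((line, "quarter", "format"))

        if re.fullmatch(r"[0-9]+", values["enrolled"]):
            counts.append((line, int(values["enrolled"])))
        elif values["enrolled"]:
            issues.append((line, "enrolled", "format"))

    # Assumption: flag values more than 1.5 * IQR outside the middle 50%.
    if len(counts) >= 4:
        q1, _, q3 = quantiles([n for _, n in counts], n=4, method="inclusive")
        low, high = q1 - 1.5 * (q3 - q1), q3 + 1.5 * (q3 - q1)
        issues.extend((line, "enrolled", "outlier") for line, n in counts if not low <= n <= high)
    return sorted(issues)


for issue in find_issues(RAW):
    print(issue)
# (3, 'enrolled', 'missing')
# (4, 'quarter', 'format')
# (7, 'enrolled', 'outlier')
```

The sketch reports issues rather than fixing them, because only you know whether a value like 1050 is a typo or an unusually large event.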

Upload your program data as an XLSX or CSV file with a column for each metric you track. Include time periods (quarters, months, or years), program names, and the specific measurements that matter to your stakeholders. The more complete your data, the richer Claude's analysis and visualizations.
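
One workable layout is a row per program per period, with a column per metric. This minimal sketch shows that shape and checks it for completeness before upload. The column names, sample rows, required set, and function name are hypothetical, not a format Claude requires.

```python
import csv
import io
from itertools import product

# Hypothetical column names; substitute the metrics you actually track.
REQUIRED = {"program", "quarter", "enrolled", "completed", "satisfaction"}

# Hypothetical placeholder data: one row per program per quarter.
SAMPLE = """program,quarter,enrolled,completed
Program A,Q1,100,90
Program A,Q2,110,104
Program B,Q1,50,47
"""


def check_completeness(text, required):
    """Hypothetical helper: return (missing columns, missing program/quarter pairs)."""
    reader = csv.DictReader(io.StringIO(text))
    missing_columns = sorted(required - set(reader.fieldnames or []))
    if {"program", "quarter"} & set(missing_columns):
        return missing_columns, []  # Coverage cannot be checked without both keys.

    present = {(row["program"], row["quarter"]) for row in reader}
    programs = sorted({program for program, _ in present})
    quarters = sorted({quarter for _, quarter in present})
    # Any program/quarter combination without a row becomes a gap in a trend chart.
    gaps = [pair for pair in product(programs, quarters) if pair not in present]
    return missing_columns, gaps


print(check_completeness(SAMPLE, REQUIRED))
# (['satisfaction'], [('Program B', 'Q2')])
```

If a gap is real (the program did not run that quarter), say so in your prompt so it is not mistaken for a drop in participation.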

Required context

In addition to uploading the raw data files you want to analyze, enable the Google Drive integration so Claude can draw on supporting documents.

Click the (+) button in the chat bar to browse for files with additional information, such as:

  • Context about your audience: Board members? Funders? Staff? This shapes visualization complexity and emphasis.
  • Your key questions: What decisions will these visualizations inform? What patterns do you want to surface?

Make sure the code execution and file creation option is enabled in settings. Claude needs it to build working Excel dashboards with formulas, charts, conditional formatting, and interactive elements.

Example files:

  • Program Data and Metrics 2024 (XLSX)
  • Board Presentation Context and Audience Notes (DOC)

3. What Claude creates

Claude analyzes your program data to identify trends, calculate performance metrics, and create a visualization suite tailored to your stakeholders' needs. A response might look like this:

Here's what I've created for your board presentation:

1. Excel Dashboard: Wellness_Reach_Program_Visualization_Suite.xlsx

  • Executive Dashboard with annual key metrics and top performers
  • Program Data sheet with all source data, frozen headers, and filters
  • Satisfaction Analysis showing trends by program and quarter
  • Learning Outcomes with pre/post test comparisons and effectiveness scores
  • Quarterly Comparison with growth indicators and trend analysis

2. PowerPoint Presentation: Wellness_Reach_Impact_Presentation.pptx

  • Title slide and 2024 overview with key metrics
  • Program satisfaction rankings (horizontal bar chart)
  • Quarterly participation trends (line chart)
  • Knowledge gains by program (clustered column chart)
  • Top performers showcase with detailed metrics
  • Key insights and recommendations slide

Key findings: Your programs achieved a 94% completion rate and 4.7/5.0 satisfaction score across 2,600+ participants. Senior Health Education and Diabetes Prevention Program lead in satisfaction (4.9/5.0). Community CPR Training shows the strongest growth trajectory with 24% enrollment increase from Q1 to Q3. Knowledge gains average 25+ points across all programs, demonstrating measurable learning impact.
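
Headline figures like these are worth spot-checking before they reach the board. This minimal sketch shows one reasonable way to compute them; Claude's dashboard may define them differently. The sample rows, field names, and function names are hypothetical, and weighting satisfaction and knowledge gain by the number of participants who completed is an assumption.

```python
from typing import NamedTuple


class Row(NamedTuple):
    """Hypothetical record: one program in one quarter."""
    program: str
    quarter: str
    enrolled: int
    completed: int
    satisfaction: float
    pre_test: float
    post_test: float


# Hypothetical placeholder data, unrelated to the findings quoted in the text.
data = [
    Row("Program A", "Q1", 100, 90, 4.0, 60, 85),
    Row("Program A", "Q3", 125, 120, 4.5, 62, 90),
    Row("Program B", "Q1", 50, 50, 5.0, 55, 80),
    Row("Program B", "Q3", 25, 20, 5.0, 50, 72),
]


def headline_metrics(rows):
    """Hypothetical helper: pool all rows into organization-wide figures."""
    enrolled = sum(r.enrolled for r in rows)
    completed = sum(r.completed for r in rows)
    # Assumption: scores are weighted by how many participants completed.
    satisfaction = sum(r.satisfaction * r.completed for r in rows) / completed
    gain = sum((r.post_test - r.pre_test) * r.completed for r in rows) / completed
    return {
        "completion_pct": round(100 * completed / enrolled, 1),
        "satisfaction": round(satisfaction, 2),
        "knowledge_gain": round(gain, 1),
    }


def enrollment_growth(rows, program, start, end):
    """Hypothetical helper: percent change in enrollment between two quarters."""
    enrolled = {r.quarter: r.enrolled for r in rows if r.program == program}
    return round(100 * (enrolled[end] - enrolled[start]) / enrolled[start], 1)


print(headline_metrics(data))
# {'completion_pct': 93.3, 'satisfaction': 4.46, 'knowledge_gain': 26.1}
print(enrollment_growth(data, "Program A", "Q1", "Q3"))  # 25.0
```

The method matters: pooling this sample gives a 93.3% completion rate, while averaging the four row-level rates (90%, 96%, 100%, 80%) gives 91.5%. If your number differs from the dashboard's, ask Claude which method it used.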

4. Follow-up prompts

Continue the conversation with Claude to refine, expand, or explore further.

Add demographic breakdowns

Understand which communities you're serving most effectively.

Create an additional analysis sheet showing how satisfaction and completion rates vary by participant age group and zip code. This will help us understand which communities we're serving most effectively.
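
A breakdown like this needs data that records age group and zip code, which per-program quarterly totals do not. This minimal sketch assumes participant-level records; the fields, sample values, function name, and minimum group size are all hypothetical.

```python
from collections import defaultdict
from statistics import mean

# Hypothetical participant-level records. Zip codes stay strings to keep leading zeros.
FIELDS = ("age_group", "zip", "completed", "satisfaction")
records = [dict(zip(FIELDS, values)) for values in [
    ("18-34", "00001", True, 5),
    ("18-34", "00002", False, None),  # No survey response.
    ("18-34", "00001", True, 4),
    ("65+", "00001", True, 5),
    ("65+", "00002", True, 4),
    ("65+", "00002", True, 3),
    ("35-64", "00002", True, 5),
]]


def breakdown(records, key, min_size=3):
    """Hypothetical helper: completion and satisfaction per value of `key`."""
    groups = defaultdict(list)
    for record in records:
        groups[record[key]].append(record)

    result = {}
    for name, members in sorted(groups.items()):
        # Assumption: groups below min_size are withheld (None) rather than reported.
        if len(members) < min_size:
            result[name] = None
            continue
        scores = [m["satisfaction"] for m in members if m["satisfaction"] is not None]
        result[name] = {
            "n": len(members),
            "completion_pct": round(100 * sum(m["completed"] for m in members) / len(members), 1),
            "satisfaction": round(mean(scores), 2) if scores else None,
        }
    return result


print(breakdown(records, "age_group"))
print(breakdown(records, "zip"))
```

Withholding very small groups keeps a single response from looking like a trend and reduces the chance of identifying an individual participant. Set the threshold according to your own data policy.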

Focus on specific programs

Generate a deep-dive analysis for a specific program.

Generate a deep-dive PowerPoint specifically for our Mental Health First Aid program. Show quarterly trends, participant testimonial themes, and compare our results to national certification standards.

Use Research to understand benchmarks

See how your results compare with the wider nonprofit sector.

Use Research mode to find nonprofit sector benchmarks for our key metrics. I need comparison points for: donor retention rates for organizations in our budget range ($500K-$1M annual), average gift sizes for similar mission areas, and program satisfaction scores for workforce development nonprofits. Then add these benchmarks as reference lines on our existing charts.
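
A benchmark can only become a reference line if your data contains the same metric on the same scale. This minimal sketch separates usable benchmarks from the rest. Every number, metric name, and function name here is a hypothetical placeholder, not a real sector benchmark.

```python
# Hypothetical placeholder values; none of these are real benchmarks or results.
our_metrics = {"satisfaction": 4.5, "completion_pct": 90.0}
benchmarks = {"satisfaction": 4.2, "donor_retention_pct": 50.0}


def compare_to_benchmarks(ours, reference):
    """Hypothetical helper: return (gap per shared metric, benchmarks with no matching data)."""
    # Assumption: a shared name means the same definition and scale on both sides.
    gaps = {name: round(ours[name] - value, 2) for name, value in reference.items() if name in ours}
    unmatched = sorted(name for name in reference if name not in ours)
    return gaps, unmatched


print(compare_to_benchmarks(our_metrics, benchmarks))
# ({'satisfaction': 0.3}, ['donor_retention_pct'])
```

Donor retention and gift size are not among the columns listed in the original prompt, so you would need to upload fundraising data before those benchmarks have anything to be compared against.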

5. Tricks, tips, and troubleshooting

Open the actual files to see full design quality

File previews in chat show basic structure but miss the details that make these outputs impressive. The Excel dashboard contains working formulas, conditional formatting with color scales, frozen header rows for easy navigation, and carefully selected typography that doesn't appear in previews. Download and open both files to experience the full professional quality and continue editing with complete fidelity.
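
An XLSX file is a ZIP archive of XML parts, so you can also confirm these features programmatically. This minimal sketch counts formulas and color scales and checks for frozen panes on each sheet. It assumes the usual xl/worksheets/ layout and the standard SpreadsheetML namespace; the function name and the in-memory sample (a single worksheet part, not a complete workbook) are hypothetical.

```python
import io
import xml.etree.ElementTree as ET
import zipfile

# Assumption: the workbook uses the standard (transitional) SpreadsheetML namespace.
MAIN = "http://schemas.openxmlformats.org/spreadsheetml/2006/main"
NS = {"m": MAIN}


def inspect_workbook(source):
    """Hypothetical helper: summarize each worksheet part in an XLSX path or file object."""
    report = {}
    with zipfile.ZipFile(source) as archive:
        for name in sorted(archive.namelist()):
            if not (name.startswith("xl/worksheets/") and name.endswith(".xml")):
                continue
            root = ET.fromstring(archive.read(name))
            panes = root.findall(".//m:pane", NS)
            report[name] = {
                "frozen": any(p.get("state") in ("frozen", "frozenSplit") for p in panes),
                "formulas": len(root.findall(".//m:c/m:f", NS)),
                "color_scales": len(root.findall(".//m:colorScale", NS)),
            }
    return report


# Hypothetical sample: a frozen top row, one formula, and one color scale rule.
SHEET = f"""<worksheet xmlns="{MAIN}">
  <sheetViews><sheetView workbookViewId="0">
    <pane ySplit="1" topLeftCell="A2" activePane="bottomLeft" state="frozen"/>
  </sheetView></sheetViews>
  <sheetData><row r="2"><c r="C2"><f>B2/A2</f></c></row></sheetData>
  <conditionalFormatting sqref="C2:C10"><cfRule type="colorScale" priority="1"><colorScale>
    <cfvo type="min"/><cfvo type="max"/><color rgb="FFFFFFFF"/><color rgb="FF63BE7B"/>
  </colorScale></cfRule></conditionalFormatting>
</worksheet>"""

sample = io.BytesIO()
with zipfile.ZipFile(sample, "w") as out:
    out.writestr("xl/worksheets/sheet1.xml", SHEET)

print(inspect_workbook(sample))
# {'xl/worksheets/sheet1.xml': {'frozen': True, 'formulas': 1, 'color_scales': 1}}
```

To check the real dashboard, pass its path instead, for example inspect_workbook("Wellness_Reach_Program_Visualization_Suite.xlsx"). A formula count of zero on an analysis sheet suggests the values were written as static numbers and will not update when the source data changes.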

Treat your first version as a strong foundation, then refine iteratively

Claude's initial outputs establish excellent structure and professional design, but you'll spot opportunities for enhancement once you work with the real files. Request specific improvements: "Tighten the spacing on the trend analysis tab," "Add a chart showing donor acquisition cost over time," or "Include margin notes explaining what each metric means." Each round of targeted feedback produces increasingly polished results.

Push beyond defaults with specific design direction

Claude defaults to professional but conservative aesthetics. When visual impact matters, ask for more ambitious design: "Choose a sophisticated color palette with unexpected combinations that still feel trustworthy," "Use premium typography with strong hierarchy; this should look expensive," or "Design like you're preparing this for a major foundation's investment committee." Phrases like "consulting-grade quality" or "portfolio-worthy execution" tell Claude to aim for a higher design standard.

Consider which data stories matter most to different stakeholders

Board members want financial health and risk indicators. Major donors seek impact narratives and return on investment. Grant officers need evaluation data and sustainability metrics. Staff and volunteers respond to program performance and participant feedback. Before finalizing your visualizations, identify your primary audience and emphasize the metrics that resonate with their priorities.

Build incremental visualization capacity rather than attempting everything at once

Start with a single dashboard covering your most important program or campaign, and update it until doing so is part of your quarterly routine. Once that feels effortless, expand to additional programs, more sophisticated analysis, or audience-specific reports. Organizations that try to visualize everything at once risk abandoning the effort when it becomes overwhelming.

6. Ready to try for yourself?

Your program data already contains compelling impact stories. This visualization suite helps you surface those stories in formats that board members can understand at a glance, donors find inspiring, and funders see as evidence of your capacity. Start with the data you have today, see what patterns emerge, then build on that foundation.