Visualize the mechanism behind an explanation mid-chat

Claude builds an interactive visual inline as you talk through the problem. It is shaped to the specific question you're asking, with controls you can adjust and buttons that drill deeper. Useful when a concept has moving parts that text alone can't show.

15 min · Education · Claude

1. Describe the task

Claude can build a visual as part of its answer (a diagram, a chart, something interactive), made for the question you asked and woven into the explanation around it. You drag things and click into what's still unclear, and Claude builds the next visual in response. Claude adds one on its own when it would help; you can also ask for one directly. The diagram isn't a separate artifact: it streams in where the text would have been, and the conversation keeps going.

Here a student knows that a planet speeds up near the sun but not why. Claude builds an animation of the trade-off that they can run themselves, with buttons to go deeper into whatever's still fuzzy.

I'm learning orbital mechanics and I understand that the planet speeds up when it's close to the sun and slows down when it's far. But I don't understand why that trade-off exists. Why can't it just go fast the whole time? Help me understand with a well crafted, interactive, dynamic visualization.

2. Give Claude context

No files needed; the prompt carries the context. Stating what you already know tells Claude where not to start; naming what isn't clicking tells it what to build around.

Required context

Nothing to upload.

3. What Claude creates

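Claude builds three linked views of the same mechanism (the orbit, the gravity well, and the energy budget) and ties them to one slider, so the trade-off plays out in all three at once. The slider puts the orbit's eccentricity in your hands. Drag it and the answer to "why can't it just go fast" shows itself: the energy bar pins the total, so the planet can only gain speed by falling closer to the sun, and it gives that speed back as it climbs away.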

[Image: Claude's response with an interactive orbit visualization: an elliptical orbit showing equal-area sectors at aphelion and perihelion, a Kepler's second law note, gravity well and energy budget panels, an orbit eccentricity slider, and buttons for angular momentum, escape velocity, and changing orbits]
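If you want to check the energy budget with numbers, here is a minimal sketch of the physics behind it. It is not the code Claude generates. It assumes an ideal two-body orbit in made-up units (MU = 1, A = 1) and an illustrative eccentricity of 0.5; the name energy_budget is hypothetical.

```python
import math

# Assumed illustrative units: MU = G * M of the sun, A = semi-major axis.
MU = 1.0
A = 1.0


def energy_budget(e, theta):
    """Hypothetical helper: distance, speed, and energies per unit mass
    at angle theta (radians) past perihelion, for eccentricity e."""
    p = A * (1 - e**2)                 # semi-latus rectum of the ellipse
    r = p / (1 + e * math.cos(theta))  # distance from the sun
    h = math.sqrt(MU * p)              # angular momentum per unit mass
    v_radial = MU / h * e * math.sin(theta)  # motion toward/away from the sun
    v_sideways = h / r                       # motion around the sun
    speed = math.hypot(v_radial, v_sideways)
    return r, speed, 0.5 * speed**2, -MU / r


# Perihelion, a point in between, and aphelion (e = 0.5 is an assumption).
for degrees in (0, 90, 180):
    r, v, kinetic, potential = energy_budget(0.5, math.radians(degrees))
    print(f"r={r:.2f} speed={v:.2f} kinetic={kinetic:.2f} "
          f"potential={potential:.2f} total={kinetic + potential:.2f}")
```

As distance grows from 0.50 to 1.50, kinetic energy falls from 1.50 to 0.17 and potential energy rises from -2.00 to -0.67. The total stays at -0.50 in every row, which is why the planet can't stay fast once it's far out.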

4. Follow-up prompts

Continue the conversation with Claude to refine, expand, or explore further.

Click a button in the visual to go deeper

The buttons at the bottom of the visual send follow-up prompts. Click one and a second visual streams in below, built around that narrower question. The first visual stays in place, so you can scroll between them.

Explain angular momentum conservation in orbits — why does the planet sweep equal areas in equal times?
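The equal-areas rule in that prompt can be tested with a short simulation. This is a rough sketch, not what Claude draws: it assumes made-up units (MU = 1), an orbit with semi-major axis 1 and eccentricity 0.5, and a leapfrog integrator chosen for illustration. The names accel and sweep are hypothetical.

```python
import math

MU = 1.0  # assumed illustrative value of G * M


def accel(x, y):
    """Gravity per unit mass, always pointing at the sun at the origin."""
    r3 = math.hypot(x, y) ** 3
    return -MU * x / r3, -MU * y / r3


def sweep(x, y, vx, vy, duration, steps=1000):
    """Hypothetical helper: return (area swept, path length) over duration."""
    dt = duration / steps
    area = path = 0.0
    for _ in range(steps):
        ax, ay = accel(x, y)
        vx, vy = vx + 0.5 * dt * ax, vy + 0.5 * dt * ay  # half kick
        nx, ny = x + dt * vx, y + dt * vy                # drift
        area += 0.5 * (x * ny - y * nx)  # thin triangle: sun, old, new point
        path += math.hypot(nx - x, ny - y)
        x, y = nx, ny
        ax, ay = accel(x, y)
        vx, vy = vx + 0.5 * dt * ax, vy + 0.5 * dt * ay  # half kick
    return area, path


# Same assumed orbit, same time span, started at each end.
near_area, near_path = sweep(0.5, 0.0, 0.0, math.sqrt(3), 0.5)
far_area, far_path = sweep(-1.5, 0.0, 0.0, -1 / math.sqrt(3), 0.5)
print(f"perihelion: area={near_area:.4f} path={near_path:.2f}")
print(f"aphelion:   area={far_area:.4f} path={far_path:.2f}")
```

Both runs sweep the same area, about 0.2165, even though the planet travels more than twice as far near the sun. Gravity pulls straight toward the sun, so it never changes the angular momentum, and the area swept per unit time is half the angular momentum per unit mass.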

Ask Claude to redraw it with one thing changed

Name a change and Claude redraws the same three panels with the new input, so you can see what holds and what shifts.

Would this same speed-distance trade-off work for a comet with a really eccentric orbit? Rebuild the same visual with that orbit instead and show me what changes.
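To get a feel for what should change in the comet version, here is a small sketch that compares speeds at the two ends of the orbit using the vis-viva equation. The units (MU = 1, A = 1), the three eccentricities, and the name extremes are assumptions for illustration, not values from Claude's visual or from a real comet.

```python
import math

# Assumed illustrative units: MU = G * M of the sun, A = semi-major axis.
MU = 1.0
A = 1.0


def extremes(e):
    """Hypothetical helper: (distance, speed) at perihelion and aphelion."""
    def speed(r):
        return math.sqrt(MU * (2 / r - 1 / A))  # vis-viva equation

    r_near, r_far = A * (1 - e), A * (1 + e)
    return (r_near, speed(r_near)), (r_far, speed(r_far))


# Nearly circular, moderately stretched, and comet-like (assumed values).
for e in (0.1, 0.5, 0.9):
    (r_near, v_near), (r_far, v_far) = extremes(e)
    # At both ends the motion is purely sideways, so r * v is the
    # angular momentum per unit mass and should match.
    print(f"e={e}: speed ratio={v_near / v_far:.2f}, "
          f"r*v near={r_near * v_near:.3f}, far={r_far * v_far:.3f}")
```

What holds: distance times speed matches at both ends of each orbit. What shifts: the speed ratio works out to (1 + e) / (1 - e), so it climbs from about 1.22 to 3 to 19 as the orbit stretches.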

Ask Claude to turn the explainer into a quiz

Claude builds a quiz from the same three panels: it asks what happens at different points in the orbit, you answer, and it tells you what you got right.

Quiz me on what this animation shows. Ask me what happens at different points in the orbit and tell me if I've got the trade-off right.

5. Tricks, tips, and troubleshooting

How you word your prompt shapes what you get

Words like "interactive," "let me adjust," or "something I can play with" steer Claude toward sliders and controls; a plainer description tends to get a static image. The prompt above asks for an "interactive, dynamic visualization," and that phrasing is what gets you a mechanism you can run. If the result looks cramped, asking Claude to clean up the formatting usually fixes it on the next turn.

Tell Claude what you already understand

Mentioning what you already understand tells Claude what to skip, so more of the visual goes to the part that's unclear. One line is enough: the student above already knows the planet speeds up and wants to know why, so the why is what gets animated.

What to do with the visual next

Hover over the visual for options. Copy as image lets you paste it into your notes next to the concept. Save as Artifact keeps the interactive version if you expect to come back to the sliders later. Or ask Claude to write up what clicked, and you get a paragraph to edit into your notes.

6. Ready to try for yourself?

Try it on whatever concept isn't clicking: say where you're stuck and let Claude build something you can watch and adjust. Then hover over what Claude drew to copy an image for your notes, or save it as an Artifact if it's worth keeping past the conversation.