A support team can spend less time watching the escalations channel for the one urgent message. Claude Tag can assess and route each message as it arrives, and @-mention a person only for a P1.
With your ticketing tool connected, give Claude Tag that job as a standing responsibility. With proactive replies on for the channel, Claude triages each escalation without being tagged. It matches the escalation to earlier tickets and tags the team that owns it. It also drafts a first response for an agent to send. Anyone in the channel can correct a severity or an owner, or change when Claude alerts a person.
Set up
What to ask Claude, and what it does
Send the triage instruction once in your escalations channel. From then on, Claude sets a severity and an owner in the thread of each new escalation, whether or not anyone tags Claude. Say that Claude should mention a person only for a P1, and add your severity levels, owners and P1 contact if the channel's history does not already show them.
Here are Claude's replies to four escalations posted one Tuesday, shown together. Each went in its own escalation's thread:
Claude mentioned Zoe, who receives the P1 pages, because three related reports made one escalation a P1. It tagged the account team because the instruction says to tag the team that owns the escalation. It flagged the likely duplicate and left the merge to an agent. The drafted replies are for an agent to send.
Before merging tickets or sending a reply, open the ticket Claude matched and read the draft.
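Writing your triage rules down precisely can help you spot gaps before you put them in an instruction. The following is a minimal sketch of rules like the ones in this example, not how Claude Tag works internally. Every name, handle and field is hypothetical. Exact matching on a symptom label, the threshold of three customers and the P3 default are assumptions made for illustration.

```python
from dataclasses import dataclass

# Hypothetical owners and P1 contact; substitute your own.
OWNERS = {"account": "@account-team", "billing": "@billing-team"}
P1_CONTACT = "@zoe"
P1_THRESHOLD = 3  # Assumption: three customers with one symptom make a P1.


@dataclass
class Escalation:
    id: str
    customer: str
    area: str
    symptom: str  # Assumption: a label that related reports share exactly.


def triage(new, earlier):
    """Return severity, owner, who to mention and any likely duplicate."""
    related = [e for e in earlier if e.symptom == new.symptom]
    # Count distinct customers so repeat reports do not inflate severity.
    customers = {e.customer for e in related} | {new.customer}
    severity = "P1" if len(customers) >= P1_THRESHOLD else "P3"
    # Same customer and symptom: flag it, but leave the merge to an agent.
    duplicate = next((e.id for e in related if e.customer == new.customer), None)
    return {
        "severity": severity,
        "owner": OWNERS.get(new.area, "unassigned"),
        "mention": P1_CONTACT if severity == "P1" else None,
        "possible_duplicate_of": duplicate,
    }


# Hypothetical history: two customers already reported the same symptom.
history = [
    Escalation("T-1", "acme", "account", "login-fails"),
    Escalation("T-2", "globex", "account", "login-fails"),
]
third_report = triage(Escalation("T-3", "initech", "account", "login-fails"), history)
repeat_report = triage(Escalation("T-4", "acme", "account", "login-fails"), history)
print(third_report)
print(repeat_report)
```

In this sketch, a report from a third customer becomes a P1 and mentions the contact, while a repeat from the first customer mentions no one and is only flagged as a possible duplicate.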
Follow-ups
Correct a severity or owner, and have Claude remember it for the channel
Claude corrects a severity or owner when someone replies in the thread, for example to say that ESC-4472 is a P2 because the customer cannot onboard a new team. If asked, it also remembers the correction for the whole channel (channel memory).
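The difference between a one-off fix and a remembered one can be sketched as two separate stores. This is a rough model only, not Claude Tag's actual memory: the `Channel` class, its methods and the reason labels are all hypothetical.

```python
class Channel:
    """Hypothetical model of per-ticket fixes versus channel-wide memory."""

    def __init__(self):
        self.ticket_severity = {}  # ticket id -> corrected severity
        self.remembered = {}       # reason label -> severity for future tickets

    def correct(self, ticket, severity, reason, remember=False):
        # The fix always applies to the ticket in the thread.
        self.ticket_severity[ticket] = severity
        # It is remembered for the channel when someone asks.
        if remember:
            self.remembered[reason] = severity

    def severity_for_new(self, reason):
        # Returns None when nothing is remembered for this reason.
        return self.remembered.get(reason)


channel = Channel()
channel.correct("ESC-4472", "P2", "cannot onboard a new team", remember=True)
print(channel.severity_for_new("cannot onboard a new team"))  # P2
```

With `remember=False`, ESC-4472 would still change to P2, but this sketch would hold no remembered severity for the next ticket with the same reason.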
Tell Claude when to mention you
Claude mentions people only when your instructions say to. Whoever receives the P1 pages can reply under any of Claude's posts and ask to be mentioned only when a decision is needed (decisions that come back to you). In this example Zoe receives the P1 pages, so she is the one who sends that reply.
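One way to read such a request is as an extra filter on top of the P1 rule. The function below is a hypothetical sketch, and it assumes the request narrows P1 mentions rather than adding mentions at other severities.

```python
def should_mention(severity, needs_decision, decisions_only):
    """Hypothetical rule: decide whether the P1 contact gets an @-mention."""
    if severity != "P1":
        return False  # Only a P1 mentions a person.
    if decisions_only:
        # Assumption: the contact's request filters P1s down to open decisions.
        return needs_decision
    return True


print(should_mention("P1", needs_decision=False, decisions_only=False))  # True
print(should_mention("P1", needs_decision=False, decisions_only=True))   # False
```

If you want decisions on lower severities to reach you too, say so explicitly in your reply.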
Ask for the queue at any time
Claude can summarize what was posted over any period and which escalations still need a person. Replace "host-side" with the kind of escalation your team takes first.
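A queue request amounts to a filter by period and a sort by priority. Here is a minimal sketch of that idea, with hypothetical records and field names.

```python
from datetime import datetime


def summarize_queue(escalations, start, end, first_kind="host-side"):
    """Return how many were posted in [start, end) and which still need a person."""
    posted = [e for e in escalations if start <= e["posted"] < end]
    waiting = [e for e in posted if e["needs_person"]]
    # False sorts before True, so first_kind leads.
    waiting.sort(key=lambda e: e["kind"] != first_kind)
    return len(posted), [e["id"] for e in waiting]


# Hypothetical records for illustration.
items = [
    {"id": "T-1", "kind": "billing", "severity": "P1",
     "posted": datetime(2025, 1, 7, 9), "needs_person": True},
    {"id": "T-2", "kind": "host-side", "severity": "P2",
     "posted": datetime(2025, 1, 7, 10), "needs_person": True},
    {"id": "T-3", "kind": "host-side", "severity": "P3",
     "posted": datetime(2025, 1, 7, 11), "needs_person": False},
]
print(summarize_queue(items, datetime(2025, 1, 7), datetime(2025, 1, 8)))
# (3, ['T-2', 'T-1'])
```

Note that this ordering puts a host-side P2 ahead of a billing P1, so state in your request whether kind or severity should come first.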
Have Claude reply only when tagged
With Respond automatically off, an escalation reaches Claude only when someone tags Claude in its thread. This lasts until someone in the channel turns the setting back on, which anyone can do (quiet the whole channel).
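The setting behaves like a simple gate on each escalation. A minimal sketch, with a hypothetical function name and parameters:

```python
def reaches_claude(respond_automatically, tagged_in_thread):
    """Hypothetical gate: does this escalation get a reply from Claude?"""
    # On: every escalation is triaged. Off: only threads that tag Claude.
    return respond_automatically or tagged_in_thread


for auto in (True, False):
    for tagged in (True, False):
        print(f"auto={auto}, tagged={tagged}: {reaches_claude(auto, tagged)}")
```

In this model, the only case with no triage is an untagged thread while the setting is off, so an urgent escalation posted then needs someone to tag Claude.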
Tips
Let Claude draft, and have a person send
Claude can write a customer reply but does not send it. Each draft waits in the escalation's thread until an agent reviews it and sends it from your support tool.
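This draft-then-send flow can be modeled as a small approval step. The sketch below is illustrative only: the `Draft` class, its methods and the sample values are hypothetical and do not correspond to any support tool's API.

```python
from dataclasses import dataclass
from typing import Optional


@dataclass
class Draft:
    """Hypothetical customer reply that waits for a human review."""
    ticket: str
    text: str
    reviewed_by: Optional[str] = None
    sent: bool = False

    def review(self, agent, edited_text=None):
        # The agent may edit the wording before approving it.
        if edited_text is not None:
            self.text = edited_text
        self.reviewed_by = agent

    def send(self):
        # Block sending until a person has reviewed the draft.
        if self.reviewed_by is None:
            raise PermissionError("an agent must review the draft first")
        self.sent = True


# Hypothetical ticket, text and agent name.
draft = Draft("T-1", "Thanks for the report. We are looking into it.")
draft.review("agent-a")
draft.send()
print(draft.sent)  # True
```

Making review a required step keeps a person accountable for every message the customer receives.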
Related resources
- Learn more in the Introduction to Claude Tag course.
- Get started with Claude Tag: add @Claude to a channel and see what it can read there.
- Triage requests: the Claude Tag docs page this use case is based on.