Prep call look-ahead

Agendas and context for every meeting next week.

10 min · Claude Cowork

Set up

Try a plugin

The Productivity plugin ships with /start and other personal-planning skills you can use as a starting point. They are already structured to walk a calendar and gather context for each event. If your admin manages plugins and this one isn't available yet, skip this step. The prompt below works without it.

Productivity: Skills for inbox sweeps, daily rundowns, meeting prep, and decision logs
/start: Walk next week's calendar and write a context-and-agenda brief per meeting
/task-management: Track the prep tasks and owners that fall out of the week-ahead

Connect your tools

Claude can do more when it works directly with your systems. You control its permissions and access.

Add a connector for each tool you want Claude to use. This workflow draws on Calendar, Slack, Gmail, and Drive.

Set your working folder

Create a Week-of-<date> folder and point Claude at it. The week-ahead doc, each meeting's agenda, and any prep notes you add through the week land there together. If you run this every week, create a project from the parent folder so your agenda format and prep preferences stay attached.

Planning / Week-of-2026-04-27
week-ahead.md               Apr 26, 2026    9 KB
staff-meeting-agenda.docx   Apr 26, 2026   14 KB
open-items-carryover.md     Apr 24, 2026    2 KB

In Cowork’s chat bar: Planning / Week-of-2026-04-27

The prompt

Copy this into Claude

Look at my calendar for next week. For each meeting, pull the context: the last time we met, related Slack threads, attached or mentioned docs, and open items I owe them. Draft a one-paragraph agenda for each and flag the three I most need to prep for. Write it all to a single week-ahead doc for Sunday night.

Working folder: Planning / Week-of-2026-04-27
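
To picture the shape of what the prompt asks for, here is a minimal sketch of a single week-ahead doc: the meetings to prep for first, then an agenda and context for each. It is an illustration, not how Claude or the plugin builds the doc. The Meeting record, the prep_score ranking, render_week_ahead, and the sample meetings are all hypothetical, and the simple count-based score only stands in for the judgment call you are asking Claude to make.

```python
from dataclasses import dataclass, field


@dataclass
class Meeting:
    """Hypothetical record: one event plus the context the prompt lists."""
    title: str
    agenda: str
    last_met: str = "none found"
    slack_threads: list[str] = field(default_factory=list)
    docs: list[str] = field(default_factory=list)
    open_items: list[str] = field(default_factory=list)


def prep_score(m: Meeting) -> int:
    # Assumption: items you owe count double; threads and docs count once.
    return 2 * len(m.open_items) + len(m.slack_threads) + len(m.docs)


def render_week_ahead(meetings: list[Meeting], top_n: int = 3) -> str:
    """Hypothetical layout: flagged meetings first, then every meeting."""
    # sorted() is stable, so ties keep their calendar order.
    flagged = sorted(meetings, key=prep_score, reverse=True)[:top_n]
    lines = ["# Week ahead", "", "## Prep first"]
    lines += [f"- {m.title}" for m in flagged]
    for m in meetings:  # the body stays in calendar order
        lines += [
            "",
            f"## {m.title}",
            m.agenda,
            "",
            f"- Last met: {m.last_met}",
            f"- Slack threads: {', '.join(m.slack_threads) or 'none'}",
            f"- Docs: {', '.join(m.docs) or 'none'}",
            f"- I owe: {', '.join(m.open_items) or 'nothing'}",
        ]
    return "\n".join(lines) + "\n"


# Hypothetical sample meetings.
sample = [
    Meeting("Design sync", "Review open designs."),
    Meeting("Staff meeting", "Walk the week's priorities.",
            open_items=["send status notes"]),
]
print(render_week_ahead(sample, top_n=1))
```

Putting the flagged meetings at the top means the priority call is the first thing you read on Sunday night.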

Why this works

Source

List the sources to pull from. Naming "the last time we met, related Slack threads, attached or mentioned docs, and open items I owe them" tells Claude exactly which sources to chase for each meeting, so the brief is grounded rather than generic.

Prompt

Ask which ones matter most. "Flag the three I most need to prep for" makes Claude commit to a priority call instead of giving every meeting equal weight.

Prompt

Ask for one combined output. "Write it all to a single week-ahead doc" gives you something you can read top to bottom on Sunday instead of clicking through a folder of files.

Source

Send output to a folder you'll reuse. The Week-of folder is where the briefing, the agendas, and your own notes accumulate through the week, so Friday's retro can read straight from it.

Get a better draft

Practice

Add an example to match. Drop an example you like into the folder and Claude matches your structure and voice.

Practice

Ask it to flag uncertainty. Add "flag anything you're not confident about" so you know where to look first when you review the draft.

Make Claude work for you

A plugin skill is a starting point. Customize it with your own practices and expertise, or save what you've done as a skill of your own. A few minutes of conversation and it runs with your standards from then on.

Make what we've done in this task so far into a skill, or edit the /start skill with my feedback.

Working folder: Planning

Make it repeatable

Run it every Sunday at 5pm

The briefing should be waiting before the week starts. Ask Claude to set up a scheduled task, or open Scheduled in the sidebar and create one there. The customized skill then runs every Sunday afternoon and writes to a fresh Week-of folder.

Set up a scheduled task: run /start every Sunday at 5:00pm, create a Week-of-<next-monday> folder under Planning, and write the week-ahead doc and per-meeting agendas there.

Working folder: Planning

Scheduled task (active)
Week-ahead chief of staff

Runs /start against Calendar, Slack, Gmail, and Drive and writes the briefing and agendas to a new Week-of folder.

Every Sunday at 5:00pm
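
The Week-of-<next-monday> placeholder comes down to a small date rule, and it helps to know which folder a given run should land in. This is a minimal sketch, assuming "next Monday" means the first Monday strictly after the run date and that the date is written as YYYY-MM-DD, as in Week-of-2026-04-27. The next_monday and week_folder helpers are hypothetical, not part of Cowork or the plugin.

```python
from datetime import date, timedelta
from pathlib import Path


def next_monday(today: date) -> date:
    """Hypothetical helper: first Monday strictly after `today`."""
    # weekday() is 0 for Monday and 6 for Sunday, so Sunday moves 1 day
    # forward and Monday moves a full 7 (assumed meaning of "next").
    return today + timedelta(days=7 - today.weekday())


def week_folder(parent: Path, today: date) -> Path:
    """Hypothetical helper: build the Week-of path without creating it."""
    return parent / f"Week-of-{next_monday(today).isoformat()}"


# A run on Sunday, Apr 26, 2026 targets the next day's folder.
print(week_folder(Path("Planning"), date(2026, 4, 26)).name)
# prints Week-of-2026-04-27
```

Under this reading, a run that slips to Monday would target the following week's folder, so name the date explicitly if you rerun the task late.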

Share with your teammates

Your customized /start now carries your skip list, your prep tiers, and your agenda format. Share it so your direct reports and your executive assistant produce briefings in the same shape, and anyone covering for you walks into Monday with the same context you would have.

Going forward