When you need to assemble a weekly status update, most of it is already written down somewhere. The decisions are in the week's threads, and the open items are in the tracker. The work is collecting them and checking the threads against the tracker.
With Claude Tag in the team's channel and the tracker connected, set up a routine. Claude does that gathering on a schedule and posts the draft in the channel, where anyone on the team can reply to correct it before the project lead forwards it.
Set up
What to ask Claude, and what it does
Send your request once in your team's channel, setting the day, time zone, and sections your team wants. Every week after that, Claude posts a digest built from the channel's threads and the tickets and pull requests linked in them. You can add more sources later, such as another channel or the week's merged pull requests, with another message.
Claude posts the digest every Friday until someone in the channel changes or pauses the routine.
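To make the gathering step concrete, here is a minimal sketch of one way a digest could be built from threads and the tickets linked in them. It illustrates the idea and does not show how Claude works internally. The `build_digest` helper, the "Decision:" prefix, the ticket key format, the section names, and the sample data are all assumptions.

```python
import re

# Assumption: ticket keys look like APP-12. Adjust the pattern for your tracker.
TICKET_KEY = re.compile(r"\b[A-Z]+-\d+\b")


def build_digest(threads, tracker):
    """Hypothetical helper: collect decisions and linked tickets that are still open."""
    decisions, open_items, seen = [], [], set()
    for text in threads:
        # Assumption: decisions are marked with a "Decision:" prefix.
        if text.lower().startswith("decision:"):
            decisions.append(text.split(":", 1)[1].strip())
        # Look up each linked ticket in the tracker and list each open one only once.
        for key in TICKET_KEY.findall(text):
            if key not in seen and tracker.get(key) == "open":
                open_items.append(key)
            seen.add(key)
    return {"Decisions": decisions, "Still open": open_items}


# Made-up sample data for illustration only.
threads = [
    "Decision: ship the export fix first (APP-12)",
    "APP-15 still needs review",
    "APP-12 merged",
]
tracker = {"APP-12": "closed", "APP-15": "open"}
print(build_digest(threads, tracker))
# {'Decisions': ['ship the export fix first (APP-12)'], 'Still open': ['APP-15']}
```

In this sketch the thread text supplies the decisions, while the tracker decides what counts as open.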
Before you forward the post, open the ticket behind anything listed as still open and confirm its state.
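That check amounts to comparing the digest's open list with the tracker's current state. The sketch below shows the comparison, assuming you have the current ticket states as a simple mapping. The `stale_items` helper, the ticket keys, and the state names are hypothetical.

```python
def stale_items(listed_open, current_state):
    """Hypothetical helper: return listed tickets that are not currently open."""
    return {
        # Report the current state, or flag tickets missing from the tracker data.
        key: current_state.get(key, "not found")
        for key in listed_open
        if current_state.get(key) != "open"
    }


# Made-up sample data: what the digest lists versus what the tracker says now.
listed = ["APP-15", "APP-21", "APP-30"]
current = {"APP-15": "open", "APP-21": "closed"}
print(stale_items(listed, current))
# {'APP-21': 'closed', 'APP-30': 'not found'}
```

Anything this returns is worth correcting in a reply before the post is forwarded.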
Follow-ups
Tailor Claude's response to what you need
Anyone in the channel can reply under the post to correct it or to ask Claude to watch one item, and Claude includes that in the next digest (reply in the thread to steer). To learn more about applying and managing agents like Claude Tag with your team, visit our Introduction to Claude Tag course.
Add another channel or tool to what the digest reads
Anyone in the channel can change what a routine covers by describing the change, and Claude applies it from the next run (manage standing work).
See the channel's routines
Claude lists a channel's routines when asked, with the day and time it scheduled for each. Check those times to confirm the time zone.
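The time zone matters because one scheduled moment can fall on a different day for different teammates. Here is a minimal sketch of that conversion, assuming a run at 16:00 UTC on a Friday. The `local_run_time` helper, the date, and the fixed UTC offsets are assumptions for illustration.

```python
from datetime import datetime, timedelta, timezone


def local_run_time(scheduled, utc_offset_hours):
    """Hypothetical helper: show a scheduled run as weekday and time at a fixed UTC offset."""
    local = scheduled.astimezone(timezone(timedelta(hours=utc_offset_hours)))
    return local.strftime("%A %H:%M")


# Assumption: the routine is scheduled for Friday 16:00 UTC.
scheduled = datetime(2025, 1, 10, 16, 0, tzinfo=timezone.utc)
print(local_run_time(scheduled, -8))  # Friday 08:00
print(local_run_time(scheduled, 9))   # Saturday 01:00
```

Fixed offsets ignore daylight saving time. For named zones, Python's standard `zoneinfo` module handles those shifts.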
Stop the weekly digest
Anyone in the channel can stop a routine by naming it, and a single message is enough to set it up again later.
Related resources
- Learn more in the Introduction to Claude Tag course.
- Get started with Claude Tag: add @Claude to a channel and see what it can read there.
- Set up routines: the Claude Tag docs page this use case is based on.