Work through grant options in chat

Claude plots every funder in one view (odds, award, deadline, effort), and together you filter, test scenarios, prioritize, and narrow the list. It suits decisions where no single sort order shows the full picture.

15 min · Research · Claude.ai

1. Describe the task

Some decisions have more dimensions than a sorted list can show: every sort order surfaces one thing and hides the rest. Ask Claude in chat, and a chart appears as part of its answer with all the tradeoffs visible at once. You work through it together, filtering and testing scenarios until a shortlist takes shape.

Here a researcher has a long list of grant opportunities and needs to decide which few applications to write. Claude plots them on a risk-reward scatter plot, with filters that narrow the chart and table together and buttons that turn the picture into a ranked shortlist.

I'm planning grant submissions for next year and there are a lot of funders to choose between. Can you show me the tradeoffs in a way I can actually see — like, which ones are long shots for big money versus safer bets for smaller awards? Flag anything with a deadline coming up soon.

2. Give Claude context

If you have a spreadsheet with amounts, rough success rates, and deadlines, attach it. If not, describe your field and the kinds of funders you're considering, and Claude can fill in the chart from what it knows about the major programs.
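
If you want to sanity-check a sheet before attaching it, here is a minimal sketch. The column names, the load_grants helper, and every row are hypothetical; nothing here is a required format. It catches one easy mistake, a success rate typed as a percentage instead of a fraction.

```python
import csv
import io
from datetime import date

# Assumption: hypothetical column names and placeholder rows, not real funders or rates.
SHEET = """funder,amount_usd,success_rate,deadline,effort_weeks
Funder A,500000,0.10,2026-03-16,8
Funder B,50000,0.40,2026-02-09,2
"""


def load_grants(text):
    """Parse CSV text into typed rows, rejecting rates outside 0..1."""
    grants = []
    for row in csv.DictReader(io.StringIO(text)):
        rate = float(row["success_rate"])
        if not 0 <= rate <= 1:
            raise ValueError(f"{row['funder']}: use 0.10 for 10%, got {rate}")
        grants.append({
            "funder": row["funder"],
            "amount": int(row["amount_usd"]),
            "rate": rate,
            # fromisoformat parses YYYY-MM-DD and raises on malformed dates
            "deadline": date.fromisoformat(row["deadline"]),
            "weeks": int(row["effort_weeks"]),
        })
    return grants


grants = load_grants(SHEET)
print(len(grants), "grants loaded")  # 2 grants loaded
```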

Required context

Nothing is strictly required. For a chart grounded in your actual pipeline, attach your spreadsheet.

3. What Claude creates

Claude folds four spreadsheet columns into one chart, using the two axes, dot size, and color, so all the tradeoffs are in view at once. Long shots (low odds, large award) cluster upper-left, safe bets (better odds, smaller award) cluster lower-right, and your strategy sits somewhere between those corners. The expected-value card at the top is the one number that accounts for the odds of winning, and the gap between it and the raw total of all awards tells you how much of your list is lottery tickets.
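
To see what that gap measures, here is a minimal sketch, assuming the usual definition of expected value (each award multiplied by its success rate, then summed). The funders, amounts, and rates are made-up placeholders, and the card itself may be calculated differently.

```python
# Assumption: placeholder (funder, award in USD, success rate) rows, not real data.
grants = [
    ("Funder A", 500_000, 0.10),
    ("Funder B", 50_000, 0.40),
    ("Funder C", 1_000_000, 0.05),
]

# Raw total: what you would get if every application were funded.
raw_total = sum(amount for _, amount, _ in grants)

# Expected value: each award weighted by its chance of being funded.
expected = sum(amount * rate for _, amount, rate in grants)

print(f"Raw total:      ${raw_total:,.0f}")  # Raw total:      $1,550,000
print(f"Expected value: ${expected:,.0f}")  # Expected value: $120,000
print(f"Share of raw:   {expected / raw_total:.1%}")  # Share of raw:   7.7%
```

In this made-up list, Funder C supplies nearly two-thirds of the raw total but adds no more expected value than Funder A, which is what a lottery ticket looks like in the numbers.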

4. Follow up prompts

Continue the conversation with Claude to refine, expand, or explore further.

Click a point on the chart to see the full profile

Click any point and Claude opens that grant's profile beneath the chart, which stays in place.

The NSF CAREER dot — open it up. Deadline, page limits, what makes an application competitive.

Ask Claude to write a schedule from the chart

Claude writes a week-by-week schedule using the deadlines from the chart, with start dates calculated backward from each submission date.

Turn the next-90-days grants into a submission timeline. Work backwards from each deadline and tell me when to start each one.
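
The backward calculation behind that request can be sketched as follows. The dates, the effort estimates, the one-week review buffer, and the start_dates helper are all assumptions for illustration, not how Claude necessarily builds the schedule.

```python
from datetime import date, timedelta

# Assumption: placeholder (funder, deadline, weeks of writing) rows.
grants = [
    ("Funder A", date(2026, 3, 16), 8),
    ("Funder B", date(2026, 2, 9), 2),
    ("Funder C", date(2026, 6, 1), 10),
]


def start_dates(grants, today, window_days=90, buffer_weeks=1):
    """Return (start, funder, deadline) for deadlines inside the window, earliest start first."""
    cutoff = today + timedelta(days=window_days)
    plan = [
        # Work backward: deadline minus writing time minus a hypothetical review buffer.
        (deadline - timedelta(weeks=weeks + buffer_weeks), name, deadline)
        for name, deadline, weeks in grants
        if today <= deadline <= cutoff
    ]
    return sorted(plan)


plan = start_dates(grants, today=date(2026, 1, 5))
for start, name, deadline in plan:
    print(f"{name}: start {start}, due {deadline}")
# Funder A: start 2026-01-12, due 2026-03-16
# Funder B: start 2026-01-19, due 2026-02-09
```

Sorting by start date rather than deadline matters: here the grant due last in the window is the one to begin first.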

Tell Claude what's changed and it redraws the chart

Claude redraws the chart with your update: the submitted grant moves to in-progress, and the remaining grants are re-ranked.

I submitted the R03 yesterday. Redraw with that one marked as in-progress and re-rank what's left.
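
One plausible way to re-rank, sketched under assumptions: set the submitted grant aside and order the rest by expected value per week of effort. That scoring rule, the rerank helper, and the rows are hypothetical; you can ask Claude to rank by any criterion you prefer.

```python
# Assumption: placeholder rows, not real funders, awards, or rates.
grants = [
    {"funder": "Funder A", "amount": 500_000, "rate": 0.10, "weeks": 8},
    {"funder": "Funder B", "amount": 50_000, "rate": 0.40, "weeks": 2},
    {"funder": "Funder C", "amount": 1_000_000, "rate": 0.05, "weeks": 10},
]


def rerank(grants, in_progress):
    """Drop in-progress grants, then sort the rest best-first."""
    remaining = [g for g in grants if g["funder"] not in in_progress]
    # Hypothetical score: expected dollars per week of writing.
    return sorted(
        remaining,
        key=lambda g: g["amount"] * g["rate"] / g["weeks"],
        reverse=True,
    )


before = [g["funder"] for g in rerank(grants, set())]
after = [g["funder"] for g in rerank(grants, {"Funder B"})]
print(before)  # ['Funder B', 'Funder A', 'Funder C']
print(after)  # ['Funder A', 'Funder C']
```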

5. Tricks, tips, and troubleshooting

How you word your prompt shapes what you get

"Long shots for big money versus safer bets" names the tension directly, and that is what gets you a chart where the tradeoff is spatial, with every dimension visible at once. The same approach works for any decision where you're weighing several variables: staffing, roadmap priority, anything that doesn't sort cleanly by one column.

Check the visual against your own understanding

If you ran this without a sheet and Claude filled in the numbers, expect the success rates to be roughly right for major federal mechanisms and less certain for foundations that don't publish them. The chart shows the shape of the decision; confirm any single dot against the program page before you write the application.
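
A quick way to see why an unpublished rate deserves a second look is to give each rate a low and high guess. In this sketch the two programs, their awards, their rate ranges, and the ev_range helper are all invented for illustration.

```python
# Assumption: placeholder award and (low, high) success-rate guesses.
federal = (300_000, 0.12, 0.16)     # narrow range: rate is published
foundation = (200_000, 0.05, 0.25)  # wide range: rate is a guess


def ev_range(amount, low, high):
    """Expected value at the low and high rate, rounded to whole dollars."""
    return round(amount * low), round(amount * high)


fed_low, fed_high = ev_range(*federal)          # 36000, 48000
found_low, found_high = ev_range(*foundation)   # 10000, 50000

# If the ranges overlap, the order of the two depends on the guessed rate.
order_uncertain = fed_low <= found_high and found_low <= fed_high
print(order_uncertain)  # True
```

When the ranges overlap like this, that pair of dots is where checking the program page is most likely to change your shortlist.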

What to do with the visual next

Save as Artifact lets you come back mid-season: submit an application, tell Claude, and have it redraw the chart with what's left. Or ask Claude to turn the deadlines into a schedule you keep. The chart is a working surface you return to as the season goes on.

6. Ready to try for yourself?

Try it on the decision you keep re-sorting: describe the tradeoffs you're trying to hold at once, and let Claude give the decision a shape. Hover over the chart for options to copy it as an image or save it as an Artifact to revisit later.