Workflow improvement planner

Turn process pain points into structured improvement plans. Claude helps nonprofits define workflow challenges and design AI-powered solutions that save time and increase capacity.

15 min · Operations · Claude.ai

1. Describe the task

Ask Claude to create an artifact: a comprehensive planning template that guides you through defining your workflow improvement opportunity.

I need help defining a workflow improvement opportunity at my nonprofit. Can you create a detailed artifact that asks me questions to capture all the important context about a process we want to improve?

The artifact should help me think through:

  • What the current workflow looks like
  • Where the pain points and bottlenecks are
  • What inputs and outputs are involved
  • What success would look like
  • Any constraints we're working within

Make this comprehensive enough that when I complete it, it provides me with a file that I can give back to Claude with all the information needed to design a practical solution. Include clear instructions at the end for how to use the completed template with Claude.

Format this as a well-designed artifact that's easy to fill out, with clear sections, fill-in-the-blank areas, and helpful prompts that make sure I don't miss important details.

2. Give Claude context

Required context

Upload files from your current process so Claude can tailor the template to real context instead of producing a generic one.

  • monthly-donor-report-process (PDF)
  • volunteer-intake-form (PDF)

3. What Claude creates

Claude produces an artifact with fill-in-the-blank sections covering your current workflow, pain points, inputs and outputs, success criteria, and constraints. The template includes instructions for completing it and guidance on using the finished document with Claude to design solutions.

I've recreated the Nonprofit Workflow Improvement Assessment tool! This is a comprehensive multi-step form that helps document workflow improvement opportunities and generates a structured prompt for Claude.

The tool includes:

  • 10 sections covering identification, current state, challenges, inputs/outputs, constraints, technical details, decision points, metrics, additional context, and review
  • Progress tracking with a visual progress bar and percentage
  • Smart form fields with conditional inputs (checkboxes that reveal text fields when selected)
  • Navigation between sections with back/continue buttons
  • Export functionality that generates a comprehensive, formatted prompt you can copy or download
  • Professional design with a clean, nonprofit-friendly aesthetic using stone and amber colors

The final section provides a formatted request that captures all the details entered throughout the assessment, ready to be used with Claude for workflow improvement recommendations.
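
If you're curious how progress tracking and export might work behind the form, here is a minimal sketch, not the code Claude generates. It assumes each section's answer is stored as plain text, that the tenth section (review) only displays the result, and that progress is the share of the other nine sections with a non-blank answer. The function names, the prompt wording, and the sample answers are hypothetical.

```python
# The nine input sections named in the tool's description.
# Assumption: the tenth section, "review", displays the export and takes no input.
INPUT_SECTIONS = [
    "Identification", "Current state", "Challenges", "Inputs/outputs",
    "Constraints", "Technical details", "Decision points", "Metrics",
    "Additional context",
]


def progress_percent(answers: dict[str, str]) -> int:
    """Hypothetical helper: percentage of input sections with a non-blank answer."""
    done = sum(1 for name in INPUT_SECTIONS if answers.get(name, "").strip())
    return round(100 * done / len(INPUT_SECTIONS))


def export_prompt(answers: dict[str, str]) -> str:
    """Hypothetical helper: join all sections into one copyable prompt."""
    lines = ["Please review this workflow and recommend improvements.", ""]
    for name in INPUT_SECTIONS:
        # Mark skipped sections explicitly instead of omitting them.
        text = answers.get(name, "").strip() or "(not provided)"
        lines.append(f"{name}: {text}")
    return "\n".join(lines)


# Hypothetical sample answers for a partly completed form.
answers = {
    "Identification": "Monthly donor report",
    "Challenges": "Manual copying between spreadsheets",
    "Constraints": "Free tools only",
}
print(progress_percent(answers))  # 3 of 9 sections answered: prints 33
print(export_prompt(answers))
```

Labeling blank sections "(not provided)" keeps the gaps visible, so you or Claude can see what still needs filling in.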

4. Follow-up prompts

Continue the conversation with Claude to refine, expand, or explore further.

Get solution recommendations

Find out which parts of your process Claude can improve and which features fit your situation, then see the workflow in practice through examples matched to your needs.

I've completed the workflow improvement template. Please review my responses and help me understand: (1) How Claude can specifically address the challenges I've outlined, (2) Which Claude features would be most valuable (Extended Thinking, file creation, MCP connections), (3) A practical step-by-step workflow I can implement, (4) Any templates or examples I'll need.

Create implementation materials

Get example prompts you can use right away, any template files you need, instructions for connecting tools, and a step-by-step setup guide.

Based on the workflow improvement I've defined, create the specific materials I need to implement this: example prompts I'll use, any template files I should have, specific MCP connections to set up, and a step-by-step guide I can follow.

Refine for your constraints

Adjust the plan to your real constraints, such as free tools only, limited technical expertise on staff, or team members who are new to AI.

The solution you suggested sounds great, but I need to adjust for our reality. We can only use free tools, we don't have technical expertise on staff, and I need this to work for someone with limited AI experience. Can you simplify this and make it more accessible?

5. Tricks, tips, and troubleshooting

Be specific about frequency and volume

When completing the template, don't just say "monthly reports." Specify: "15-page donor report, created by 5th of each month, typically takes development director 8 hours, uses data from 3 different spreadsheets." This specificity helps Claude design solutions that actually match your scale.
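
Specific numbers also let you estimate what a task costs over a year. This small sketch uses the donor report figures above (monthly, 8 hours, 3 spreadsheets) and assumes the report runs all 12 months at a steady 8 hours each time. The class and field names are hypothetical.

```python
from dataclasses import dataclass


@dataclass
class RecurringTask:
    """Hypothetical record of one recurring task's frequency and volume."""
    name: str
    runs_per_year: int
    hours_per_run: float
    data_sources: int

    def annual_hours(self) -> float:
        # Assumption: every run takes about the same amount of time.
        return self.runs_per_year * self.hours_per_run

    def summary(self) -> str:
        # One line that can be pasted into the planning template.
        return (
            f"{self.name}: {self.runs_per_year} runs/year x "
            f"{self.hours_per_run:g} h = {self.annual_hours():g} h/year, "
            f"{self.data_sources} data sources"
        )


report = RecurringTask("15-page donor report", 12, 8, 3)
print(report.summary())
# 15-page donor report: 12 runs/year x 8 h = 96 h/year, 3 data sources
```

A yearly total like this gives you a baseline to compare against once a new workflow is in place.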

Include examples or samples if possible

Claude designs better solutions when it can see what you actually work with. If you have an anonymized sample report, a template you currently use, or example data, mention it in the planning template and upload the files alongside it.
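
One way to prepare sample data before uploading is to swap names for stable aliases and drop contact columns. The sketch below assumes a CSV export with hypothetical "name", "email", and "amount" columns; the function name and the sample rows are made up for illustration.

```python
import csv
import io


def pseudonymize(csv_text: str, id_column: str, drop_columns: set[str]) -> str:
    """Hypothetical helper: alias one identifying column and remove others."""
    reader = csv.DictReader(io.StringIO(csv_text))
    kept = [col for col in reader.fieldnames if col not in drop_columns]

    out = io.StringIO()
    # extrasaction="ignore" skips the dropped columns when each row is written.
    writer = csv.DictWriter(
        out, fieldnames=kept, extrasaction="ignore", lineterminator="\n"
    )
    writer.writeheader()

    aliases: dict[str, str] = {}
    for row in reader:
        # The same original value always maps to the same alias.
        row[id_column] = aliases.setdefault(
            row[id_column], f"Donor {len(aliases) + 1}"
        )
        writer.writerow(row)
    return out.getvalue()


# Made-up sample rows; the column names are assumptions.
sample = (
    "name,email,amount\n"
    "Ana Ruiz,ana@example.org,50\n"
    "Bo Chen,bo@example.org,75\n"
    "Ana Ruiz,ana@example.org,20\n"
)
print(pseudonymize(sample, "name", {"email"}))
# name,amount
# Donor 1,50
# Donor 2,75
# Donor 1,20
```

Stable aliases preserve patterns such as repeat gifts. Free-text notes or unusual amounts can still identify someone, so review the output before sharing it.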

Don't self-censor workflow problems

Be honest about what's broken. "Takes forever" isn't helpful, but "requires manually copying 200 donor records from Salesforce into Excel, then reformatting each one" gives Claude a specific inefficiency to address. The more candid you are about pain points, the better the solution.

Think beyond time savings

Workflow improvements aren't just about speed. Note where quality suffers ("errors creep in during manual data entry"), where knowledge is trapped ("only Sarah knows how to do this"), where scaling fails ("works for 50 clients but breaks at 100"), or where stress peaks ("always a rush right before board meetings"). These insights lead to better solutions.

Connect your data sources for deeper solutions

If your workflow involves pulling data from Google Drive, coordinating via Gmail, or checking Google Calendar, enable those Model Context Protocol (MCP) connections before working with Claude on solutions. Claude can then design workflows that access your systems directly instead of relying on manual file exports. Visit the MCP directory to see available connections for nonprofit tools.

6. Ready to try for yourself?

Generate your planning template, work through it to capture your workflow challenge, then bring it back to Claude to design a solution that fits your nonprofit's needs and constraints.