Write an impact report

Turn raw program data and participant outcomes into compelling narratives with data visualizations, stakeholder-specific insights, and authentic success stories that demonstrate real impact.

15 min · Claude

1. Describe the task

AI can transform spreadsheets of outcomes into stories that resonate with donors, boards, and funders. By combining data analysis with narrative development, you get reports that both prove impact and inspire continued support.

I'm the Program Director at Bright Futures Learning Center, a nonprofit providing after-school tutoring and enrichment programs for middle school students in underserved Seattle neighborhoods. I need to create our annual impact report that will go to our board, major donors, and foundation funders.

I'm uploading our program data: student enrollment and demographics, attendance records, academic assessment results (pre/post test scores), volunteer hours, and our financial summary. We served 347 students this year across three locations.

For the report, I need:

  • An executive summary with our biggest wins and key metrics
  • Compelling data visualizations that show academic growth, attendance trends, and program reach
  • Narrative sections that tell the story of what we accomplished
  • Student demographics and community impact data
  • Financial overview showing how funds were used
  • A forward-looking section on next year's goals

Make this board-ready and donor-worthy. Use sophisticated design that matches the quality of professional nonprofit reports—this goes to foundation program officers who see dozens of these. Include charts and visual elements that make the data immediately clear. The tone should be confident about our achievements while staying authentic and mission-focused.

2. Give Claude context

Provide your raw program data so Claude can analyze outcomes, identify patterns, and build compelling narratives around real results.

Required context

Upload spreadsheets, databases, or documents containing your program metrics.

This typically includes:

  • Participant enrollment and demographics
  • Attendance or engagement tracking
  • Pre/post assessment scores or skill development measures
  • Volunteer or staff hours
  • Program satisfaction surveys
  • Financial data (revenue sources, expenses, cost per participant)
  • Any qualitative feedback from participants or families
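
Some of these metrics, such as attendance rate and cost per participant, are derived from raw rows, so it helps to know how you define them before uploading. Here is a minimal sketch, assuming a CSV export with one row per student per location. The column names, rows, and expense total are made-up placeholders, and your own definitions may differ.

```python
import csv
import io

# Assumption: hypothetical columns and placeholder rows, not real program data.
ATTENDANCE_CSV = """student_id,location,sessions_attended,sessions_offered
S1,A,18,20
S1,B,3,5
S2,A,15,20
S3,C,4,5
"""


def attendance_rate(rows):
    """Total sessions attended divided by total sessions offered."""
    attended = sum(int(r["sessions_attended"]) for r in rows)
    offered = sum(int(r["sessions_offered"]) for r in rows)
    return attended / offered


def cost_per_participant(total_expenses, rows):
    """Expenses divided by unique students, so repeat rows count once."""
    return total_expenses / len({r["student_id"] for r in rows})


rows = list(csv.DictReader(io.StringIO(ATTENDANCE_CSV)))
print(f"{attendance_rate(rows):.0%}")    # 80%
print(cost_per_participant(3000, rows))  # 1000.0 (placeholder expense total)
```

Student S1 appears at two locations but counts as one participant. Counting rows instead of students would understate the cost per participant.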

Participant Enrollment Demographics and Attendance (XLSX)
Program Outcomes and Assessment Data (XLSX)

3. What Claude creates

Claude analyzes your data to find the strongest evidence of impact, then creates a comprehensive report that tells your story through both numbers and narrative.

Your impact report includes:

  • Executive Summary: Opening section that highlights your biggest achievements, key metrics, and overall impact. Written for busy executives who need the highlights immediately.
  • Program Overview: Clear description of what you do, who you serve, and how your programs work. Establishes context for readers unfamiliar with your organization.
  • Outcomes & Impact: Data-driven section with tables and charts showing participant results. Includes before/after comparisons, year-over-year growth, and achievement against goals. Claude identifies your strongest metrics and presents them visually.
  • Participant Demographics: Breakdown of who you served with relevant context about community need and reach. Demonstrates you're reaching your target population.
  • Narrative Elements: Stories and quotes that bring the data to life. Claude weaves in context that helps stakeholders understand what the numbers mean in real human terms.
  • Financial Overview: Transparent summary of revenue sources and how funds were used. Shows stewardship and sustainability.
  • Forward-Looking Goals: Next year's objectives grounded in this year's learnings. Demonstrates strategic thinking and continuous improvement.
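
The three comparisons under Outcomes & Impact each come down to simple arithmetic. This sketch shows one common way to compute them, not necessarily the way Claude will. Only the 347 students served comes from the example prompt; the test scores, last year's enrollment, the goal, and the function names are hypothetical.

```python
from statistics import fmean


def mean_gain(pairs):
    """Average post-minus-pre gain, using only students with both scores."""
    gains = [post - pre for pre, post in pairs
             if pre is not None and post is not None]
    return fmean(gains), len(gains)


def yoy_growth(current, previous):
    """Change from last year as a fraction of last year's value."""
    return (current - previous) / previous


def goal_attainment(actual, goal):
    """Fraction of the goal that was reached."""
    return actual / goal


# Assumption: placeholder (pre, post) scores; None marks a missed test.
scores = [(60, 72), (70, 78), (55, None), (80, 84)]
print(mean_gain(scores))                   # (8.0, 3)

# Assumption: 300 (last year) and 350 (goal) are placeholders.
print(f"{yoy_growth(347, 300):.1%}")       # 15.7%
print(f"{goal_attainment(347, 350):.1%}")  # 99.1%
```

Reporting the number of matched students next to the average gain tells readers how many participants the result actually covers.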

The report uses intentional typography, a cohesive color palette, professional data visualizations, and a clear information hierarchy. Every section balances comprehensive data with scannable presentation: detailed enough for board members who want depth, visual enough for donors who skim.

4. Follow-up prompts

Continue the conversation with Claude to refine, expand, or explore further.

Add stakeholder-specific versions

Tailor the report to each audience while keeping a unified voice.

Create a foundation-focused version emphasizing measurable outcomes and cost-effectiveness, a donor version highlighting individual stories and community impact, and a board version with strategic insights and operational metrics.

Generate presentation materials

Convert this report into a 10-slide PowerPoint presentation for our board meeting.

Convert this report into a 10-slide PowerPoint presentation for our board meeting. Lead with impact, use visuals heavily, keep text minimal. Include the key data points but focus on story and achievement.

Create social media content

Pull out compelling statistics for shareable social content.

Pull out our 5-6 most compelling statistics and create social media posts. For each metric, write a short caption that explains why it matters. Make them shareable, the kind of content that helps donors understand our impact quickly.

5. Tricks, tips, and troubleshooting

Verify information before sharing with funders

Claude excels at analyzing data and turning it into compelling narratives, but always cross-check critical metrics against your source records before distribution. Accurate numbers protect stakeholder trust.
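
One way to run this check is to recompute each headline figure from your own records and flag any that disagree with the draft. A minimal sketch, assuming you copy the reported figures out of the draft by hand; the metric names, values, helper function, and rounding tolerance are all hypothetical.

```python
import math


def find_mismatches(reported, recomputed, tolerance=0.05):
    """Return {metric: (reported, recomputed)} for figures that disagree.

    Assumption: a tolerance of 0.05 allows for rounding to one decimal place
    while still flagging a count that is off by one.
    """
    mismatches = {}
    for name, claimed in reported.items():
        actual = recomputed.get(name)  # None if there is no source figure
        if actual is None or not math.isclose(
            claimed, actual, rel_tol=0.0, abs_tol=tolerance
        ):
            mismatches[name] = (claimed, actual)
    return mismatches


# Assumption: placeholder source records; S2 was entered twice.
enrollment_ids = ["S1", "S2", "S2", "S3"]
volunteer_hours = [10.0, 12.5, 7.5]

recomputed = {
    "students_served": len(set(enrollment_ids)),
    "volunteer_hours": sum(volunteer_hours),
}
reported = {"students_served": 4, "volunteer_hours": 30.0}

print(find_mismatches(reported, recomputed))  # {'students_served': (4, 3)}
```

A figure with no matching source value is flagged too, so nothing in the draft goes out unchecked.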

Upload raw data, not pre-summarized reports

Claude can handle messy spreadsheets, incomplete datasets, and varied formats. Working from the source data lets it spot trends, calculate metrics, and create visualizations you might not have considered. If you have 500 rows of participant outcomes, upload all 500: the complete dataset can reveal patterns that a sample or summary would hide.
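
A small illustration of what a summary can hide, assuming row-level pre/post scores tagged by location. The locations and scores are made-up placeholders chosen to make the effect easy to see.

```python
from collections import defaultdict
from statistics import fmean

# Assumption: placeholder rows of (location, pre_score, post_score).
rows = [("A", 60, 72), ("A", 65, 75), ("B", 70, 71), ("B", 68, 69)]

# A pre-summarized report would keep only this single average.
overall_gain = fmean([post - pre for _, pre, post in rows])

# Row-level data lets you regroup the same gains by location.
gains = defaultdict(list)
for location, pre, post in rows:
    gains[location].append(post - pre)
gain_by_location = {loc: fmean(values) for loc, values in gains.items()}

print(overall_gain)      # 6.0
print(gain_by_location)  # {'A': 11.0, 'B': 1.0}
```

The overall gain of 6 points looks healthy, but nearly all of it comes from one location. That split cannot be recovered from the average alone.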

Specify your audience's priorities

Foundation officers care about cost-effectiveness and scalability. Board members need strategic insights and risk assessment. Individual donors respond to personal stories and community impact. Tell Claude who will read this and what matters to them. The same data tells different stories depending on who needs to be convinced.

Build incrementally for complex reports

If you're creating a 40-page annual report covering multiple programs, build in stages. First: "Analyze the data and create an executive summary with key metrics." Review that. Then: "Now develop the program outcome sections with visualizations." Then: "Add the financial overview and forward-looking goals." Staged development provides checkpoints and lets you redirect before investing in full execution.
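
The staged approach amounts to a loop with a review gate after each prompt. In this rough sketch, `ask` and `approve` are hypothetical stand-ins for sending a prompt to Claude and for your own review; they are not part of any real API.

```python
STAGES = [
    "Analyze the data and create an executive summary with key metrics.",
    "Now develop the program outcome sections with visualizations.",
    "Add the financial overview and forward-looking goals.",
]


def build_in_stages(stages, ask, approve):
    """Draft one section at a time and stop at the first rejected draft."""
    approved = []
    for prompt in stages:
        draft = ask(prompt, list(approved))  # approved sections give context
        if not approve(draft):
            break  # redirect here before any later section is drafted
        approved.append(draft)
    return approved


# Assumption: stub functions so the sketch runs without any external service.
def fake_ask(prompt, approved_so_far):
    return f"draft {len(approved_so_far) + 1}"


def fake_approve(draft):
    return draft != "draft 3"  # pretend the third draft needs changes


print(build_in_stages(STAGES, fake_ask, fake_approve))  # ['draft 1', 'draft 2']
```

Stopping at the first rejected draft keeps a problem in one section from carrying into everything built on top of it.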

6. Ready to try for yourself?

Your program data contains powerful stories about lives changed and communities strengthened. Turn those numbers into narratives that inspire continued support and demonstrate the real value of your work.